# Working in this repository

Context for contributors (human or AI) on how this repository is put together, plus the things reviews most often come back to.

## This repository's own rules

The generator writes the rest of this file. Rules about this repository's hand-written code go in this section, and a change anywhere else in the file belongs in the generator.

### Overview

- The official TypeScript SDK for the Claude API (`@anthropic-ai/sdk`). Hand-written helpers, streams, tool runners, credentials, and middleware sit on top of the generated code. The platform clients live in `packages/{aws,bedrock,foundry,google-cloud,vertex}-sdk` and are released as separate packages.
- `src/helpers/` and `src/tools/` are hand-written, like `src/lib/` and `examples/`. The generator never touches them.
- In `packages/`, the generator writes each package's `src/`, most of its tests, its `package.json`, and its build files (`build`, `tsc-multi.json`, the `tsconfig*.json` files, `vitest.config.mts`, and `tests/vitest-globals.d.ts`).
- `stream()`, `parse()`, and `toolRunner()` in `src/resources/beta/messages/messages.ts` are hand-written.
- Each package has its own `CHANGELOG.md`, so a PR adds a changelog entry for each package it changes (see "Commits and pull requests" for where the entry goes).
- Describe a public type change in its doc comment and in its changelog entry.

### Build, test, lint

- The repository is a single pnpm workspace (`pnpm-workspace.yaml`). Only the root `package.json` pins `packageManager`.
- `./scripts/test` runs vitest at the root and then in each platform package. Extra arguments go to the root run only, so `./scripts/test tests/lib/parser.test.ts` narrows that run and the platform packages' suites still follow.
- Tests talk to the mock server, a mocked `fetch`, or recorded fixtures. Tests that do call a real endpoint, such as `packages/google-cloud-sdk/tests/live.test.ts`, are skipped unless `ANTHROPIC_LIVE=1` is set.
- `pnpm test:ecosystem` runs `ecosystem-tests/cli.mts` against real runtimes and bundlers, including Deno, Bun, Cloudflare Workers, edge, browsers, and TypeScript 5.0. Mark a project `knownFailure` only when its fix is already tracked.
- `toolUseBlock` is kept as a `@deprecated` alias for `toolUse`. `unrestrictedPaths` on the environment worker throws when it's passed, because its old behavior can't be honored at all.
- `zod` is an optional peer dependency. Callers pass their own zod schemas to the helpers, so the SDK has to use the caller's copy of the library.
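
The `toolUseBlock` and `unrestrictedPaths` rule shows the two ways an old name can be retired. A minimal sketch follows. Only `toolUse`, `toolUseBlock`, and `unrestrictedPaths` come from this file. The types, the function names, the error class, and the message text are assumptions.

```typescript
// Hypothetical shapes, not the SDK's real types.
interface ToolUse {
  id: string;
}

interface ToolContext {
  toolUse: ToolUse;
  /** @deprecated Use `toolUse` instead. */
  toolUseBlock: ToolUse;
}

// Hypothetical helper. Both names point at the same object, so old callers keep working.
function makeToolContext(toolUse: ToolUse): ToolContext {
  return { toolUse, toolUseBlock: toolUse };
}

// Hypothetical helper. The old behavior can't be honored, so any passed value fails, including `false`.
function checkEnvironmentWorkerOptions(options: { unrestrictedPaths?: boolean }): void {
  if (options.unrestrictedPaths !== undefined) {
    throw new TypeError('`unrestrictedPaths` is no longer supported. Remove it from the worker options.');
  }
}
```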

### Runtimes and bundling

- Every value export of a hand-written browser shim throws `<exportName> requires Node.js or a Node-compatible runtime`.
- A new Node-only subpath needs an entry in the `browser` field and in the hardcoded list in `scripts/utils/postprocess-files.cjs`. It also needs runtime and type-level parity tests, like `tests/tools/node-browser-stub.test.ts`.
- A `helpers/beta/<name>` subpath is a flat `src/helpers/beta/<name>.ts`, because the wildcard export doesn't resolve a directory.
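
A browser shim could look roughly like this sketch. The message format is the one in the first rule. `nodeOnly`, `readTextFile`, and the local `AnthropicError` stand-in are assumptions, and so is the choice of error class.

```typescript
// Stand-in for the SDK's error class, declared here so the sketch runs on its own.
class AnthropicError extends Error {}

// Hypothetical helper: returns a function that throws when it is called.
function nodeOnly(exportName: string): (...args: unknown[]) => never {
  return () => {
    throw new AnthropicError(`${exportName} requires Node.js or a Node-compatible runtime`);
  };
}

// Hypothetical export. The annotation would match the Node module's signature.
export const readTextFile: (path: string) => string = nodeOnly('readTextFile');
```

Importing the shim does nothing, so a browser bundle still loads. The error only appears when the export is used.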

### Code organization

- Hand-written features live in `src/lib/` (streams, tool runners, middleware, credentials, sessions, environments), `src/helpers/` and `src/helpers/beta/`, and `src/tools/`.
- Every `packages/*/src/internal` is a symlink to `src/internal`, so code in `src/internal/` can't import from `src/resources/` or `src/lib/`. Otherwise the platform packages fail to build.
- The hand-written primitives in `src/internal/utils/` are `backoff`, `async-queue`, `promise`, and `abort`.
- `Messages.BetaToolRunner` and `client.beta.messages.toolRunner()` show how a helper class hangs off the resource that creates it.
- Beta helpers are prefixed `beta` and live in `src/helpers/beta/` (`betaZodTool`, `betaTool`). GA helpers stay in `src/helpers/`.
- Cross-cutting behavior goes in middleware or request options, not in `xWithY` method variants. That way `create`, `stream`, and `toolRunner` all get it.
- Helpers that make requests accept `requestOptions`, and tag their requests with `helperHeader(...)` from `src/internal/stainless-helper-header.ts`.
- `options.headers` is merged last, so an explicit `anthropic-beta` header from the caller wins. `parse` adds `structured-outputs-2025-12-15` itself.
- A platform client keeps its own state in private fields, and carries that state into copies through its `withOptions` override. A resource the platform doesn't serve is a getter that throws.
- A platform client rejects a first-party credential option it doesn't authenticate with. Its constructor starts by calling `rejectUnsupportedCredentials` from `src/internal/utils/values.ts` and naming the options it accepts, so a new credential option is rejected until the client opts in. That covers `withOptions` too, because the base `withOptions` runs the constructor again. `AnthropicAws` accepts an `authToken`, which the environment helpers pass, but signs the request instead of sending the token. `apiKey: null` never reads the platform's key variable.
- Hand-written unions that shadow generated ones, such as `TracksToolInput`, have to be updated when the spec adds a member.
- Say in `src/_vendor/<name>/README.md` where vendored code came from and what changed locally.
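
The two platform-client rules work together, because `withOptions` goes back through the constructor. This is a minimal sketch of that shape. Every class, option, and helper below is hypothetical, and `rejectCredentialsExcept` is only a stand-in for `rejectUnsupportedCredentials`, whose signature may differ.

```typescript
// Hypothetical options and classes, not the SDK's real ones.
interface ClientOptions {
  apiKey?: string | null;
  authToken?: string;
  timeout?: number;
}
interface PlatformOptions extends ClientOptions {
  region?: string;
}

const CREDENTIAL_OPTIONS = ['apiKey', 'authToken'] as const;
type CredentialOption = (typeof CREDENTIAL_OPTIONS)[number];

// Allow-list check: a credential the client didn't name is rejected.
function rejectCredentialsExcept(options: ClientOptions, accepted: readonly CredentialOption[]): void {
  for (const key of CREDENTIAL_OPTIONS) {
    if (options[key] != null && !accepted.includes(key)) {
      throw new TypeError(`This client does not support \`${key}\`. Use ${accepted.join(' or ')}.`);
    }
  }
}

class BaseClient {
  #options: ClientOptions;
  constructor(options: ClientOptions) {
    this.#options = options;
  }
  // Runs the subclass constructor again, so its checks apply to copies.
  withOptions(options: Partial<ClientOptions>): this {
    const Client = this.constructor as new (options: ClientOptions) => this;
    return new Client({ ...this.#options, ...options });
  }
}

class PlatformClient extends BaseClient {
  #region: string;
  constructor({ region, ...options }: PlatformOptions) {
    rejectCredentialsExcept(options, ['apiKey']);
    super(options);
    this.#region = region ?? 'default-region';
  }
  get region(): string {
    return this.#region;
  }
  // The base class never sees `region`, so the override carries it into the copy.
  override withOptions(options: Partial<PlatformOptions>): this {
    const merged: Partial<PlatformOptions> = { region: this.#region, ...options };
    return super.withOptions(merged);
  }
}
```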

### Errors

- Credentials, a workspace ID, or a project that can't be resolved from the options and the environment throw `AnthropicError`. A token exchange that the token endpoint refuses throws `WorkloadIdentityError`. An exchange that loses its connection throws `APIConnectionError`, like any other request.
- The client rejects more than one of `apiKey`, `authToken`, `credentials`, `config`, and `profile` with a `TypeError`.
- When error text names a fix, that fix can be the beta string to send or the replacement option to use.
- Throw a typed error for content the SDK can't convert, so the caller can catch it (`UnsupportedMCPValueError`). Don't quietly turn it into text.
- In middleware, log through `ctx.logger`. A deprecation message starts with `Anthropic:`.
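
The rule about conflicting credential options can be sketched as a count. The five option names and `TypeError` come from the list. The function name, the message text, and treating `null` as "not passed" are assumptions.

```typescript
const CREDENTIAL_OPTIONS = ['apiKey', 'authToken', 'credentials', 'config', 'profile'] as const;
type CredentialOptions = Partial<Record<(typeof CREDENTIAL_OPTIONS)[number], unknown>>;

// Hypothetical helper. Assumption: null and undefined both count as "not passed".
function assertSingleCredential(options: CredentialOptions): void {
  const passed = CREDENTIAL_OPTIONS.filter((option) => options[option] != null);
  if (passed.length > 1) {
    // Names only: the values may be secrets.
    throw new TypeError(`Pass only one of ${CREDENTIAL_OPTIONS.join(', ')}. Got: ${passed.join(', ')}.`);
  }
}
```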

### Common mistakes

- **Dropping a new `message_delta` field.** `MessageStream` and `BetaMessageStream` are the accumulators. The tripwires are the `Record<keyof …, true>` constants in `tests/api-resources/MessageStream.test.ts` and `tests/api-resources/BetaMessageStream.test.ts`.
- **Hand-listing generated fields where a missed member would cause a bug, with no tripwire.** The existing tripwires are the stream-test constants above and `tests/lib/TracksToolInput.test.ts`.
- **Fixing one stream and not the other.** `MessageStream` and `BetaMessageStream` are parallel. Report a stream error only through `#handleError`.
- **Throwing on an unknown union member.** Handle the known cases in a `switch`. Where a missed member would cause a bug, end it with `default: checkNever(value)` from `src/internal/utils/values.ts`. `checkNever` takes a `never`, so it stops compiling when a known member is unhandled, and it does nothing at runtime.
- **Validating what the API validates.** Don't re-validate the tool input the model sent against its schema. A path outside the working directory is something the API never sees, so a client-side check covers it. `AgentToolContext.maxFileBytes` is a configurable cap.
- **Retry loops that differ from the client.** Randomize delays with `jitter`, and cap them with `backoff` or `Math.min`.
- **Leaking through abort listeners.** `makeCleanup` in `src/internal/request-signal.ts` builds its listener in a separate function, as `_makeAbort` does. Link controllers with `linkAbort`, and call the cleanup function it returns.
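
The `checkNever` pattern for unknown union members looks roughly like this. `checkNever` is redeclared locally from its description in the list. The `Delta` union and `applyDelta` are hypothetical.

```typescript
// Local copy, written from the description: takes `never`, does nothing at runtime.
function checkNever(_value: never): void {}

// Hypothetical union standing in for a generated one.
type Delta = { type: 'append'; text: string } | { type: 'reset' };

function applyDelta(text: string, delta: Delta): string {
  switch (delta.type) {
    case 'append':
      return text + delta.text;
    case 'reset':
      return '';
    default:
      // Fails to compile if a known member has no case above.
      checkNever(delta);
      // A member this version doesn't know leaves the text unchanged.
      return text;
  }
}
```

Adding a member to `Delta` without a `case` breaks the build, while an unknown member that arrives at runtime doesn't throw.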

### Style notes

- Don't pluralize "middleware": a list of them is still `middleware`, as in the client's `middleware` option and `applyMiddleware`, never `middlewares`.
- Names use API terms (`tool`, `input_schema`, `run`).
- Date-suffix a factory for a versioned tool (`betaAgentToolset20260401`).

### Tests

- Platform-package tests live in `packages/<name>-sdk/tests/`.
- Tool-runner end-to-end tests replay decompressed `nock` fixtures from `tests/lib/tools/nockFixtures/`. They only reach the real API when `NOCK_RECORD=true` re-records them.

## Rules every generated repository shares

These rules don't depend on the language. The SDKs for this API in other languages carry the same text.

### Generated and hand-written code

- Most of this repository is generated from the OpenAPI spec, and hand-written code sits on top. Generated files carry no marker comment, and hand-written methods, imports, and whole blocks sit inside many of them. So a file's location doesn't tell you who owns a given line.
- Check whether a line is generated before you change it. A commit the generator produced carries a `Stainless-Generated-From: <sha>` trailer, and a hand-written commit has none. The SHA is the generator's own output for that commit, with no hand-written code in it. Find the latest one with `git log -1 --grep='^Stainless-Generated-From: ' --format='%(trailers:key=Stainless-Generated-From,valueonly)'`, fetch it with `git fetch origin <sha>`, and diff a file against it with `git diff <sha> -- <path>`. Lines that appear only on your side are hand-written. If the line you want to change is in the generated commit, the fix probably belongs in the generator.
- New generator output is merged with hand edits, so an edit to a generated file survives regeneration but can conflict with it. What matters is where the lines go, not how many there are. Changing lines the generator writes, such as a method's parameters or how it builds the request, is likely to conflict the next time the spec changes. Adding lines of your own, such as a new file, a new method, or a block in a method body, is usually fine, even a large one.
- When you resolve a conflict with a codegen push, don't bring back code the generator removed.
- Fix generator-owned behavior in the generator or the spec. If a local patch has to land first, say in the PR that the real fix is upstream. A real response the generated types can't represent (a missing field, an unknown enum member, a nullability mismatch) is a spec bug. Broken generated plumbing (request building, retries, SSE decoding, serialization) is a generator bug.
- The generator also writes `REVIEW.md`, and all of this file except "This repository's own rules".
- The generator writes workflows under `.github/workflows` as well. Avoid editing one, because a change tends to conflict with the next codegen push.
- Don't add a comment that marks code as hand-written or as generated. Remove such a comment from a block you are already editing.
- Don't commit `.stats.yml`, `scripts/mock-spec.json.gz`, or any other file only the generator writes. They conflict with the next codegen push.

### Branches

- PRs target the repository's default branch. In the public repository that is `main`. Elsewhere, don't assume its name (`gh repo view --json defaultBranchRef` shows it).
- Rebase onto the current base before you ask for review. A stale base shows up as unrelated changed files.

### Running the checks

- `./scripts/lint` and `./scripts/test` are what CI runs, so run them before you push.
- It is fine to call the tools behind `./scripts/lint` and `./scripts/test` directly for a quick, targeted check while you work.
- Where `./scripts/mock` exists, `./scripts/test` starts a mock API server on port 4010, unless one is already up or `TEST_API_BASE_URL` is set. The mock server needs Node.
- `./scripts/mock` runs the mock server on its own. It serves `scripts/mock-spec.json.gz` unless you pass a spec path or URL, and `--daemon` runs it in the background.
- Nothing in a default run calls a real endpoint. A test that does is skipped unless an environment variable turns it on.
- Silence a checker only rarely. A suppression usually means the code is doing something wrong, so fix the code or its types first. A suppression that stays names its rule and has an obvious reason.

### Design

- Ask how the repository already does it. A new sibling follows the shape of the existing ones. Extend a shared helper rather than writing a copy in a feature's folder.
- Inline a helper that has one caller. When you extract a helper, move every existing caller to it in the same PR.
- Prefer generated types to hand-written copies. Where this language generates constants, use them instead of string literals.
- Prefer code that passes through what it doesn't handle, so that it needs no complete list of generated fields, variants, or names. A list needs a tripwire test (see Tests) only where a missed member would cause a bug, such as a new field dropped quietly.
- Add a cache only for a cost you have measured, and give the number in the PR.
- Type safety comes first. Going around the type system is occasionally necessary, but it is usually a sign that something should be restructured.
- Name things for what they mean, not how they are built.
- Order a file by importance. What a reader came for goes at the top, and small internal helpers go at the bottom.
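
The pass-through rule is easiest to see side by side. In this sketch, `ToolResult` and both functions are hypothetical.

```typescript
// Hypothetical type standing in for a generated one.
interface ToolResult {
  id: string;
  content: string;
}

// Lists every field, so a field the spec adds later is dropped.
function trimContentByListing(result: ToolResult): ToolResult {
  return { id: result.id, content: result.content.trim() };
}

// Changes one field and copies the rest, including fields this type doesn't model yet.
function trimContent(result: ToolResult): ToolResult {
  return { ...result, content: result.content.trim() };
}
```

The first version would need a tripwire. The second has no list to keep in step.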

### Comments and docs

- Write no comment by default. When one is needed, keep it to a line or two that states a non-obvious why. Prefer a clearer name to a comment.
- Never restate the code, narrate its history, record tracked work, or note what another SDK does.
- Public API gets a doc comment. Update it, and any Markdown guide that covers the feature, when the behavior changes.
- Don't add documentation to `README.md`, or links to individual docs pages or to Markdown guides in the repository. Its only documentation link is the one to the docs site, and documentation goes there.
- Check a claim such as "the API rejects X" against the official API docs before you write it in a comment, an error message, or a PR. A third-party page or a bug report isn't a source.

### Tests

- A behavior change comes with a test that fails before it and passes after. Test both sides of a guard, and check that the setup really reaches the path in the test's name.
- Test behavior through the public API with HTTP mocked. For code that shapes a request, assert on the wire request: method, path, headers, and body.
- The generated tests for API methods only check shapes against the mock server. A behavior test for hand-written code goes in a hand-written file.
- Cover every copy of logic that exists more than once.
- Build fixtures from what the server sends. Keep keys and IDs in them obviously fake.
- In a stream fixture, leave out a key the server omits rather than setting it to `null`.
- Cases that differ only in input share one parameterized test.
- A test that changes an environment variable or other process state puts it back.
- A tripwire test asserts no behavior. It compares a hand-written list with the generated type the list was derived from, and fails when the spec changes one without the other. Its failure message or comment names the hand-written code to update.
- The compiler or type checker can be the tripwire. A list that it already checks against the generated type needs no test.
- Tripwires are a stopgap. The goal is for the generator to emit anything that depends on generated output, and each tripwire goes away once it does.
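
A tripwire that the type checker enforces can be as small as this sketch, which uses the `Record<keyof …, true>` form this repository's stream tests use. The type, its fields, and the function are hypothetical.

```typescript
// Hypothetical stand-in for a generated type.
interface GeneratedDelta {
  reason: string | null;
  count: number;
}

// Hypothetical hand-written code that lists the fields one by one.
function applyGeneratedDelta(target: GeneratedDelta, delta: GeneratedDelta): void {
  target.reason = delta.reason;
  target.count = delta.count;
}

// Tripwire: if this stops compiling, update `applyGeneratedDelta`, then this constant.
const HANDLED_DELTA_FIELDS: Record<keyof GeneratedDelta, true> = {
  reason: true,
  count: true,
};
```

A field added to `GeneratedDelta` makes the constant miss a key, and a removed field leaves an excess one. Both are compile errors.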

### Commits and pull requests

- Commit subjects and PR titles follow Conventional Commits (`feat(scope):`, `fix(scope):`, `chore`, `docs`). A `!` or a `BREAKING CHANGE:` footer marks the release as breaking (a major version, or a minor one below 1.0). Only a maintainer adds one.
- If `.version-manifest.json` exists, every PR adds a changelog entry or carries the `skip-changelog` label, and CI fails it otherwise.
  - An entry is a new file in `.changelog/`, the directory beside `CHANGELOG.md`, under any name such as `close-socket.md`.
  - Its first line is a Conventional Commits subject such as `fix(client): close the socket on timeout`. What users need beyond that, such as migration notes, goes in a body: a blank line, then any Markdown.
  - A footer in the body has no effect, so only a `!` marks an entry as breaking.
  - Release automation moves the entry into `CHANGELOG.md` when it sets the version, with the body under the subject's line, so don't edit `CHANGELOG.md` by hand.
- If that manifest doesn't exist, release automation writes `CHANGELOG.md` and the version files from the commit subjects, and a manual edit is overwritten or conflicts with the release PR.
- Either way, release automation writes the version, so don't edit it by hand. Where PRs add entries, a maintainer sets the version of the next release by adding the file `.changelog/version`. It holds one line, a version higher than the current one, such as `2.0.0`. A PR that adds only that file needs no entry.
- Where PRs add entries and `.version-manifest.json` lists several packages, each package has its own `CHANGELOG.md` and `.changelog/`, and a PR adds an entry to every package it changes. A release leaves out a package whose `.changelog/` holds no file, so a change merged with `skip-changelog` ships only once another change has added an entry for that package.
- An entry's type is one of `feat`, `fix`, `perf`, `revert`, `chore`, `docs`, `style`, `refactor`, or `build`. `test` and `ci` are hidden commit types, so CI fails a PR whose entry uses either, with or without a `!`. Where release automation writes `CHANGELOG.md` from commit subjects, `release-please-config.json` lists the commit types, and a subject with no type doesn't reach the changelog.
- A change users will notice gets a changelog note, even when it fixes a bug, so don't give it a hidden commit type. Rejecting input that used to be accepted is one such change, and so is a different error type.
- Make one logical change per PR. Unrelated fixes, formatting churn, and incidental lockfile changes go elsewhere. Split a large feature into stacked PRs.
- When you replace a PR, close the old one with a link to the new one.
- Port a behavior change to the other SDKs and link the sibling PRs, or say why it is specific to this language.
- A PR description says what was wrong, with a short before and after, what changed, and how you know it works.
- The description also lists every new public name, parameter, and option. It calls out behavior changes, wire-level changes, breaks in hand-written API, divergence from the other SDKs, and anything you could not verify.
- Update the description when a later commit changes the scope.
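
The changelog entry rules can be restated as a small parser. This is a sketch of the rules as written here, not the CI check or the release automation. `parseEntry`, its regular expression, and its return shape are assumptions.

```typescript
const ENTRY_TYPES = new Set<string>([
  'feat', 'fix', 'perf', 'revert', 'chore', 'docs', 'style', 'refactor', 'build',
]);

// Assumed subject pattern: type, optional (scope), optional !, then ": description".
const SUBJECT = /^([a-z]+)(?:\(([^)]+)\))?(!)?: (.+)$/;

// Hypothetical helper.
function parseEntry(text: string): { type: string; breaking: boolean; body: string } {
  const [subject = '', ...rest] = text.split('\n');
  const match = SUBJECT.exec(subject);
  if (!match) {
    throw new TypeError(`The first line is not a Conventional Commits subject: ${subject}`);
  }
  const type = match[1] ?? '';
  if (!ENTRY_TYPES.has(type)) {
    // Covers the hidden types `test` and `ci`, with or without a `!`.
    throw new TypeError(`\`${type}\` is not an allowed entry type.`);
  }
  // Only the `!` marks an entry as breaking. The body is never inspected.
  return { type, breaking: match[3] === '!', body: rest.join('\n').trim() };
}
```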

## Rules every client library shares

These rules are about the design of a client library. They don't depend on the language either. In this section, a helper means hand-written public code built on the generated client.

### Public API and compatibility

- Anything a user can reach without going through a private or internal name is public, documented or not. So new things start private, and are made public on purpose.
- Don't make something public unless users need it. Every public name has to be supported from then on. A helper, constant, or option stays private when only the SDK uses it, even if exposing it would be convenient.
- Runtime behavior is the contract. A runtime change users could depend on is breaking even when no signature changes, and no check sees it.
- With a new feature switched off, nothing changes: the requests, the responses, and the errors are the same as before the feature existed.
- New implicit behavior ships with a way to turn it off.
- A rename or removal keeps the old name as a deprecated alias. A behavior change users could depend on waits for a deprecation cycle or the next breaking release (a major version, or a minor one below 1.0).
- To retire an option before a breaking release, keep it working, mark it deprecated the way this language does, and remove it in the next breaking release. Fail when it's passed only if the old behavior can't be honored at all.
- A deprecation names the replacement.
- Don't ship a deprecated alias for something that was never released. Rename it.
- A breaking release is rare and a maintainer's call. A small, technically breaking change doesn't warrant one. Describe the compatibility impact in the PR instead of asking for one.
- Where CI runs `detect-breaking-changes`, it checks the generated tests from a base commit against your branch. The base is the `breaking-change-baseline` tag when the repository has one, otherwise `main`. Where the repository also keeps a separate branch for the next release, a branch with commits of its own uses the commit where it left the release branch as its base instead, so a break that is already on the release branch doesn't fail the check. If one of the branch's own commits has a `breaking-change-baseline-<name>` tag, that commit is the base. With neither a tag nor `main`, the job skips.
- Where CI runs `detect-breaking-changes`, it misses most breaks in hand-written API, and all changed defaults and newly rejected inputs. Call those out yourself.
- If your PR targets a branch other than the one for the next release and `detect-breaking-changes` fails the same way there, the break comes from that branch.
- Avoid a new runtime dependency unless it's absolutely necessary. An optional integration doesn't add its dependency for users who don't use it.
- Where an optional dependency can be missing at runtime, the code that needs it fails with an error that names the package to install.
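
Retiring an option while keeping it working might look like this sketch. The option names, `resolveMaxIterations`, and the `warn` callback (standing in for the client's logger) are hypothetical. The `Anthropic:` prefix follows this repository's rule for deprecation messages.

```typescript
// Hypothetical options.
interface RunOptions {
  maxIterations?: number;
  /** @deprecated Use `maxIterations` instead. */
  maxSteps?: number;
}

// Hypothetical helper. `warn` stands in for the client's logger.
function resolveMaxIterations(options: RunOptions, warn: (message: string) => void): number | undefined {
  if (options.maxSteps === undefined) return options.maxIterations;
  if (options.maxIterations !== undefined) {
    throw new TypeError('Pass `maxIterations` or `maxSteps`, not both. Keep `maxIterations`.');
  }
  // The old name still works, and the message names its replacement.
  warn('Anthropic: `maxSteps` is deprecated. Use `maxIterations` instead.');
  return options.maxSteps;
}
```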

### Options

- There is one way to do each thing. Don't add a second option or function that does what an existing one already does.
- An option name can't change after release, so get it reviewed before the helper ships.
- If two settings can contradict each other, look for one setting with more values that removes that state.
- An on/off option accepts both values, so that a caller can turn a client-level setting off for one request.
- The environment never overrides a value the caller set on purpose, unless the caller asks it to.
- The doc comment of an option that has a default says what the default is.
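
The on/off and environment rules come down to a precedence order. A minimal sketch, assuming a hypothetical `resolveFlag` helper and an environment variable that turns the setting on with `1`:

```typescript
// Hypothetical helper. Precedence: request, then client, then environment.
function resolveFlag(
  requestValue: boolean | undefined,
  clientValue: boolean | undefined,
  envValue: string | undefined,
): boolean {
  // `??` only falls through on null or undefined, so an explicit `false` wins.
  // Assumption: "1" is the value that turns the setting on.
  return requestValue ?? clientValue ?? (envValue === '1');
}
```

With `||` in place of `??`, a per-request `false` would fall through to the client setting.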

### Requests and responses

- Send what the caller passed. Don't hoist, merge, reorder, default, or drop parts of a request the caller built.
- Let the API validate. It rejects media types, lengths, and formats it doesn't support, and the caller gets an actionable error. A client-side check is for something the API never sees, such as the size of a local file. If the client needs a cap for its own safety, make the cap configurable.
- Parse, don't validate. Leave type checking to the language's type checker, and don't reject a response the SDK could hand to the user. Check a value's type at runtime only where the code can't go on without knowing it, such as an error code that must be a string to dispatch on. Otherwise pass the value along as-is. That applies to values from the API, including a model's tool input, and to values from a caller whose types cover them, even in a language that doesn't enforce types. A clearer error for a value that would fail anyway isn't a reason to add a check.
- Before you add a runtime type check, such as `typeof`, `isinstance`, `is_a?`, `respond_to?`, `instanceof`, `is_string`, or a helper that takes an untyped value and narrows it, find what real input reaches it and whether the rest of the SDK checks the same value, and name both in the PR description. Being more idiomatic or more robust isn't a reason, and neither is a review bot's finding.
- The two rules above don't cover:
  - a `null` check on an optional value
  - a value that decides a security or permission question
  - a tool runner parsing a model's tool input into the tool's declared type
  - reading into an error body that may not be an object, where that read would otherwise throw (the fields it reads still pass through as-is)
- Never fail on data this version doesn't recognize. The API adds enum members, union variants, and fields, and a new one has to flow through the user's process. Handle the cases you know and pass the rest through untouched, above all in streaming and middleware code, where a failure tears down the caller's response.
- A permission or security decision is the exception. It treats an unrecognized value as a denial.
- When API output goes into a new request, carry the raw data across. Rebuilding it from typed properties drops whatever this version doesn't model.
- Don't send `null` for a value you mean to omit. Leave the key out, because the API can treat the two differently.
- An empty list is a real value. Don't treat it as absent.
- A helper never changes a list or map the caller passed. Copy it first.
- A header that holds a list is appended to and de-duplicated, not overwritten.
- A header that holds one value is replaced, not appended to, so that it is never sent twice.
- A retry loop in a helper follows the client's rules: 408, 409, 429, and 5xx are retryable, delays have jitter, and delays are capped.
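
The retry and list-header rules can be sketched as three small functions. The status codes come from the list. The function names, the 500 ms base, the 8 s cap, the exponential growth, and the 25% jitter are this sketch's sample choices.

```typescript
// Sample values, for illustration only.
const BASE_DELAY_MS = 500;
const MAX_DELAY_MS = 8000;

function isRetryableStatus(statusCode: number): boolean {
  return [408, 409, 429].includes(statusCode) || (statusCode >= 500 && statusCode < 600);
}

// Doubles per attempt, caps the result, then takes up to 25% off as jitter.
function retryDelayMs(attempt: number, random: () => number = Math.random): number {
  const capped = Math.min(BASE_DELAY_MS * 2 ** attempt, MAX_DELAY_MS);
  return capped * (1 - 0.25 * random());
}

// Appends to a comma-separated header, keeping the first copy of each value.
function appendListHeader(existing: string | undefined, added: readonly string[]): string {
  const current = (existing ?? '').split(',').map((value) => value.trim()).filter(Boolean);
  return Array.from(new Set([...current, ...added])).join(',');
}
```

Because the jitter only subtracts, the delay never goes over the cap.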

### Errors

- A failure a caller may want to handle separately has a type or value they can match on, following this SDK's existing error design.
- Reuse the existing error types before you add one. A family of related failures can have its own type.
- Generated code maps a response to an error by its HTTP status and, where the spec declares error codes, by its code. A code this version doesn't know gets the error for its status. Leave that mapping to the generated code.
- The error for a status or a code is generated from the spec, so don't hand-write one. A new one is a spec change.
- Keep the original error as the cause.
- Error text is actionable. It names the option, where its value came from, and the fix. Each failed check has its own message, with the actual value in it unless that value is a secret.
- Two options that conflict are an error, not a warning. Rejecting an option the SDK used to ignore is a breaking change, so deprecate it first.
- Never tell failures apart by matching the text of an error. That text changes without notice.
- Keep secrets out of errors, logs, and debug output.
- Library code never prints to stdout.
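
Several of these rules can apply to one `throw`: a matchable type, a kept cause, and text that names the option, its source, the value, and the fix. In this sketch, the classes and the function are hypothetical, and the value is assumed not to be a secret.

```typescript
// Hypothetical error types.
class SDKError extends Error {}
class InvalidBaseURLError extends SDKError {}

// Hypothetical helper. Assumption: the value holds no secret, so it can appear in the message.
function parseBaseURL(value: string, source: string): URL {
  try {
    return new URL(value);
  } catch (cause) {
    throw new InvalidBaseURLError(
      `\`baseURL\` from ${source} is not an absolute URL: ${JSON.stringify(value)}. ` +
        'Pass a value such as https://example.com.',
      { cause },
    );
  }
}
```

A caller tells this failure apart with `instanceof InvalidBaseURLError`, without reading the message.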

### Library design

- Much of the hand-written logic exists more than once, for example once for each way to send the same request. A fix to one copy goes to the others in the same PR. Sharing the logic through an internal helper beats keeping copies in step.
- Match the other SDKs on behavior: helper and option names, defaults, wire values, retry rules, credential precedence, and environment variables. Take structure, naming style, and API shape from this language. Put a divergence in the PR description, not in a code comment.
- Something presented as immutable can't be changed by the caller. Don't hand out a reference that lets them.
- A helper that makes requests hangs off the resource it belongs to.
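
One way to keep something immutable is to copy it on the way in and freeze the copy. `ToolNames` is a hypothetical class used only for this sketch.

```typescript
// Hypothetical class.
class ToolNames {
  #names: readonly string[];

  constructor(names: readonly string[]) {
    // The copy cuts the link to the caller's array. The freeze protects what the getter returns.
    this.#names = Object.freeze([...names]);
  }

  get names(): readonly string[] {
    return this.#names;
  }
}
```

`readonly` only binds the type checker, and `Object.freeze` is shallow, so a list of objects needs each object copied or frozen as well.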

### Examples

- An example is a runnable program against a real backend. It uses only the public API, reads credentials and configuration from the environment, and has no debug output or workarounds.
- A new public helper usually comes with an example.

## TypeScript

### Overview

- Setup instructions live in [CONTRIBUTING.md](CONTRIBUTING.md).
- `src/lib/` and `examples/` are hand-written. The generator never touches them. The generator's own files have custom code mixed in, including `src/client.ts` and files under `src/core/`, `src/internal/`, and `src/resources/`.
- A wrong return type in `api.md` is a generator regression.
- The version lives in `package.json`, `src/version.ts`, and `.version-manifest.json`.

### Build, test, lint

- The package manager is pnpm.
- Run `./scripts/format` before you push as well. For a quick check, the tools to call directly are `prettier`, `eslint`, `tsc`, `vitest`, and `pnpm`.
- CI's `detect-breaking-changes` checks out the generated tests from the base and runs `./scripts/lint` to see whether they still type-check against your branch.
- Anything a user can import without reaching into `src/internal/` or `src/lib/internal/` is public, documented or not, because the package's `exports` map exposes every other module. So new things start unexported or in `src/internal/`, and are made public on purpose.
- A change that only `tsc` notices doesn't break a running program, but it can fail a user's build, so avoid it where you can and call it out in the PR where you can't.
- Deprecating a name or an option means marking it `@deprecated` in its doc comment. A deprecated option logs a deprecation message when it's passed.
- A package the SDK imports only for types can be a normal dependency. Use a platform API instead of a new runtime dependency.
- Security floors go under `pnpm.overrides`, scoped to a major version (`"pkg@N": "^N.x.y"`).

### Runtimes and bundling

The SDK runs on Node, Deno, Bun, edge runtimes, and in browsers. Bundlers follow every statically resolvable import, including a lazy `import('./relative/path')`, and a `node:` builtin in the resulting chunk fails a browser build.

- Code that references a Node builtin lives in a module named `node.ts` that the package.json `browser` field swaps for a shim. Everything else in `src/` is runtime-agnostic. eslint enforces this. `import type` of a builtin is fine anywhere, because types are erased.
- Node-only modules are best imported by the user and passed into the SDK. SDK-internal code doesn't import them, statically or dynamically.
- If an internal reference can't be avoided, go through `src/internal/node.ts` with a lazy import, and shim the module in the package.json `browser` field. The shim is a `<name>.browser.ts` with the same exports, which throw when they're used.
- Don't hide imports from bundlers with `webpackIgnore` comments, variable specifiers, or `eval`. Don't reference `process` at module scope unless a `typeof process` (or `globalThis.process?.`) guard covers it.
- Read environment variables with `readEnv`, not `process.env`. Outside Node-only modules, use `src/internal/utils/base64.ts` and `uuid4()`, not `Buffer` or `require`.
- Reach the file system through `src/internal/secure-fs/node.ts`, not through `fs`. eslint enforces this. The rule in `eslint.config.mjs` lists the files that still use `fs`, and a file comes off the list when it moves over.
- Start and signal processes through `src/internal/secure-process/node.ts`, not through `child_process` or `process.kill`. The rule that enforces this keeps its own list of files that haven't moved over.
- Avoid `*Sync` calls, because they block the caller's event loop.
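
The `process` guard is the part that keeps shared code loading in a browser. This sketch shows the idea behind a runtime-agnostic environment read. `readEnvIfAvailable` is hypothetical, and SDK code calls the real `readEnv`, which may handle more runtimes.

```typescript
// Describes only the part of `process` this sketch reads.
type MaybeProcess = { process?: { env?: Record<string, string | undefined> } };

// Hypothetical helper. Returns undefined where `process` or `process.env` doesn't exist.
function readEnvIfAvailable(variable: string): string | undefined {
  return (globalThis as MaybeProcess).process?.env?.[variable];
}
```

A bare `process.env` throws a `ReferenceError` where `process` isn't defined, while a missing property on `globalThis` is just `undefined`.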

### Code organization

- Everything in `src/lib/` is public except `src/lib/internal/`, which the `exports` map blocks the same way it blocks `src/internal/`. SDK-only plumbing goes in `src/internal/`, and a type that's part of the public API goes in `src/core/`.
- Shared primitives, such as `sleep`, are in `src/internal/utils/`.
- Helper classes are re-exported from the resource that creates them. Like generated methods, a helper takes the resource ID as its first argument.

### Errors

- A failure that comes from SDK- or API-specific logic throws `AnthropicError` or a subclass, so callers can catch the SDK's failures in one place. An API failure is an `APIError` or a subclass.
- The class for a status is in `src/core/error.ts`. Where the spec declares error codes, the class for a code extends its status class, and sits in the resource file that has its details type.
- `APIError` has members for the properties every error body shares, `null` when the body lacks one. With error codes it also has `errorCode` and `details`, and the class for a code narrows those two.
- An error event in a stream throws a plain `APIError` with no status.
- When a check that any JavaScript library would make fails, throw the standard `TypeError`, or `RangeError` for a value out of range. `buildHeaders` does this for a header name that isn't a string. `TypeError` also covers options that can't be combined. Avoid a bare `Error`, because a caller can't tell it apart from anything else.
- Format caught values with `castToError`, or with `e instanceof Error ? e.message : String(e)`. Don't write `(e as Error).message`.
- Detect an abort with `isAbortError(err)` from `src/internal/errors.ts`, not with `instanceof`.
- Log through the client's logger (`loggerFor(client)`), not `console`.
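
Any value can be thrown, which is why caught values need care. A minimal sketch follows. `describeCaught` wraps the expression from the list. `looksLikeAbort` is a hypothetical stand-in that checks the error's `name`, and the real `isAbortError` may check more.

```typescript
// Works for any thrown value. `(e as Error).message` gives undefined for a thrown string.
function describeCaught(e: unknown): string {
  return e instanceof Error ? e.message : String(e);
}

// Hypothetical stand-in for `isAbortError`. Assumption: aborts carry the name "AbortError".
function looksLikeAbort(err: unknown): boolean {
  return typeof err === 'object' && err !== null && 'name' in err && err.name === 'AbortError';
}
```

A name check still matches when a custom `fetch` throws its own abort class, which an `instanceof` check against one class would miss.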

### Common mistakes

- **Hand-listing generated fields where a missed member would cause a bug, with no tripwire.** A tripwire stops compiling when the spec changes the generated type and the hand-written list doesn't follow. `tsc` enforces tripwires through `./scripts/lint`. The test runner doesn't.
- **Validating what the API validates.** `null` is the only off-switch for a configurable cap.
- **Leaking through abort listeners.** A listener on the caller's signal lives as long as that signal does, and so does everything its closure captures.
  - Build the listener in a small separate function that takes only what it needs, as `_makeAbort` in `src/client.ts` does. An arrow function written inline captures the whole enclosing scope, the request body and options included, and a long-lived signal then keeps all of it from being collected.
  - Add listeners with `{ once: true }`, and also remove them when the work finishes, because `once` only removes a listener if the signal actually aborts.
- **Tagging `@internal` loosely.** The build drops any statement whose doc comment contains `@internal` from the published types, including an `import` under a file-header comment. Tag only a declaration that no published type refers to. `./scripts/lint` type-checks the built declarations, and the generated tests against them, so a tag that breaks either fails there.
- **Returning early on abort.** An async function calls `signal.throwIfAborted()`, so the abort reaches its caller as a rejection. Only an async generator returns quietly.
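
A minimal sketch of the abort rules together: a listener built outside the request's scope, `{ once: true }` plus explicit removal, and `throwIfAborted()` instead of an early return. `makeAbort` and `withLinkedSignal` are hypothetical names, and `makeAbort` only imitates the idea behind `_makeAbort`.

```typescript
// Hypothetical: the returned closure can reach `controller` and nothing else.
function makeAbort(controller: AbortController): () => void {
  return () => controller.abort();
}

// Hypothetical: runs `work` with a signal that aborts when the caller's signal does.
async function withLinkedSignal<T>(
  callerSignal: AbortSignal,
  work: (signal: AbortSignal) => Promise<T>,
): Promise<T> {
  // Already aborted: reject with the abort reason rather than return early.
  callerSignal.throwIfAborted();

  const controller = new AbortController();
  const abort = makeAbort(controller);
  callerSignal.addEventListener('abort', abort, { once: true });
  try {
    return await work(controller.signal);
  } finally {
    // `once` removes the listener only on abort, so remove it on every other exit too.
    callerSignal.removeEventListener('abort', abort);
  }
}
```

The `await` inside `try` matters: without it, `finally` would remove the listener before `work` finishes.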

### Style notes

- Private members use `#name`, not the TypeScript `private` keyword.
- When the type checker is wrong, use `@ts-expect-error` with a reason, not `@ts-ignore`, so the suppression fails when it's no longer needed.
- Return `unknown`, not `any`. Avoid `as never` and `as unknown as` casts unless absolutely necessary. Narrow unions with the discriminator, not a structural cast.
- Model a state that has several cases as one discriminated union, not as parallel maps.
- Derive types from a single constant (`(typeof X)[number]`), so the list and the type can't drift apart.
- Options that stay in JavaScript are camelCase. Anything sent to the API as-is keeps its snake_case wire name.
- Acronyms are capitalized (`APIError`).
- Say "promise", not "task".
- JSDoc has no `{type}` on `@param`, and it uses `@default` for defaults. Every public field gets a doc comment.
- Split a large module by concern.
- Examples keep clients inside `main()`.
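
A short sketch that applies several of these notes at once: a type derived from one constant, a discriminated union for state, `#` private members, and camelCase options next to a wire name. Apart from `max_tokens`, every name here (`RETRY_MODES`, `RunOptions`, `RunState`, `Run`) is hypothetical.

```typescript
// Hypothetical example. The list and the type come from one constant, so they can't drift.
const RETRY_MODES = ['none', 'fixed', 'backoff'] as const;
type RetryMode = (typeof RETRY_MODES)[number];

function isRetryMode(value: unknown): value is RetryMode {
  return RETRY_MODES.some((mode) => mode === value);
}

interface RunOptions {
  /**
   * How a failed step is retried. Stays in JavaScript, so it is camelCase.
   * @default 'none'
   */
  retryMode?: RetryMode;
  /** Sent to the API as-is, so it keeps its wire name. */
  max_tokens: number;
}

// One union for the state, instead of separate maps for start times and errors.
type RunState =
  | { type: 'idle' }
  | { type: 'running'; startedAt: number }
  | { type: 'failed'; error: Error };

class Run {
  #state: RunState = { type: 'idle' };
  #retryMode: RetryMode;

  constructor(options: RunOptions) {
    this.#retryMode = options.retryMode ?? 'none';
  }

  start(now: number): void {
    this.#state = { type: 'running', startedAt: now };
  }

  fail(error: Error): void {
    this.#state = { type: 'failed', error };
  }

  describe(): string {
    const state = this.#state;
    // Narrowing on the discriminator exposes each case's fields without a cast.
    switch (state.type) {
      case 'idle':
        return 'idle';
      case 'running':
        return `running since ${state.startedAt}`;
      case 'failed':
        return `failed (retry: ${this.#retryMode}): ${state.error.message}`;
    }
  }
}
```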

### Tests

- Reuse SDK internals in tests, such as `_iterSSEMessages`. Don't write a second SSE parser.
- Use `test.each` for cases that differ only in input, and snapshots for large expected values.
- A new header merge rule needs a case in `tests/buildHeaders.test.ts` for each `HeadersLike` shape.
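
A minimal sketch of one merge rule checked against several header shapes, one table row per shape. `mergeHeaders` is a hypothetical stand-in for `buildHeaders`, and the three shapes are an assumed subset of `HeadersLike`.

```typescript
// Assumption: a subset of the shapes `HeadersLike` accepts.
type HeaderShape = Headers | [string, string][] | Record<string, string>;

// Hypothetical merge rule: the later value wins, and names match case-insensitively.
function mergeHeaders(base: HeaderShape, override: HeaderShape): Headers {
  const merged = new Headers(base);
  new Headers(override).forEach((value, key) => merged.set(key, value));
  return merged;
}

// The rows differ only in input, so they share one expected value.
const cases: { shape: string; override: HeaderShape }[] = [
  { shape: 'Headers', override: new Headers({ 'X-Example': 'b' }) },
  { shape: 'array of pairs', override: [['X-Example', 'b']] },
  { shape: 'record', override: { 'X-Example': 'b' } },
];

const results = cases.map(({ override }) =>
  mergeHeaders({ 'x-example': 'a' }, override).get('x-example'),
);
```

In a vitest file, the `map` would become `test.each(cases)('$shape', ({ override }) => { ... })` with an `expect` in the body, so each shape passes or fails under its own name.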

## Rules the Claude SDKs share

### Stable and beta

- Stable and beta are parallel copies: the generated types, and the hand-written helpers over them. When you change one, check whether its stable or beta twin needs the same change.
- The ways to create a message are copies too. Behavior added to `create` usually belongs on the streaming, parsing, and tool-runner entry points.

### Headers

- The headers that hold a list are `anthropic-beta` and `x-stainless-helper`, both comma-joined. Merge `x-stainless-helper` through the existing helper.
- A method for a beta API adds that API's `anthropic-beta` value by default, joined with the caller's betas. A helper that needs a beta adds it the same way. It doesn't ask the caller to add it.
- The `x-stainless-helper` values are shared with the other SDKs, and telemetry matches on them, so don't rename one.
- Match the other SDKs on header semantics, model-visible strings, and helper shapes too, such as the accumulated stream returning the non-streaming `Message`. The same goes for client-side policies where this SDK has them, such as the non-streaming `max_tokens`/timeout guard.
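
A minimal sketch of a method or helper adding its own beta alongside the caller's. `EXAMPLE_BETA` and `betaHeaders` are hypothetical, and the ordering (caller first) and the removal of duplicates are assumptions.

```typescript
// Hypothetical beta value, not a real API feature.
const EXAMPLE_BETA = 'example-feature-2025-01-01';

// Hypothetical: builds the header a beta method would send by default.
function betaHeaders(callerBetas: readonly string[] = []): Record<string, string> {
  // Assumption: caller values come first, and a repeated value is sent once.
  const betas = Array.from(new Set([...callerBetas, EXAMPLE_BETA]));
  return { 'anthropic-beta': betas.join(',') };
}

betaHeaders(); // { 'anthropic-beta': 'example-feature-2025-01-01' }
betaHeaders(['other-beta']); // { 'anthropic-beta': 'other-beta,example-feature-2025-01-01' }
```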

### Errors

- An error body has `error.type`, `error.message`, and `error.details`, and `error.details.error_code` names the specific failure. Every error for an API response exposes all four, whichever class it is.
- An `error` event in a stream arrives after a 200 response, so it never gets the class for a status or a code. Tell those failures apart by the `error.type` in the event.
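
A minimal sketch of reading those four values from an untrusted body, then using `error.type` to classify a stream failure that has no status. `ErrorFields`, `readErrorFields`, and `isOverloaded` are hypothetical, and `overloaded_error` is used as a sample type.

```typescript
// Hypothetical shape for the four values every API error exposes.
interface ErrorFields {
  /** `error.type`, or `null` when the body lacks it. */
  type: unknown;
  /** `error.message`, or `null` when the body lacks it. */
  message: unknown;
  /** `error.details`, or `null` when the body lacks it. */
  details: unknown;
  /** `error.details.error_code`, or `null` when the body lacks it. */
  errorCode: unknown;
}

function isRecord(value: unknown): value is Record<string, unknown> {
  return typeof value === 'object' && value !== null;
}

const asRecord = (value: unknown) => (isRecord(value) ? value : null);

function readErrorFields(body: unknown): ErrorFields {
  const error = asRecord(asRecord(body)?.['error']);
  const details = error?.['details'] ?? null;
  return {
    type: error?.['type'] ?? null,
    message: error?.['message'] ?? null,
    details,
    errorCode: asRecord(details)?.['error_code'] ?? null,
  };
}

// A stream error follows a 200 response, so branch on `error.type`, not on a status class.
function isOverloaded(streamEvent: unknown): boolean {
  return readErrorFields(streamEvent).type === 'overloaded_error';
}
```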

### Models

- Examples use a current model ID, or the generated constant for one. Bedrock examples use an inference-profile model ID (a `global.` prefix, or a regional one such as `us.`).

### Platform clients

- Protocol translation for a platform (`model` into the URL, `anthropic_version` and `anthropic_beta` into the body) maps fields to where the platform expects them. It doesn't rewrite the request.
- A platform client never sends a first-party credential (`ANTHROPIC_API_KEY`, `ANTHROPIC_AUTH_TOKEN`, a profile) to the platform's host.
- A resource a platform doesn't serve is left off the client's type, or fails with an error that says so.
- The platform clients each resolve credentials and translate requests, so they are copies as well. When you change one, check whether the others need the same change.
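
A minimal sketch of that mapping for an imaginary platform: three fields move, first-party credentials are dropped, and everything else passes through. The path, the version string, bearer-token auth, lowercase header names, and all the identifiers are assumptions, not any real platform's protocol.

```typescript
// Hypothetical request shapes. Header names are assumed to be lowercase already.
interface FirstPartyRequest {
  headers: Record<string, string | undefined>;
  body: { model: string; [key: string]: unknown };
}

interface PlatformRequest {
  path: string;
  headers: Record<string, string | undefined>;
  body: Record<string, unknown>;
}

const PLATFORM_VERSION = 'example-platform-2025-01-01'; // assumption

function toPlatformRequest(request: FirstPartyRequest, platformToken: string): PlatformRequest {
  const { model, ...body } = request.body;
  // Pull out the betas and both first-party credential headers. The rest is kept as-is.
  const {
    'anthropic-beta': betas,
    'x-api-key': _apiKey,
    authorization: _authorization,
    ...headers
  } = request.headers;

  return {
    path: `/model/${encodeURIComponent(model)}/invoke`, // assumed path layout
    headers: { ...headers, authorization: `Bearer ${platformToken}` }, // assumed auth scheme
    body: {
      ...body,
      anthropic_version: PLATFORM_VERSION,
      // The comma-joined header becomes a list in the body.
      ...(betas ? { anthropic_beta: betas.split(',').map((beta) => beta.trim()) } : {}),
    },
  };
}
```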

### Streaming and tools

- The accumulators copy the `message_delta` fields by hand, and a missed field is silently dropped, so that list needs a tripwire test. When codegen adds a field, handle it for both stable and beta, then update the tripwire.
- Apply a `message_delta` field only when it is present. An omitted key keeps the earlier value, and a present one replaces it, even an empty list. A `null` usage counter counts as omitted.
- Not every block has deltas. Some arrive complete in `content_block_start` (`redacted_thinking`, server-tool and MCP tool results), others as a placeholder plus one delta (compaction), and new block types keep appearing. So default to passing a whole block through.
- A failure inside a tool isn't an SDK failure. The tool runner sends it to the model as an `is_error` tool result.
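
A minimal sketch of the `message_delta` rules, with a tripwire over the hand-copied fields. The types are cut-down stand-ins for the generated ones, and a `Record` keyed by the type is only one way to write a tripwire.

```typescript
// Cut-down stand-ins for generated types.
interface MessageDelta {
  stop_reason?: string | null;
  stop_sequence?: string | null;
}

interface DeltaUsage {
  input_tokens?: number | null;
  output_tokens?: number | null;
}

interface Snapshot {
  stop_reason: string | null;
  stop_sequence: string | null;
  usage: { input_tokens: number; output_tokens: number };
}

// Tripwire: tsc rejects this object if `MessageDelta` gains or loses a key.
const HANDLED_DELTA_FIELDS: Record<keyof MessageDelta, true> = {
  stop_reason: true,
  stop_sequence: true,
};

function applyMessageDelta(snapshot: Snapshot, delta: MessageDelta, usage: DeltaUsage): void {
  // Parsed JSON never holds `undefined`, so these checks mean "the key is present".
  if (delta.stop_reason !== undefined) snapshot.stop_reason = delta.stop_reason;
  if (delta.stop_sequence !== undefined) snapshot.stop_sequence = delta.stop_sequence;

  // `!= null` skips both an omitted counter and a `null` one.
  if (usage.input_tokens != null) snapshot.usage.input_tokens = usage.input_tokens;
  if (usage.output_tokens != null) snapshot.usage.output_tokens = usage.output_tokens;
}
```

A truthiness check such as `if (usage.output_tokens)` would be wrong here, because it skips a counter of `0`.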

## Rules the Claude SDKs and the CLI share

- An unreleased API feature has its own branch, and hand-written work for that feature targets it. Those branches get force-pushed, so rebase with `git rebase --onto <new-base> <old-base-sha>`.
