## Contributing to documentation

The documentation for this SDK lives at [platform.claude.com/docs/en/api/sdks/typescript](https://platform.claude.com/docs/en/api/sdks/typescript). To suggest changes, open an issue.

## Setting up the environment

This repository uses [`pnpm`](https://pnpm.io/).
Other package managers may work but are not officially supported for development.

To set up the repository, run:

```sh
$ pnpm install
$ pnpm build
```

This will install all the required dependencies and build output files to `dist/`.
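
If you script the setup, it can help to fail early when `pnpm` is missing and to confirm that the build produced output. A minimal sketch, assuming you run it from the repository root; the `setup_repo` helper is hypothetical and not part of this repository:

```sh
# Hypothetical helper: install dependencies, build, then check that dist/ is not empty.
setup_repo() {
  if ! command -v pnpm >/dev/null 2>&1; then
    echo "pnpm is required: https://pnpm.io/" >&2
    return 1
  fi
  # Stop at the first failing step.
  pnpm install || return 1
  pnpm build || return 1
  # Succeed only if dist/ exists and contains at least one entry.
  [ -d dist ] && [ -n "$(ls -A dist)" ]
}

# Usage, from the repository root:
#   setup_repo && echo "ready"
```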

## Modifying/Adding code

Most of the SDK is generated code. Manual changes persist between generations, but they may
cause merge conflicts with later changes from the generator. The generator never
modifies the contents of the `src/lib/` and `examples/` directories.
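
One way to see which of your changes could conflict with generated code is to filter out those two directories. A minimal sketch; the `outside_safe_dirs` helper is hypothetical, and the base branch name `main` is an assumption:

```sh
# Hypothetical helper: reads repo-relative paths on stdin and prints those
# outside src/lib/ and examples/, the directories the generator never modifies.
outside_safe_dirs() {
  # grep exits non-zero when it prints nothing; treat that case as success.
  grep -v -e '^src/lib/' -e '^examples/' || true
}

# Usage (assumes the base branch is named main):
#   git diff --name-only main...HEAD | outside_safe_dirs
```

A listed path is not necessarily generated; it is only a file the generator is not guaranteed to leave alone.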

## Adding and running examples

The generator does not modify files in the `examples/` directory, so you can freely edit them or add new ones.

```ts
#!/usr/bin/env node
// add an example to examples/<your-example>.ts (the shebang must be the first line)

…
```

```sh
$ chmod +x examples/<your-example>.ts
# the example imports the package by name, which resolves to the built output, so build first
$ pnpm build
# run the example against your API (Node.js 22.18 or later runs TypeScript files directly)
$ node examples/<your-example>.ts
```
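
The last step depends on your Node.js version, so you may want to check it first. A minimal sketch, assuming the version string has the `vMAJOR.MINOR.PATCH` form printed by `node --version`; the `node_runs_ts` helper is hypothetical:

```sh
# Hypothetical helper: succeeds if the given Node.js version runs .ts files without flags.
node_runs_ts() {
  version=${1#v}        # drop the leading "v"
  major=${version%%.*}  # text before the first dot
  rest=${version#*.}    # text after the first dot
  minor=${rest%%.*}     # text between the first and second dots
  case "$major" in
    22) [ "$minor" -ge 18 ] ;;
    23) [ "$minor" -ge 6 ] ;;  # the 23.x line enabled this by default in 23.6
    *) [ "$major" -gt 23 ] ;;
  esac
}

# Usage:
#   node_runs_ts "$(node --version)" || echo "upgrade Node.js to run examples directly"
```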

## Using the repository from source

To use the repository from source, you can either install it from git or link to a local clone.

To install via git:

```sh
$ npm install git+ssh://git@github.com:anthropics/anthropic-sdk-typescript.git
```

Alternatively, to link a local copy of the repo:

```sh
# Clone
$ git clone https://www.github.com/anthropics/anthropic-sdk-typescript
$ cd anthropic-sdk-typescript

# With yarn (start in the cloned repo)
$ yarn link
$ cd ../my-package
$ yarn link @anthropic-ai/sdk

# Or with pnpm (start in the cloned repo)
$ pnpm link --global
$ cd ../my-package
$ pnpm link --global @anthropic-ai/sdk
```
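
To confirm that your package picks up the local clone, you can resolve where the installed SDK actually lives. A minimal sketch, assuming the package uses a `node_modules` directory; the `sdk_is_linked` helper is hypothetical:

```sh
# Hypothetical helper: succeeds if the SDK installed in package dir $1
# resolves to the clone at $2 (or to a directory inside it).
sdk_is_linked() {
  # pwd -P follows symlinks and prints the physical path.
  installed=$(cd "$1/node_modules/@anthropic-ai/sdk" 2>/dev/null && pwd -P) || return 1
  clone=$(cd "$2" && pwd -P) || return 1
  case "$installed" in
    "$clone" | "$clone"/*) return 0 ;;
    *) return 1 ;;
  esac
}

# Usage, from my-package:
#   sdk_is_linked . ../anthropic-sdk-typescript && echo "linked"
```

Comparing resolved paths is more reliable than testing for a symlink, because pnpm also symlinks regular dependencies into `node_modules`.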

## Running tests

Most tests require a [mock server](https://github.com/dgellow/steady) running against the OpenAPI spec. To start it:

```sh
$ ./scripts/mock
```

With the mock server running, run the tests:

```sh
$ pnpm run test
```
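
The two steps above can be combined by starting the mock server in the background and waiting until it responds. A minimal sketch, assuming `./scripts/mock` stays in the foreground until killed and `curl` is installed; the default URL `http://127.0.0.1:4010`, the `MOCK_URL` variable, and both helpers are hypothetical:

```sh
# Hypothetical helper: run a command up to $1 times, one second apart, until it succeeds.
wait_until() {
  tries=$1
  shift
  until "$@"; do
    tries=$((tries - 1))
    [ "$tries" -gt 0 ] || return 1
    sleep 1
  done
}

# Hypothetical helper: start the mock server, run the tests, then stop the server.
test_with_mock() {
  url=${MOCK_URL:-http://127.0.0.1:4010}  # assumed address; adjust to match your server
  ./scripts/mock &
  mock_pid=$!
  result=0
  # curl exits 0 on any HTTP response, which is enough to show the server is up.
  wait_until 30 curl --silent --output /dev/null "$url" && pnpm run test || result=$?
  kill "$mock_pid" 2>/dev/null || true
  return "$result"
}

# Usage, from the repository root:
#   test_with_mock
```

`kill` signals only the script's own process, so any child process it spawned may need to be stopped separately.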

## Linting and formatting

This repository uses [prettier](https://www.npmjs.com/package/prettier) and
[eslint](https://www.npmjs.com/package/eslint) to format and lint the code.

To lint:

```sh
$ pnpm lint
```

To format and fix all lint issues automatically:

```sh
$ pnpm fix
```
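
To lint before every commit, you could install a local git pre-commit hook. A minimal sketch, assuming a standard clone where `.git` is a directory and `core.hooksPath` is unset; the `install_lint_hook` helper is hypothetical:

```sh
# Hypothetical helper: write a pre-commit hook that runs `pnpm lint` into the repo at $1.
install_lint_hook() {
  hook="$1/.git/hooks/pre-commit"
  # Refuse to overwrite an existing hook.
  if [ -e "$hook" ]; then
    echo "$hook already exists" >&2
    return 1
  fi
  mkdir -p "$(dirname "$hook")"
  # git aborts the commit when the hook exits non-zero.
  printf '%s\n' '#!/bin/sh' 'exec pnpm lint' > "$hook"
  chmod +x "$hook"
}

# Usage, from the repository root:
#   install_lint_hook .
```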

## Publishing and releases

Changes made through the automated release PR pipeline should publish to npm automatically. For
changes made outside that pipeline, you may need to create a release manually.

### Publish with a GitHub workflow

You can release to package managers by manually running [the `Create releases` GitHub action](https://www.github.com/anthropics/anthropic-sdk-typescript/actions/workflows/create-releases.yml) with the path of the package to publish, e.g. `.` or `packages/vertex-sdk`. This requires an organization or repository secret to be set up.

Don't publish from your own machine, even with an `NPM_TOKEN` set in the environment. `bin/publish-npm` is
only for that workflow.

## License

By contributing to this repository, you agree that your contributions are licensed under the Apache License, Version 2.0 (see [LICENSE](LICENSE)).
