# <img src=".github/logo.svg" alt="" width="32"> Anthropic SDK for TypeScript

[![NPM version](https://img.shields.io/npm/v/@anthropic-ai/sdk.svg)](https://npmjs.org/package/@anthropic-ai/sdk)

The Anthropic SDK for TypeScript provides access to the [Claude API](https://docs.anthropic.com/en/api/) from server-side TypeScript or JavaScript applications.

## Documentation

Full documentation is available at **[platform.claude.com/docs/en/api/sdks/typescript](https://platform.claude.com/docs/en/api/sdks/typescript)**.

## Installation

```sh
npm install @anthropic-ai/sdk
```

## Getting started

```js
import Anthropic from '@anthropic-ai/sdk';

const client = new Anthropic({
  apiKey: process.env['ANTHROPIC_API_KEY'], // This is the default and can be omitted
});

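// Top-level `await` requires an ES module; otherwise wrap this call in an async function
const message = await client.messages.create({
  max_tokens: 1024, // Upper limit on the number of tokens to generate
  messages: [{ role: 'user', content: 'Hello, Claude' }],
  model: 'claude-opus-5-6',
});

// `content` is an array of content blocks, not a single string
console.log(message.content);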
```
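
The example above logs the content blocks as objects. To get plain text instead, one option is to keep only the `text` blocks and join them. This is a minimal sketch, assuming each text block has the shape `{ type: 'text', text: '...' }`. The `extractText` helper is hypothetical (not part of the SDK), and `sampleContent` is hand-written placeholder data, not real API output.

```js
// Hypothetical helper (not part of the SDK): joins the text of all `text` blocks
function extractText(content) {
  return content
    .filter((block) => block.type === 'text') // Skip blocks of any other type
    .map((block) => block.text)
    .join('');
}

// Placeholder data standing in for `message.content`
const sampleContent = [
  { type: 'text', text: 'Hello! ' },
  { type: 'text', text: 'How can I help?' },
];

console.log(extractText(sampleContent)); // Hello! How can I help?
```

With a real response, the call would be `extractText(message.content)`.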

## Requirements

TypeScript 5.0 or later is supported.

The following runtimes are supported:

- Node.js 20 LTS or later ([non-EOL](https://endoflife.date/nodejs) versions only).
- Deno v1.28.0 or later.
- Bun 1.0 or later.
- Cloudflare Workers.
- Vercel Edge Runtime.
- Jest 28 or later with the `"node"` environment (`"jsdom"` is not supported at this time).
- Nitro v2.6 or later.
- Web browsers: disabled by default to avoid exposing your secret API credentials (see [API key best practices](https://support.anthropic.com/en/articles/9767949-api-key-best-practices-keeping-your-keys-safe-and-secure)). To enable browser support, explicitly set `dangerouslyAllowBrowser` to `true` in the client options.
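
For the browser case, the sketch below builds the client options. It assumes users supply their own key at runtime (for example, through a form field), so that no key is shipped in your bundle. The `browserClientOptions` helper and its `userApiKey` parameter are hypothetical; only `apiKey` and `dangerouslyAllowBrowser` are SDK options.

```js
// Hypothetical helper (not part of the SDK): builds client options for browser use
function browserClientOptions(userApiKey) {
  // Assumption: the key is entered by the user at runtime, never hard-coded
  if (!userApiKey) {
    throw new Error('An API key is required');
  }
  return {
    apiKey: userApiKey,
    dangerouslyAllowBrowser: true, // Explicit opt-in; browsers are disabled by default
  };
}
```

The result is passed to the constructor, as in `new Anthropic(browserClientOptions(userApiKey))`. The key is still visible to any code running on the page.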

React Native is not supported at this time.

If you are interested in other runtime environments, please open or upvote an issue.
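
To catch an outdated Node.js install early, an application can compare its version against the minimum listed above. This is a minimal sketch using a hypothetical `meetsMinimumNode` helper; it checks only the major version and does not check EOL status.

```js
const MIN_NODE_MAJOR = 20; // Minimum major version from the list of supported runtimes

// Hypothetical helper (not part of the SDK): `version` looks like '20.0.0'
function meetsMinimumNode(version) {
  const major = Number.parseInt(version.split('.')[0], 10);
  return major >= MIN_NODE_MAJOR;
}

// `process.versions.node` holds the version string of the running Node.js
if (!meetsMinimumNode(process.versions.node)) {
  console.warn(`Node.js ${MIN_NODE_MAJOR} or later is required, found ${process.versions.node}`);
}
```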

## Contributing

See [CONTRIBUTING.md](./CONTRIBUTING.md).

## License

This project is licensed under the Apache License, Version 2.0. See the [LICENSE](LICENSE) file for details. Versions released before the change from the MIT License, and third-party contributions merged before it, remain under the MIT License. See [LICENSE-MIT](LICENSE-MIT).
