# Review instructions

## Report these as Important, in addition to functional bugs

- A violation of this repository's `CLAUDE.md`. Quote the rule
- A new public name, parameter or option that the PR description does not list
- A new hand-written public name, parameter or option with a word in the wrong
  case, unless it overrides or implements an existing one, or is the same option
  on another client. In PascalCase and camelCase:
  - An initialism must be in capitals (`APIKey`, `baseURL`), unless it starts a
    camelCase name (`apiKey`). In an option or property, write `Id` rather than
    `ID` (`userId`)
  - A product name that isn't an initialism must keep its capitals (`GitLab`)
- A behavior change that still applies with the PR's feature switched off
- A client-side copy of validation that the API does
- A new runtime check of an API response (including a model's tool input), or a
  new runtime type check of input the caller's types cover, where the code could
  go on without the check. This holds even in a language that doesn't enforce
  types. A clearer error for a value that would fail anyway doesn't justify the
  check, and neither does being more idiomatic or more robust. This rule doesn't
  cover:
  - A null check on an optional value
  - A check of a value that decides a security or permission question
  - A tool runner parsing a model's tool input into the tool's declared type
  - A guard on reading into an error body that may not be an object, where that
    read would otherwise throw. The fields it reads must still pass through
    as-is
- Code that validates, reorders, defaults or drops part of a request the caller
  built
- Code that fails on an enum member, union variant or field this version does
  not know
- A fix made to only one copy of logic that exists more than once
- A behavior change with no test that fails before the change and passes after
- A hand-written list of fields, variants or names that generated code also
  carries, where a missed member would cause a bug, with no tripwire test
- A comment that restates the code, or that runs past three lines on a symbol
  that is not public
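
The casing rule above is easier to apply against concrete names. A minimal
sketch, where `ClientOptions`, `GitLabClient` and its `key` accessor are
hypothetical and only the spellings come from the rule:

```typescript
// Hypothetical declarations; none of them come from this repository.
interface ClientOptions {
  apiKey: string; // initialism at the start of a camelCase name: lowercase
  baseURL: string; // initialism later in the name: capitals
  userId: string; // `Id`, not `ID`, in an option or property
}

// PascalCase keeps the initialism in capitals, even at the start.
type APIKey = ClientOptions['apiKey'];

// A product name keeps its own capitals.
class GitLabClient {
  readonly options: ClientOptions;

  constructor(options: ClientOptions) {
    this.options = options;
  }

  get key(): APIKey {
    return this.options.apiKey;
  }
}
```

Under this reading, new public names such as `ApiKey`, `baseUrl`, `userID` or
`GitlabClient` would be reported.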
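
The rule on unknown enum members and union variants can be sketched as a pair of
functions. `ExampleBlock`, its variants and both function names are
hypothetical; the assumption is that the API later adds a variant this version
has no type for:

```typescript
// Hypothetical response type; not a real generated type.
type ExampleBlock =
  | { type: 'text'; text: string }
  | { type: 'image'; url: string };

// Would be reported: a variant added by the API later makes this throw.
function collectTextStrict(blocks: ExampleBlock[]): string {
  let out = '';
  for (const block of blocks) {
    if (block.type === 'text') out += block.text;
    else if (block.type !== 'image') throw new Error('Unknown block type');
  }
  return out;
}

// Reads only the variant it needs and skips every other one.
function collectText(blocks: ExampleBlock[]): string {
  let out = '';
  for (const block of blocks) {
    if (block.type === 'text') out += block.text;
  }
  return out;
}

// Assumed newer response with an `audio` variant the type above lacks.
const newerBlocks = JSON.parse(
  '[{"type":"text","text":"hi"},{"type":"audio","data":"x"}]',
) as ExampleBlock[];
```

Given `newerBlocks`, `collectText` returns `'hi'` while `collectTextStrict`
throws, although it had everything it needed to go on.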
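
One possible shape for the tripwire on a hand-written list is a type-level
assertion. In this sketch `GeneratedParams`, `CACHE_KEY_FIELDS` and `cacheKey`
are hypothetical, and `tsc` enforces the tripwire through `./scripts/lint`, not
the test runner:

```typescript
// Hypothetical stand-in for a generated request type.
interface GeneratedParams {
  model: string;
  max_tokens: number;
  stream?: boolean;
}

// Hand-written list: a missed field would give two requests the same key.
const CACHE_KEY_FIELDS = ['model', 'max_tokens', 'stream'] as const;

function cacheKey(params: GeneratedParams): string {
  return JSON.stringify(CACHE_KEY_FIELDS.map((field) => params[field]));
}

// Tripwire: the generated fields that the list leaves out.
type MissingFields = Exclude<
  keyof GeneratedParams,
  (typeof CACHE_KEY_FIELDS)[number]
>;

// Type-checks only while `MissingFields` is `never`.
const allFieldsListed: [MissingFields] extends [never] ? true : MissingFields =
  true;
```

If the generator adds a field, the last assignment stops compiling and the
compiler error names the missing field.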

## Don't report these

- A missing runtime check of an API response, a missing runtime type check of
  input the caller's types cover, or missing client-side validation. Don't
  suggest one as an idiom or for robustness. The exceptions are:
  - A missing check of a value that decides a security or permission question
  - A missing guard on reading into an error body that may not be an object,
    where that read would otherwise throw. The fields it reads still pass
    through as-is
- What an application can do to its own process, credentials or telemetry
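
The error-body exception is narrow. A minimal sketch of it, assuming a
hypothetical `ErrorBody` type with a `message` field and a hypothetical
`errorMessage` helper:

```typescript
// Hypothetical shape of an error response body.
interface ErrorBody {
  message?: string;
}

function errorMessage(body: unknown): string | undefined {
  // Reading a property of null or undefined throws a TypeError.
  if (body === null || body === undefined) return undefined;
  // No check on the field itself: whatever the API sent passes through.
  return (body as ErrorBody).message;
}
```

The guard covers only the read that would throw. A body such as
`{ message: 42 }` comes back unchanged, and that missing `typeof` check is not
something to report.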

## This repository's own rules

The generator writes everything in this file outside this section. Rules for
reviewing this repository's hand-written code go in this section, and a change
anywhere else in the file belongs in the generator.

### Report these as Important, in addition to functional bugs

- A local copy of `promiseWithResolvers` from `src/internal/utils/promise.ts` or
  of the `Simplify` type from `src/lib/internal/types.ts`
- A new SDK-defined toolset failure thrown as a plain `ToolError` or
  `ToolsetUsageError`, or built by a helper function instead of its own class.
  Each failure has a subclass in `src/lib/internal/toolsets/errors.ts`
- A branch on one toolset family, or an option only one family reads, in
  `src/lib/internal/toolsets/core.ts`. That belongs in the family's own class or
  options type
- A multi-word value in a hand-written string literal union that is not
  `snake_case`, other than `x-stainless-helper` tags, unions of method names and
  names an outside standard sets
- A non-null `!` on `Map.get()` in `src/` or `packages/*/src/`. Handle the
  missing key instead
- A public `AbortSignal` parameter or option that is not named `signal`
- `constructor.name` of an SDK class in a header, log or error, because bundlers
  rename classes
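
The rules on failure subclasses, `Map.get()` and `constructor.name` often meet
in one lookup. In this sketch `ToolError` is a simplified stand-in rather than
the real class, and `UnknownToolError`, `handlers` and `runTool` are
hypothetical:

```typescript
// Assumed stand-in; the real `ToolError` may have a different shape.
class ToolError extends Error {}

// Hypothetical failure with its own class, not built by a helper function.
class UnknownToolError extends ToolError {
  constructor(toolName: string) {
    super(`Unknown tool: ${toolName}`);
    // A literal survives bundling; `this.constructor.name` may be renamed.
    this.name = 'UnknownToolError';
  }
}

const handlers = new Map<string, (input: string) => string>();
handlers.set('echo', (input) => input);

function runTool(toolName: string, input: string): string {
  // Handles the missing key instead of writing `handlers.get(toolName)!`.
  const handler = handlers.get(toolName);
  if (handler === undefined) throw new UnknownToolError(toolName);
  return handler(input);
}
```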
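
Keeping family branches out of the core can be sketched with one method per
family. The `Toolset` base class, both families, the `readOnly` option and
`listTools` are hypothetical and do not describe the real `core.ts`:

```typescript
// Hypothetical shared contract that the core depends on.
abstract class Toolset {
  abstract toolNames(): string[];
}

// An option only one family reads lives in that family's options type.
interface FileToolsetOptions {
  readOnly?: boolean;
}

class FileToolset extends Toolset {
  private readonly options: FileToolsetOptions;

  constructor(options: FileToolsetOptions = {}) {
    super();
    this.options = options;
  }

  toolNames(): string[] {
    return this.options.readOnly ? ['read'] : ['read', 'write'];
  }
}

class ShellToolset extends Toolset {
  toolNames(): string[] {
    return ['run'];
  }
}

// Core-style code: no `instanceof FileToolset` and no `readOnly` here.
function listTools(toolsets: Toolset[]): string[] {
  const names: string[] = [];
  for (const toolset of toolsets) names.push(...toolset.toolNames());
  return names;
}
```

A new family then adds a class and leaves the shared code untouched.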
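
A short sketch of the `signal` and `snake_case` conventions, where
`RunOutcome`, its values, `RunOptions` and `runSteps` are all hypothetical:

```typescript
// Hypothetical union: the multi-word value is snake_case.
type RunOutcome = 'finished' | 'aborted_by_caller';

interface RunOptions {
  signal?: AbortSignal; // named `signal`, not `abortSignal`
}

// Checks for cancellation before each step.
function runSteps(
  steps: Array<() => void>,
  options: RunOptions = {},
): RunOutcome {
  for (const step of steps) {
    if (options.signal?.aborted) return 'aborted_by_caller';
    step();
  }
  return 'finished';
}
```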

### Don't report these

- A plain cast of a middleware's `ctx.options.body` to its generated type, with
  no runtime check
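
A minimal sketch of such a cast. Only the `ctx.options.body` path comes from the
rule; `MiddlewareContext`, `GeneratedCreateParams` and `modelOf` are
hypothetical stand-ins:

```typescript
// Assumed, simplified middleware context.
interface MiddlewareContext {
  options: { body?: unknown };
}

// Hypothetical stand-in for a generated request type.
interface GeneratedCreateParams {
  model: string;
}

function modelOf(ctx: MiddlewareContext): string {
  // Plain cast with no runtime check; not something to report.
  const body = ctx.options.body as GeneratedCreateParams;
  return body.model;
}
```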
