# Anthropic

# Shared

Types:

- <code><a href="./src/resources/shared.ts">APIErrorObject</a></code>
- <code><a href="./src/resources/shared.ts">AuthenticationErrorObject</a></code>
- <code><a href="./src/resources/shared.ts">BillingErrorObject</a></code>
- <code><a href="./src/resources/shared.ts">ClaudeCodeKeyCreatorNotMemberErrorDetails</a></code>
- <code><a href="./src/resources/shared.ts">ClaudeCodeVersionTooOldErrorDetails</a></code>
- <code><a href="./src/resources/shared.ts">CMEKContextUnavailableErrorDetails</a></code>
- <code><a href="./src/resources/shared.ts">CMEKKeyDisabledErrorDetails</a></code>
- <code><a href="./src/resources/shared.ts">CMEKKeyNetworkBlockedErrorDetails</a></code>
- <code><a href="./src/resources/shared.ts">CMEKKeyUnreachableErrorDetails</a></code>
- <code><a href="./src/resources/shared.ts">CMEKNotApprovedErrorDetails</a></code>
- <code><a href="./src/resources/shared.ts">ContractSpendLimitReachedErrorDetails</a></code>
- <code><a href="./src/resources/shared.ts">EnforcedSpendLimitReachedErrorDetails</a></code>
- <code><a href="./src/resources/shared.ts">ErrorDetails</a></code>
- <code><a href="./src/resources/shared.ts">ErrorObject</a></code>
- <code><a href="./src/resources/shared.ts">ErrorResponse</a></code>
- <code><a href="./src/resources/shared.ts">ErrorType</a></code>
- <code><a href="./src/resources/shared.ts">GatewayTimeoutErrorObject</a></code>
- <code><a href="./src/resources/shared.ts">InferenceGeoRequiredErrorDetails</a></code>
- <code><a href="./src/resources/shared.ts">InvalidRequestErrorObject</a></code>
- <code><a href="./src/resources/shared.ts">LinkedBillingRequiredErrorDetails</a></code>
- <code><a href="./src/resources/shared.ts">LinkedOrganizationBillingUnavailableErrorDetails</a></code>
- <code><a href="./src/resources/shared.ts">LinkedOrganizationSpendLimitReachedErrorDetails</a></code>
- <code><a href="./src/resources/shared.ts">NotFoundErrorObject</a></code>
- <code><a href="./src/resources/shared.ts">OrganizationMediaURLsDisabledErrorDetails</a></code>
- <code><a href="./src/resources/shared.ts">OrganizationOnHoldErrorDetails</a></code>
- <code><a href="./src/resources/shared.ts">OrganizationTypeNotSupportedErrorDetails</a></code>
- <code><a href="./src/resources/shared.ts">OrganizationURLFetchDisabledErrorDetails</a></code>
- <code><a href="./src/resources/shared.ts">OverloadedErrorObject</a></code>
- <code><a href="./src/resources/shared.ts">ParentOrganizationRequiredErrorDetails</a></code>
- <code><a href="./src/resources/shared.ts">PermissionErrorObject</a></code>
- <code><a href="./src/resources/shared.ts">RampLimitExceededErrorDetails</a></code>
- <code><a href="./src/resources/shared.ts">RateLimitErrorObject</a></code>
- <code><a href="./src/resources/shared.ts">RequestBodyEncodingInvalidErrorDetails</a></code>
- <code><a href="./src/resources/shared.ts">RequestBodyEncodingUnsupportedErrorDetails</a></code>
- <code><a href="./src/resources/shared.ts">RequestBodyTooLargeAfterDecodingErrorDetails</a></code>
- <code><a href="./src/resources/shared.ts">RequestJSONValuesLimitExceededErrorDetails</a></code>
- <code><a href="./src/resources/shared.ts">SandboxEgressRestrictedErrorDetails</a></code>
- <code><a href="./src/resources/shared.ts">SkillNameTakenErrorDetails</a></code>
- <code><a href="./src/resources/shared.ts">StorageNotReadyErrorDetails</a></code>
- <code><a href="./src/resources/shared.ts">UnsupportedCharsetErrorDetails</a></code>
- <code><a href="./src/resources/shared.ts">WorkspaceHumanReviewDisabledErrorDetails</a></code>
- <code><a href="./src/resources/shared.ts">AuthenticationError</a></code>
- <code><a href="./src/resources/shared.ts">InvalidRequestError</a></code>
- <code><a href="./src/resources/shared.ts">BillingError</a></code>
- <code><a href="./src/resources/shared.ts">GatewayTimeoutError</a></code>
- <code><a href="./src/resources/shared.ts">NotFoundError</a></code>
- <code><a href="./src/resources/shared.ts">OverloadedError</a></code>
- <code><a href="./src/resources/shared.ts">PermissionError</a></code>
- <code><a href="./src/resources/shared.ts">RateLimitError</a></code>
- <code><a href="./src/resources/shared.ts">ClaudeCodeKeyCreatorNotMemberError</a></code>
- <code><a href="./src/resources/shared.ts">ClaudeCodeVersionTooOldError</a></code>
- <code><a href="./src/resources/shared.ts">CMEKKeyDisabledError</a></code>
- <code><a href="./src/resources/shared.ts">CMEKKeyNetworkBlockedError</a></code>
- <code><a href="./src/resources/shared.ts">CMEKNotApprovedError</a></code>
- <code><a href="./src/resources/shared.ts">InferenceGeoRequiredError</a></code>
- <code><a href="./src/resources/shared.ts">OrganizationOnHoldError</a></code>
- <code><a href="./src/resources/shared.ts">OrganizationTypeNotSupportedError</a></code>
- <code><a href="./src/resources/shared.ts">OrganizationURLFetchDisabledError</a></code>
- <code><a href="./src/resources/shared.ts">ParentOrganizationRequiredError</a></code>
- <code><a href="./src/resources/shared.ts">RequestBodyEncodingInvalidError</a></code>
- <code><a href="./src/resources/shared.ts">RequestBodyEncodingUnsupportedError</a></code>
- <code><a href="./src/resources/shared.ts">RequestJSONValuesLimitExceededError</a></code>
- <code><a href="./src/resources/shared.ts">UnsupportedCharsetError</a></code>
- <code><a href="./src/resources/shared.ts">WorkspaceHumanReviewDisabledError</a></code>
- <code><a href="./src/resources/shared.ts">LinkedOrganizationBillingUnavailableError</a></code>
- <code><a href="./src/resources/shared.ts">LinkedOrganizationSpendLimitReachedError</a></code>
- <code><a href="./src/resources/shared.ts">LinkedBillingRequiredError</a></code>
- <code><a href="./src/resources/shared.ts">OrganizationMediaURLsDisabledError</a></code>
- <code><a href="./src/resources/shared.ts">SandboxEgressRestrictedError</a></code>
- <code><a href="./src/resources/shared.ts">SkillNameTakenError</a></code>
- <code><a href="./src/resources/shared.ts">RequestBodyTooLargeAfterDecodingError</a></code>
- <code><a href="./src/resources/shared.ts">ContractSpendLimitReachedError</a></code>
- <code><a href="./src/resources/shared.ts">EnforcedSpendLimitReachedError</a></code>
- <code><a href="./src/resources/shared.ts">RampLimitExceededError</a></code>
- <code><a href="./src/resources/shared.ts">CMEKContextUnavailableError</a></code>
- <code><a href="./src/resources/shared.ts">CMEKKeyUnreachableError</a></code>
- <code><a href="./src/resources/shared.ts">StorageNotReadyError</a></code>
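
The `*ErrorObject` types above suggest a tagged union that callers narrow before acting on a failure. The sketch below shows one way to do that. The field names (`type`, `error`, `message`), the string tags, the subset of variants, and the `isRetryable` helper with its retry policy are assumptions for illustration. Check `src/resources/shared.ts` for the actual definitions.

```typescript
// Assumed, simplified stand-ins for the SDK types of the same name.
// Only four variants are modeled, and the fields and tags are assumptions.
type ErrorObject =
  | { type: 'invalid_request_error'; message: string }
  | { type: 'authentication_error'; message: string }
  | { type: 'rate_limit_error'; message: string }
  | { type: 'overloaded_error'; message: string };

interface ErrorResponse {
  type: 'error';
  error: ErrorObject;
}

// Hypothetical helper: treat capacity errors as transient, the rest as permanent.
function isRetryable(response: ErrorResponse): boolean {
  const err = response.error;
  switch (err.type) {
    case 'rate_limit_error':
    case 'overloaded_error':
      return true;
    case 'invalid_request_error':
    case 'authentication_error':
      return false;
    default: {
      // Fails to compile if a variant is added to the union but not handled above.
      const unhandled: never = err;
      throw new Error(`Unhandled error: ${JSON.stringify(unhandled)}`);
    }
  }
}

const overloadedResponse: ErrorResponse = {
  type: 'error',
  error: { type: 'overloaded_error', message: 'Overloaded' },
};
console.log(isRetryable(overloadedResponse)); // true
```

The `never` assignment turns a newly added variant into a compile-time error instead of a silent fall-through.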

# Messages
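
The streaming types in this section (`RawMessageStreamEvent`, `RawContentBlockDelta`, `TextDelta`, `InputJSONDelta`) can be hard to relate from their names alone. This minimal sketch shows how text deltas might be joined into a final string. The event tags, the trimmed field sets, the sample events, and the `collectText` helper are assumptions for illustration. Check `src/resources/messages/messages.ts` for the actual definitions.

```typescript
// Assumed, simplified stand-ins for the SDK types of the same name.
// The tags and fields are assumptions, and most payload fields are omitted.
type RawContentBlockDelta =
  | { type: 'text_delta'; text: string } // stands in for TextDelta
  | { type: 'input_json_delta'; partial_json: string }; // stands in for InputJSONDelta

type RawMessageStreamEvent =
  | { type: 'message_start' }
  | { type: 'content_block_start'; index: number }
  | { type: 'content_block_delta'; index: number; delta: RawContentBlockDelta }
  | { type: 'content_block_stop'; index: number }
  | { type: 'message_delta' }
  | { type: 'message_stop' };

// Hypothetical helper: concatenate text deltas in arrival order, ignoring all other events.
function collectText(events: RawMessageStreamEvent[]): string {
  let text = '';
  for (const ev of events) {
    if (ev.type === 'content_block_delta' && ev.delta.type === 'text_delta') {
      text += ev.delta.text;
    }
  }
  return text;
}

// Hypothetical sample stream containing one text block.
const sampleEvents: RawMessageStreamEvent[] = [
  { type: 'message_start' },
  { type: 'content_block_start', index: 0 },
  { type: 'content_block_delta', index: 0, delta: { type: 'text_delta', text: 'Hello, ' } },
  { type: 'content_block_delta', index: 0, delta: { type: 'text_delta', text: 'world' } },
  { type: 'content_block_stop', index: 0 },
  { type: 'message_delta' },
  { type: 'message_stop' },
];
console.log(collectText(sampleEvents)); // Hello, world
```

Checking both the event tag and the delta tag keeps partial JSON fragments out of the collected text.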

Types:

- <code><a href="./src/resources/messages/messages.ts">AssistantMessageParam</a></code>
- <code><a href="./src/resources/messages/messages.ts">AvailableToolsLimitExceededErrorDetails</a></code>
- <code><a href="./src/resources/messages/messages.ts">Base64ImageSource</a></code>
- <code><a href="./src/resources/messages/messages.ts">Base64PDFSource</a></code>
- <code><a href="./src/resources/messages/messages.ts">BashCodeExecutionOutputBlock</a></code>
- <code><a href="./src/resources/messages/messages.ts">BashCodeExecutionOutputBlockParam</a></code>
- <code><a href="./src/resources/messages/messages.ts">BashCodeExecutionResultBlock</a></code>
- <code><a href="./src/resources/messages/messages.ts">BashCodeExecutionResultBlockParam</a></code>
- <code><a href="./src/resources/messages/messages.ts">BashCodeExecutionToolResultBlock</a></code>
- <code><a href="./src/resources/messages/messages.ts">BashCodeExecutionToolResultBlockParam</a></code>
- <code><a href="./src/resources/messages/messages.ts">BashCodeExecutionToolResultErrorCode</a></code>
- <code><a href="./src/resources/messages/messages.ts">BashCodeExecutionToolResultErrorObject</a></code>
- <code><a href="./src/resources/messages/messages.ts">BashCodeExecutionToolResultErrorParam</a></code>
- <code><a href="./src/resources/messages/messages.ts">BrowserClickTarget</a></code>
- <code><a href="./src/resources/messages/messages.ts">BrowserCloseTabConfig</a></code>
- <code><a href="./src/resources/messages/messages.ts">BrowserCloseTabInput</a></code>
- <code><a href="./src/resources/messages/messages.ts">BrowserCloseTabToolUseBlock</a></code>
- <code><a href="./src/resources/messages/messages.ts">BrowserCoordinateTarget</a></code>
- <code><a href="./src/resources/messages/messages.ts">BrowserDoubleClickConfig</a></code>
- <code><a href="./src/resources/messages/messages.ts">BrowserDoubleClickInput</a></code>
- <code><a href="./src/resources/messages/messages.ts">BrowserDoubleClickToolUseBlock</a></code>
- <code><a href="./src/resources/messages/messages.ts">BrowserFileUploadConfig</a></code>
- <code><a href="./src/resources/messages/messages.ts">BrowserFileUploadInput</a></code>
- <code><a href="./src/resources/messages/messages.ts">BrowserFileUploadToolUseBlock</a></code>
- <code><a href="./src/resources/messages/messages.ts">BrowserFindConfig</a></code>
- <code><a href="./src/resources/messages/messages.ts">BrowserFindInput</a></code>
- <code><a href="./src/resources/messages/messages.ts">BrowserFindToolUseBlock</a></code>
- <code><a href="./src/resources/messages/messages.ts">BrowserFormInputConfig</a></code>
- <code><a href="./src/resources/messages/messages.ts">BrowserFormInputInput</a></code>
- <code><a href="./src/resources/messages/messages.ts">BrowserFormInputToolUseBlock</a></code>
- <code><a href="./src/resources/messages/messages.ts">BrowserFormInputValue</a></code>
- <code><a href="./src/resources/messages/messages.ts">BrowserGetPageTextConfig</a></code>
- <code><a href="./src/resources/messages/messages.ts">BrowserGetPageTextInput</a></code>
- <code><a href="./src/resources/messages/messages.ts">BrowserGetPageTextToolUseBlock</a></code>
- <code><a href="./src/resources/messages/messages.ts">BrowserHoldKeyConfig</a></code>
- <code><a href="./src/resources/messages/messages.ts">BrowserHoldKeyInput</a></code>
- <code><a href="./src/resources/messages/messages.ts">BrowserHoldKeyToolUseBlock</a></code>
- <code><a href="./src/resources/messages/messages.ts">BrowserHoverConfig</a></code>
- <code><a href="./src/resources/messages/messages.ts">BrowserHoverInput</a></code>
- <code><a href="./src/resources/messages/messages.ts">BrowserHoverToolUseBlock</a></code>
- <code><a href="./src/resources/messages/messages.ts">BrowserJavascriptExecConfig</a></code>
- <code><a href="./src/resources/messages/messages.ts">BrowserJavascriptExecInput</a></code>
- <code><a href="./src/resources/messages/messages.ts">BrowserJavascriptExecToolUseBlock</a></code>
- <code><a href="./src/resources/messages/messages.ts">BrowserKeyConfig</a></code>
- <code><a href="./src/resources/messages/messages.ts">BrowserKeyInput</a></code>
- <code><a href="./src/resources/messages/messages.ts">BrowserKeyToolUseBlock</a></code>
- <code><a href="./src/resources/messages/messages.ts">BrowserLeftClickConfig</a></code>
- <code><a href="./src/resources/messages/messages.ts">BrowserLeftClickDragConfig</a></code>
- <code><a href="./src/resources/messages/messages.ts">BrowserLeftClickDragInput</a></code>
- <code><a href="./src/resources/messages/messages.ts">BrowserLeftClickDragToolUseBlock</a></code>
- <code><a href="./src/resources/messages/messages.ts">BrowserLeftClickInput</a></code>
- <code><a href="./src/resources/messages/messages.ts">BrowserLeftClickToolUseBlock</a></code>
- <code><a href="./src/resources/messages/messages.ts">BrowserLeftMouseDownConfig</a></code>
- <code><a href="./src/resources/messages/messages.ts">BrowserLeftMouseDownInput</a></code>
- <code><a href="./src/resources/messages/messages.ts">BrowserLeftMouseDownToolUseBlock</a></code>
- <code><a href="./src/resources/messages/messages.ts">BrowserLeftMouseUpConfig</a></code>
- <code><a href="./src/resources/messages/messages.ts">BrowserLeftMouseUpInput</a></code>
- <code><a href="./src/resources/messages/messages.ts">BrowserLeftMouseUpToolUseBlock</a></code>
- <code><a href="./src/resources/messages/messages.ts">BrowserListTabsConfig</a></code>
- <code><a href="./src/resources/messages/messages.ts">BrowserListTabsInput</a></code>
- <code><a href="./src/resources/messages/messages.ts">BrowserListTabsToolUseBlock</a></code>
- <code><a href="./src/resources/messages/messages.ts">BrowserMemberInput</a></code>
- <code><a href="./src/resources/messages/messages.ts">BrowserMemberName</a></code>
- <code><a href="./src/resources/messages/messages.ts">BrowserMiddleClickConfig</a></code>
- <code><a href="./src/resources/messages/messages.ts">BrowserMiddleClickInput</a></code>
- <code><a href="./src/resources/messages/messages.ts">BrowserMiddleClickToolUseBlock</a></code>
- <code><a href="./src/resources/messages/messages.ts">BrowserMouseMoveConfig</a></code>
- <code><a href="./src/resources/messages/messages.ts">BrowserMouseMoveInput</a></code>
- <code><a href="./src/resources/messages/messages.ts">BrowserMouseMoveToolUseBlock</a></code>
- <code><a href="./src/resources/messages/messages.ts">BrowserNavigateConfig</a></code>
- <code><a href="./src/resources/messages/messages.ts">BrowserNavigateInput</a></code>
- <code><a href="./src/resources/messages/messages.ts">BrowserNavigateToolUseBlock</a></code>
- <code><a href="./src/resources/messages/messages.ts">BrowserNewTabConfig</a></code>
- <code><a href="./src/resources/messages/messages.ts">BrowserNewTabInput</a></code>
- <code><a href="./src/resources/messages/messages.ts">BrowserNewTabToolUseBlock</a></code>
- <code><a href="./src/resources/messages/messages.ts">BrowserReadConsoleConfig</a></code>
- <code><a href="./src/resources/messages/messages.ts">BrowserReadConsoleInput</a></code>
- <code><a href="./src/resources/messages/messages.ts">BrowserReadConsoleToolUseBlock</a></code>
- <code><a href="./src/resources/messages/messages.ts">BrowserReadNetworkConfig</a></code>
- <code><a href="./src/resources/messages/messages.ts">BrowserReadNetworkInput</a></code>
- <code><a href="./src/resources/messages/messages.ts">BrowserReadNetworkToolUseBlock</a></code>
- <code><a href="./src/resources/messages/messages.ts">BrowserReadPageConfig</a></code>
- <code><a href="./src/resources/messages/messages.ts">BrowserReadPageFilter</a></code>
- <code><a href="./src/resources/messages/messages.ts">BrowserReadPageInput</a></code>
- <code><a href="./src/resources/messages/messages.ts">BrowserReadPageToolUseBlock</a></code>
- <code><a href="./src/resources/messages/messages.ts">BrowserRefTarget</a></code>
- <code><a href="./src/resources/messages/messages.ts">BrowserRightClickConfig</a></code>
- <code><a href="./src/resources/messages/messages.ts">BrowserRightClickInput</a></code>
- <code><a href="./src/resources/messages/messages.ts">BrowserRightClickToolUseBlock</a></code>
- <code><a href="./src/resources/messages/messages.ts">BrowserScreenshotConfig</a></code>
- <code><a href="./src/resources/messages/messages.ts">BrowserScreenshotInput</a></code>
- <code><a href="./src/resources/messages/messages.ts">BrowserScreenshotToolUseBlock</a></code>
- <code><a href="./src/resources/messages/messages.ts">BrowserScrollConfig</a></code>
- <code><a href="./src/resources/messages/messages.ts">BrowserScrollDirection</a></code>
- <code><a href="./src/resources/messages/messages.ts">BrowserScrollInput</a></code>
- <code><a href="./src/resources/messages/messages.ts">BrowserScrollToConfig</a></code>
- <code><a href="./src/resources/messages/messages.ts">BrowserScrollToInput</a></code>
- <code><a href="./src/resources/messages/messages.ts">BrowserScrollToToolUseBlock</a></code>
- <code><a href="./src/resources/messages/messages.ts">BrowserScrollToolUseBlock</a></code>
- <code><a href="./src/resources/messages/messages.ts">BrowserStateBlockParam</a></code>
- <code><a href="./src/resources/messages/messages.ts">BrowserStateChange</a></code>
- <code><a href="./src/resources/messages/messages.ts">BrowserStateChangeDownloadCompleted</a></code>
- <code><a href="./src/resources/messages/messages.ts">BrowserStateChangeDownloadFailed</a></code>
- <code><a href="./src/resources/messages/messages.ts">BrowserStateChangeDownloadStarted</a></code>
- <code><a href="./src/resources/messages/messages.ts">BrowserStateChangeTabOpened</a></code>
- <code><a href="./src/resources/messages/messages.ts">BrowserStateTabEntry</a></code>
- <code><a href="./src/resources/messages/messages.ts">BrowserSwitchTabConfig</a></code>
- <code><a href="./src/resources/messages/messages.ts">BrowserSwitchTabInput</a></code>
- <code><a href="./src/resources/messages/messages.ts">BrowserSwitchTabToolUseBlock</a></code>
- <code><a href="./src/resources/messages/messages.ts">BrowserToolUseBlock</a></code>
- <code><a href="./src/resources/messages/messages.ts">BrowserToolset20260801</a></code>
- <code><a href="./src/resources/messages/messages.ts">BrowserToolsetConfigs</a></code>
- <code><a href="./src/resources/messages/messages.ts">BrowserTripleClickConfig</a></code>
- <code><a href="./src/resources/messages/messages.ts">BrowserTripleClickInput</a></code>
- <code><a href="./src/resources/messages/messages.ts">BrowserTripleClickToolUseBlock</a></code>
- <code><a href="./src/resources/messages/messages.ts">BrowserTypeConfig</a></code>
- <code><a href="./src/resources/messages/messages.ts">BrowserTypeInput</a></code>
- <code><a href="./src/resources/messages/messages.ts">BrowserTypeToolUseBlock</a></code>
- <code><a href="./src/resources/messages/messages.ts">BrowserWaitConfig</a></code>
- <code><a href="./src/resources/messages/messages.ts">BrowserWaitInput</a></code>
- <code><a href="./src/resources/messages/messages.ts">BrowserWaitToolUseBlock</a></code>
- <code><a href="./src/resources/messages/messages.ts">BrowserZoomConfig</a></code>
- <code><a href="./src/resources/messages/messages.ts">BrowserZoomInput</a></code>
- <code><a href="./src/resources/messages/messages.ts">BrowserZoomToolUseBlock</a></code>
- <code><a href="./src/resources/messages/messages.ts">CacheControlEphemeral</a></code>
- <code><a href="./src/resources/messages/messages.ts">CacheCreation</a></code>
- <code><a href="./src/resources/messages/messages.ts">CacheMissMessagesChanged</a></code>
- <code><a href="./src/resources/messages/messages.ts">CacheMissModelChanged</a></code>
- <code><a href="./src/resources/messages/messages.ts">CacheMissPreviousMessageNotFound</a></code>
- <code><a href="./src/resources/messages/messages.ts">CacheMissReason</a></code>
- <code><a href="./src/resources/messages/messages.ts">CacheMissSystemChanged</a></code>
- <code><a href="./src/resources/messages/messages.ts">CacheMissToolsChanged</a></code>
- <code><a href="./src/resources/messages/messages.ts">CacheMissUnavailable</a></code>
- <code><a href="./src/resources/messages/messages.ts">CitationCharLocation</a></code>
- <code><a href="./src/resources/messages/messages.ts">CitationCharLocationParam</a></code>
- <code><a href="./src/resources/messages/messages.ts">CitationContentBlockLocation</a></code>
- <code><a href="./src/resources/messages/messages.ts">CitationContentBlockLocationParam</a></code>
- <code><a href="./src/resources/messages/messages.ts">CitationPageLocation</a></code>
- <code><a href="./src/resources/messages/messages.ts">CitationPageLocationParam</a></code>
- <code><a href="./src/resources/messages/messages.ts">CitationSearchResultLocationParam</a></code>
- <code><a href="./src/resources/messages/messages.ts">CitationWebSearchResultLocationParam</a></code>
- <code><a href="./src/resources/messages/messages.ts">CitationsConfig</a></code>
- <code><a href="./src/resources/messages/messages.ts">CitationsConfigParam</a></code>
- <code><a href="./src/resources/messages/messages.ts">CitationsDelta</a></code>
- <code><a href="./src/resources/messages/messages.ts">CitationsSearchResultLocation</a></code>
- <code><a href="./src/resources/messages/messages.ts">CitationsWebSearchResultLocation</a></code>
- <code><a href="./src/resources/messages/messages.ts">ClientToolUnion</a></code>
- <code><a href="./src/resources/messages/messages.ts">CodeExecutionOutputBlock</a></code>
- <code><a href="./src/resources/messages/messages.ts">CodeExecutionOutputBlockParam</a></code>
- <code><a href="./src/resources/messages/messages.ts">CodeExecutionResultBlock</a></code>
- <code><a href="./src/resources/messages/messages.ts">CodeExecutionResultBlockParam</a></code>
- <code><a href="./src/resources/messages/messages.ts">CodeExecutionTool20250522</a></code>
- <code><a href="./src/resources/messages/messages.ts">CodeExecutionTool20250825</a></code>
- <code><a href="./src/resources/messages/messages.ts">CodeExecutionTool20260120</a></code>
- <code><a href="./src/resources/messages/messages.ts">CodeExecutionTool20260521</a></code>
- <code><a href="./src/resources/messages/messages.ts">CodeExecutionToolResultBlock</a></code>
- <code><a href="./src/resources/messages/messages.ts">CodeExecutionToolResultBlockContent</a></code>
- <code><a href="./src/resources/messages/messages.ts">CodeExecutionToolResultBlockParam</a></code>
- <code><a href="./src/resources/messages/messages.ts">CodeExecutionToolResultBlockParamContent</a></code>
- <code><a href="./src/resources/messages/messages.ts">CodeExecutionToolResultErrorCode</a></code>
- <code><a href="./src/resources/messages/messages.ts">CodeExecutionToolResultErrorObject</a></code>
- <code><a href="./src/resources/messages/messages.ts">CodeExecutionToolResultErrorParam</a></code>
- <code><a href="./src/resources/messages/messages.ts">CompactionBlockAmbiguousErrorDetails</a></code>
- <code><a href="./src/resources/messages/messages.ts">CompactionBlockMisplacedErrorDetails</a></code>
- <code><a href="./src/resources/messages/messages.ts">CompactionContentMismatchErrorDetails</a></code>
- <code><a href="./src/resources/messages/messages.ts">CompactionIncompleteTurnErrorDetails</a></code>
- <code><a href="./src/resources/messages/messages.ts">CompactionNothingToSummarizeErrorDetails</a></code>
- <code><a href="./src/resources/messages/messages.ts">CompactionSignatureInvalidErrorDetails</a></code>
- <code><a href="./src/resources/messages/messages.ts">CompactionTooManyToolReferencesErrorDetails</a></code>
- <code><a href="./src/resources/messages/messages.ts">CompactionToolChangesMismatchErrorDetails</a></code>
- <code><a href="./src/resources/messages/messages.ts">CompactionUnavailableErrorDetails</a></code>
- <code><a href="./src/resources/messages/messages.ts">ComputerCursorPositionConfig</a></code>
- <code><a href="./src/resources/messages/messages.ts">ComputerCursorPositionInput</a></code>
- <code><a href="./src/resources/messages/messages.ts">ComputerCursorPositionToolUseBlock</a></code>
- <code><a href="./src/resources/messages/messages.ts">ComputerDoubleClickConfig</a></code>
- <code><a href="./src/resources/messages/messages.ts">ComputerDoubleClickInput</a></code>
- <code><a href="./src/resources/messages/messages.ts">ComputerDoubleClickToolUseBlock</a></code>
- <code><a href="./src/resources/messages/messages.ts">ComputerHoldKeyConfig</a></code>
- <code><a href="./src/resources/messages/messages.ts">ComputerHoldKeyInput</a></code>
- <code><a href="./src/resources/messages/messages.ts">ComputerHoldKeyToolUseBlock</a></code>
- <code><a href="./src/resources/messages/messages.ts">ComputerKeyConfig</a></code>
- <code><a href="./src/resources/messages/messages.ts">ComputerKeyInput</a></code>
- <code><a href="./src/resources/messages/messages.ts">ComputerKeyToolUseBlock</a></code>
- <code><a href="./src/resources/messages/messages.ts">ComputerLeftClickConfig</a></code>
- <code><a href="./src/resources/messages/messages.ts">ComputerLeftClickDragConfig</a></code>
- <code><a href="./src/resources/messages/messages.ts">ComputerLeftClickDragInput</a></code>
- <code><a href="./src/resources/messages/messages.ts">ComputerLeftClickDragToolUseBlock</a></code>
- <code><a href="./src/resources/messages/messages.ts">ComputerLeftClickInput</a></code>
- <code><a href="./src/resources/messages/messages.ts">ComputerLeftClickToolUseBlock</a></code>
- <code><a href="./src/resources/messages/messages.ts">ComputerLeftMouseDownConfig</a></code>
- <code><a href="./src/resources/messages/messages.ts">ComputerLeftMouseDownInput</a></code>
- <code><a href="./src/resources/messages/messages.ts">ComputerLeftMouseDownToolUseBlock</a></code>
- <code><a href="./src/resources/messages/messages.ts">ComputerLeftMouseUpConfig</a></code>
- <code><a href="./src/resources/messages/messages.ts">ComputerLeftMouseUpInput</a></code>
- <code><a href="./src/resources/messages/messages.ts">ComputerLeftMouseUpToolUseBlock</a></code>
- <code><a href="./src/resources/messages/messages.ts">ComputerMemberInput</a></code>
- <code><a href="./src/resources/messages/messages.ts">ComputerMemberName</a></code>
- <code><a href="./src/resources/messages/messages.ts">ComputerMiddleClickConfig</a></code>
- <code><a href="./src/resources/messages/messages.ts">ComputerMiddleClickInput</a></code>
- <code><a href="./src/resources/messages/messages.ts">ComputerMiddleClickToolUseBlock</a></code>
- <code><a href="./src/resources/messages/messages.ts">ComputerMouseMoveConfig</a></code>
- <code><a href="./src/resources/messages/messages.ts">ComputerMouseMoveInput</a></code>
- <code><a href="./src/resources/messages/messages.ts">ComputerMouseMoveToolUseBlock</a></code>
- <code><a href="./src/resources/messages/messages.ts">ComputerRightClickConfig</a></code>
- <code><a href="./src/resources/messages/messages.ts">ComputerRightClickInput</a></code>
- <code><a href="./src/resources/messages/messages.ts">ComputerRightClickToolUseBlock</a></code>
- <code><a href="./src/resources/messages/messages.ts">ComputerScreenshotConfig</a></code>
- <code><a href="./src/resources/messages/messages.ts">ComputerScreenshotInput</a></code>
- <code><a href="./src/resources/messages/messages.ts">ComputerScreenshotToolUseBlock</a></code>
- <code><a href="./src/resources/messages/messages.ts">ComputerScrollConfig</a></code>
- <code><a href="./src/resources/messages/messages.ts">ComputerScrollDirection</a></code>
- <code><a href="./src/resources/messages/messages.ts">ComputerScrollInput</a></code>
- <code><a href="./src/resources/messages/messages.ts">ComputerScrollToolUseBlock</a></code>
- <code><a href="./src/resources/messages/messages.ts">ComputerToolUseBlock</a></code>
- <code><a href="./src/resources/messages/messages.ts">ComputerToolset20260801</a></code>
- <code><a href="./src/resources/messages/messages.ts">ComputerToolsetConfigs</a></code>
- <code><a href="./src/resources/messages/messages.ts">ComputerTripleClickConfig</a></code>
- <code><a href="./src/resources/messages/messages.ts">ComputerTripleClickInput</a></code>
- <code><a href="./src/resources/messages/messages.ts">ComputerTripleClickToolUseBlock</a></code>
- <code><a href="./src/resources/messages/messages.ts">ComputerTypeConfig</a></code>
- <code><a href="./src/resources/messages/messages.ts">ComputerTypeInput</a></code>
- <code><a href="./src/resources/messages/messages.ts">ComputerTypeToolUseBlock</a></code>
- <code><a href="./src/resources/messages/messages.ts">ComputerWaitConfig</a></code>
- <code><a href="./src/resources/messages/messages.ts">ComputerWaitInput</a></code>
- <code><a href="./src/resources/messages/messages.ts">ComputerWaitToolUseBlock</a></code>
- <code><a href="./src/resources/messages/messages.ts">ComputerZoomConfig</a></code>
- <code><a href="./src/resources/messages/messages.ts">ComputerZoomInput</a></code>
- <code><a href="./src/resources/messages/messages.ts">ComputerZoomToolUseBlock</a></code>
- <code><a href="./src/resources/messages/messages.ts">Container</a></code>
- <code><a href="./src/resources/messages/messages.ts">ContainerParams</a></code>
- <code><a href="./src/resources/messages/messages.ts">ContainerSkill</a></code>
- <code><a href="./src/resources/messages/messages.ts">ContainerUploadBlock</a></code>
- <code><a href="./src/resources/messages/messages.ts">ContainerUploadBlockParam</a></code>
- <code><a href="./src/resources/messages/messages.ts">ContentBlock</a></code>
- <code><a href="./src/resources/messages/messages.ts">ContentBlockParam</a></code>
- <code><a href="./src/resources/messages/messages.ts">ContentBlockSource</a></code>
- <code><a href="./src/resources/messages/messages.ts">ContentBlockSourceContent</a></code>
- <code><a href="./src/resources/messages/messages.ts">ContentBlockStartEvent</a></code>
- <code><a href="./src/resources/messages/messages.ts">ContentBlockStopEvent</a></code>
- <code><a href="./src/resources/messages/messages.ts">Diagnostics</a></code>
- <code><a href="./src/resources/messages/messages.ts">DiagnosticsParam</a></code>
- <code><a href="./src/resources/messages/messages.ts">DirectCaller</a></code>
- <code><a href="./src/resources/messages/messages.ts">DocumentBlock</a></code>
- <code><a href="./src/resources/messages/messages.ts">DocumentBlockParam</a></code>
- <code><a href="./src/resources/messages/messages.ts">DocumentTextLimitExceededErrorDetails</a></code>
- <code><a href="./src/resources/messages/messages.ts">EncryptedCodeExecutionResultBlock</a></code>
- <code><a href="./src/resources/messages/messages.ts">EncryptedCodeExecutionResultBlockParam</a></code>
- <code><a href="./src/resources/messages/messages.ts">FileDocumentSource</a></code>
- <code><a href="./src/resources/messages/messages.ts">FileImageSource</a></code>
- <code><a href="./src/resources/messages/messages.ts">ImageBlockParam</a></code>
- <code><a href="./src/resources/messages/messages.ts">ImageDimensionsTooLargeErrorDetails</a></code>
- <code><a href="./src/resources/messages/messages.ts">ImageTransformationsParam</a></code>
- <code><a href="./src/resources/messages/messages.ts">InputJSONDelta</a></code>
- <code><a href="./src/resources/messages/messages.ts">JSONOutputFormat</a></code>
- <code><a href="./src/resources/messages/messages.ts">MediaDownloadFailedErrorDetails</a></code>
- <code><a href="./src/resources/messages/messages.ts">MediaProcessingFailedErrorDetails</a></code>
- <code><a href="./src/resources/messages/messages.ts">MemoryTool20250818</a></code>
- <code><a href="./src/resources/messages/messages.ts">Message</a></code>
- <code><a href="./src/resources/messages/messages.ts">MessageContentParam</a></code>
- <code><a href="./src/resources/messages/messages.ts">MessageCountTokensTool</a></code>
- <code><a href="./src/resources/messages/messages.ts">MessageCreateParamsContainer</a></code>
- <code><a href="./src/resources/messages/messages.ts">MessageDeltaEvent</a></code>
- <code><a href="./src/resources/messages/messages.ts">MessageDeltaUsage</a></code>
- <code><a href="./src/resources/messages/messages.ts">MessageParam</a></code>
- <code><a href="./src/resources/messages/messages.ts">MessageTokensCount</a></code>
- <code><a href="./src/resources/messages/messages.ts">Metadata</a></code>
- <code><a href="./src/resources/messages/messages.ts">Model</a></code>
- <code><a href="./src/resources/messages/messages.ts">OutputConfig</a></code>
- <code><a href="./src/resources/messages/messages.ts">OutputTokensDetails</a></code>
- <code><a href="./src/resources/messages/messages.ts">PlainTextSource</a></code>
- <code><a href="./src/resources/messages/messages.ts">RawContentBlockDelta</a></code>
- <code><a href="./src/resources/messages/messages.ts">RawContentBlockDeltaEvent</a></code>
- <code><a href="./src/resources/messages/messages.ts">RawContentBlockStartEvent</a></code>
- <code><a href="./src/resources/messages/messages.ts">RawContentBlockStopEvent</a></code>
- <code><a href="./src/resources/messages/messages.ts">RawMessageDeltaEvent</a></code>
- <code><a href="./src/resources/messages/messages.ts">RawMessageStartEvent</a></code>
- <code><a href="./src/resources/messages/messages.ts">RawMessageStopEvent</a></code>
- <code><a href="./src/resources/messages/messages.ts">RawMessageStreamEvent</a></code>
- <code><a href="./src/resources/messages/messages.ts">RedactedThinkingBlock</a></code>
- <code><a href="./src/resources/messages/messages.ts">RedactedThinkingBlockParam</a></code>
- <code><a href="./src/resources/messages/messages.ts">RefusalStopDetails</a></code>
- <code><a href="./src/resources/messages/messages.ts">SchemaCompilationRateLimitExceededErrorDetails</a></code>
- <code><a href="./src/resources/messages/messages.ts">SearchResultBlockParam</a></code>
- <code><a href="./src/resources/messages/messages.ts">ServerToolCaller</a></code>
- <code><a href="./src/resources/messages/messages.ts">ServerToolCaller20260120</a></code>
- <code><a href="./src/resources/messages/messages.ts">ServerToolUsage</a></code>
- <code><a href="./src/resources/messages/messages.ts">ServerToolUseBlock</a></code>
- <code><a href="./src/resources/messages/messages.ts">ServerToolUseBlockParam</a></code>
- <code><a href="./src/resources/messages/messages.ts">SignatureDelta</a></code>
- <code><a href="./src/resources/messages/messages.ts">SkillParams</a></code>
- <code><a href="./src/resources/messages/messages.ts">StopReason</a></code>
- <code><a href="./src/resources/messages/messages.ts">SystemMessageParam</a></code>
- <code><a href="./src/resources/messages/messages.ts">TextBlock</a></code>
- <code><a href="./src/resources/messages/messages.ts">TextBlockParam</a></code>
- <code><a href="./src/resources/messages/messages.ts">TextCitation</a></code>
- <code><a href="./src/resources/messages/messages.ts">TextCitationParam</a></code>
- <code><a href="./src/resources/messages/messages.ts">TextDelta</a></code>
- <code><a href="./src/resources/messages/messages.ts">TextEditorCodeExecutionCreateResultBlock</a></code>
- <code><a href="./src/resources/messages/messages.ts">TextEditorCodeExecutionCreateResultBlockParam</a></code>
- <code><a href="./src/resources/messages/messages.ts">TextEditorCodeExecutionStrReplaceResultBlock</a></code>
- <code><a href="./src/resources/messages/messages.ts">TextEditorCodeExecutionStrReplaceResultBlockParam</a></code>
- <code><a href="./src/resources/messages/messages.ts">TextEditorCodeExecutionToolResultBlock</a></code>
- <code><a href="./src/resources/messages/messages.ts">TextEditorCodeExecutionToolResultBlockParam</a></code>
- <code><a href="./src/resources/messages/messages.ts">TextEditorCodeExecutionToolResultErrorCode</a></code>
- <code><a href="./src/resources/messages/messages.ts">TextEditorCodeExecutionToolResultErrorObject</a></code>
- <code><a href="./src/resources/messages/messages.ts">TextEditorCodeExecutionToolResultErrorParam</a></code>
- <code><a href="./src/resources/messages/messages.ts">TextEditorCodeExecutionViewResultBlock</a></code>
- <code><a href="./src/resources/messages/messages.ts">TextEditorCodeExecutionViewResultBlockParam</a></code>
- <code><a href="./src/resources/messages/messages.ts">ThinkingBlock</a></code>
- <code><a href="./src/resources/messages/messages.ts">ThinkingBlockParam</a></code>
- <code><a href="./src/resources/messages/messages.ts">ThinkingConfigAdaptive</a></code>
- <code><a href="./src/resources/messages/messages.ts">ThinkingConfigBetweenTools</a></code>
- <code><a href="./src/resources/messages/messages.ts">ThinkingConfigDisabled</a></code>
- <code><a href="./src/resources/messages/messages.ts">ThinkingConfigEnabled</a></code>
- <code><a href="./src/resources/messages/messages.ts">ThinkingConfigParam</a></code>
- <code><a href="./src/resources/messages/messages.ts">ThinkingDelta</a></code>
- <code><a href="./src/resources/messages/messages.ts">ThreadAlreadyContinuedErrorDetails</a></code>
- <code><a href="./src/resources/messages/messages.ts">ThreadContinueInFlightErrorDetails</a></code>
- <code><a href="./src/resources/messages/messages.ts">ThreadFingerprintMismatchErrorDetails</a></code>
- <code><a href="./src/resources/messages/messages.ts">ThreadNotFoundErrorDetails</a></code>
- <code><a href="./src/resources/messages/messages.ts">ThreadUnsupportedFeatureName</a></code>
- <code><a href="./src/resources/messages/messages.ts">ThreadUnsupportedRequestErrorDetails</a></code>
- <code><a href="./src/resources/messages/messages.ts">Tool</a></code>
- <code><a href="./src/resources/messages/messages.ts">ToolBash20250124</a></code>
- <code><a href="./src/resources/messages/messages.ts">ToolChoice</a></code>
- <code><a href="./src/resources/messages/messages.ts">ToolChoiceAny</a></code>
- <code><a href="./src/resources/messages/messages.ts">ToolChoiceAuto</a></code>
- <code><a href="./src/resources/messages/messages.ts">ToolChoiceNone</a></code>
- <code><a href="./src/resources/messages/messages.ts">ToolChoiceTool</a></code>
- <code><a href="./src/resources/messages/messages.ts">ToolNameConflictErrorDetails</a></code>
- <code><a href="./src/resources/messages/messages.ts">ToolReferenceBlock</a></code>
- <code><a href="./src/resources/messages/messages.ts">ToolReferenceBlockParam</a></code>
- <code><a href="./src/resources/messages/messages.ts">ToolReferenceUnresolvedErrorDetails</a></code>
- <code><a href="./src/resources/messages/messages.ts">ToolResultBlockParam</a></code>
- <code><a href="./src/resources/messages/messages.ts">ToolSearchToolBm25_20251119</a></code>
- <code><a href="./src/resources/messages/messages.ts">ToolSearchToolRegex20251119</a></code>
- <code><a href="./src/resources/messages/messages.ts">ToolSearchToolResultBlock</a></code>
- <code><a href="./src/resources/messages/messages.ts">ToolSearchToolResultBlockParam</a></code>
- <code><a href="./src/resources/messages/messages.ts">ToolSearchToolResultErrorCode</a></code>
- <code><a href="./src/resources/messages/messages.ts">ToolSearchToolResultErrorObject</a></code>
- <code><a href="./src/resources/messages/messages.ts">ToolSearchToolResultErrorParam</a></code>
- <code><a href="./src/resources/messages/messages.ts">ToolSearchToolSearchResultBlock</a></code>
- <code><a href="./src/resources/messages/messages.ts">ToolSearchToolSearchResultBlockParam</a></code>
- <code><a href="./src/resources/messages/messages.ts">ToolTextEditor20250124</a></code>
- <code><a href="./src/resources/messages/messages.ts">ToolTextEditor20250429</a></code>
- <code><a href="./src/resources/messages/messages.ts">ToolTextEditor20250728</a></code>
- <code><a href="./src/resources/messages/messages.ts">ToolUnion</a></code>
- <code><a href="./src/resources/messages/messages.ts">ToolUseBlock</a></code>
- <code><a href="./src/resources/messages/messages.ts">ToolUseBlockParam</a></code>
- <code><a href="./src/resources/messages/messages.ts">ToolUseCaller</a></code>
- <code><a href="./src/resources/messages/messages.ts">ToolsetToolUseBlock</a></code>
- <code><a href="./src/resources/messages/messages.ts">URLImageSource</a></code>
- <code><a href="./src/resources/messages/messages.ts">URLPDFSource</a></code>
- <code><a href="./src/resources/messages/messages.ts">Usage</a></code>
- <code><a href="./src/resources/messages/messages.ts">UserLocation</a></code>
- <code><a href="./src/resources/messages/messages.ts">UserMessageParam</a></code>
- <code><a href="./src/resources/messages/messages.ts">WaitTool20261101</a></code>
- <code><a href="./src/resources/messages/messages.ts">WebFetchBlock</a></code>
- <code><a href="./src/resources/messages/messages.ts">WebFetchBlockParam</a></code>
- <code><a href="./src/resources/messages/messages.ts">WebFetchTool20250910</a></code>
- <code><a href="./src/resources/messages/messages.ts">WebFetchTool20260209</a></code>
- <code><a href="./src/resources/messages/messages.ts">WebFetchTool20260309</a></code>
- <code><a href="./src/resources/messages/messages.ts">WebFetchTool20260318</a></code>
- <code><a href="./src/resources/messages/messages.ts">WebFetchToolResultBlock</a></code>
- <code><a href="./src/resources/messages/messages.ts">WebFetchToolResultBlockParam</a></code>
- <code><a href="./src/resources/messages/messages.ts">WebFetchToolResultErrorBlock</a></code>
- <code><a href="./src/resources/messages/messages.ts">WebFetchToolResultErrorBlockParam</a></code>
- <code><a href="./src/resources/messages/messages.ts">WebFetchToolResultErrorCode</a></code>
- <code><a href="./src/resources/messages/messages.ts">WebFetchURLSourceAll</a></code>
- <code><a href="./src/resources/messages/messages.ts">WebFetchURLSourceExcept</a></code>
- <code><a href="./src/resources/messages/messages.ts">WebFetchURLSourceNone</a></code>
- <code><a href="./src/resources/messages/messages.ts">WebFetchURLSourceOnly</a></code>
- <code><a href="./src/resources/messages/messages.ts">WebFetchURLSourceToolReference</a></code>
- <code><a href="./src/resources/messages/messages.ts">WebFetchURLSources</a></code>
- <code><a href="./src/resources/messages/messages.ts">WebSearchResultBlock</a></code>
- <code><a href="./src/resources/messages/messages.ts">WebSearchResultBlockParam</a></code>
- <code><a href="./src/resources/messages/messages.ts">WebSearchTool20250305</a></code>
- <code><a href="./src/resources/messages/messages.ts">WebSearchTool20260209</a></code>
- <code><a href="./src/resources/messages/messages.ts">WebSearchTool20260318</a></code>
- <code><a href="./src/resources/messages/messages.ts">WebSearchToolRequestErrorObject</a></code>
- <code><a href="./src/resources/messages/messages.ts">WebSearchToolResultBlock</a></code>
- <code><a href="./src/resources/messages/messages.ts">WebSearchToolResultBlockContent</a></code>
- <code><a href="./src/resources/messages/messages.ts">WebSearchToolResultBlockParam</a></code>
- <code><a href="./src/resources/messages/messages.ts">WebSearchToolResultBlockParamContent</a></code>
- <code><a href="./src/resources/messages/messages.ts">WebSearchToolResultErrorCode</a></code>
- <code><a href="./src/resources/messages/messages.ts">WebSearchToolResultErrorObject</a></code>
- <code><a href="./src/resources/messages/messages.ts">WebSearchToolResultError</a></code>
- <code><a href="./src/resources/messages/messages.ts">WebSearchToolRequestError</a></code>
- <code><a href="./src/resources/messages/messages.ts">CodeExecutionToolResultError</a></code>
- <code><a href="./src/resources/messages/messages.ts">BashCodeExecutionToolResultError</a></code>
- <code><a href="./src/resources/messages/messages.ts">TextEditorCodeExecutionToolResultError</a></code>
- <code><a href="./src/resources/messages/messages.ts">ToolSearchToolResultError</a></code>
- <code><a href="./src/resources/messages/messages.ts">ResponseToolUseBlockUnion</a></code>
- <code><a href="./src/resources/messages/messages.ts">ResponseBrowserToolUseBlock</a></code>
- <code><a href="./src/resources/messages/messages.ts">ResponseBrowserCloseTabToolUseBlock</a></code>
- <code><a href="./src/resources/messages/messages.ts">ResponseBrowserDoubleClickToolUseBlock</a></code>
- <code><a href="./src/resources/messages/messages.ts">ResponseBrowserFileUploadToolUseBlock</a></code>
- <code><a href="./src/resources/messages/messages.ts">ResponseBrowserFindToolUseBlock</a></code>
- <code><a href="./src/resources/messages/messages.ts">ResponseBrowserFormInputToolUseBlock</a></code>
- <code><a href="./src/resources/messages/messages.ts">ResponseBrowserGetPageTextToolUseBlock</a></code>
- <code><a href="./src/resources/messages/messages.ts">ResponseBrowserHoldKeyToolUseBlock</a></code>
- <code><a href="./src/resources/messages/messages.ts">ResponseBrowserHoverToolUseBlock</a></code>
- <code><a href="./src/resources/messages/messages.ts">ResponseBrowserJavascriptExecToolUseBlock</a></code>
- <code><a href="./src/resources/messages/messages.ts">ResponseBrowserKeyToolUseBlock</a></code>
- <code><a href="./src/resources/messages/messages.ts">ResponseBrowserLeftClickDragToolUseBlock</a></code>
- <code><a href="./src/resources/messages/messages.ts">ResponseBrowserLeftClickToolUseBlock</a></code>
- <code><a href="./src/resources/messages/messages.ts">ResponseBrowserLeftMouseDownToolUseBlock</a></code>
- <code><a href="./src/resources/messages/messages.ts">ResponseBrowserLeftMouseUpToolUseBlock</a></code>
- <code><a href="./src/resources/messages/messages.ts">ResponseBrowserListTabsToolUseBlock</a></code>
- <code><a href="./src/resources/messages/messages.ts">ResponseBrowserMiddleClickToolUseBlock</a></code>
- <code><a href="./src/resources/messages/messages.ts">ResponseBrowserMouseMoveToolUseBlock</a></code>
- <code><a href="./src/resources/messages/messages.ts">ResponseBrowserNavigateToolUseBlock</a></code>
- <code><a href="./src/resources/messages/messages.ts">ResponseBrowserNewTabToolUseBlock</a></code>
- <code><a href="./src/resources/messages/messages.ts">ResponseBrowserReadConsoleToolUseBlock</a></code>
- <code><a href="./src/resources/messages/messages.ts">ResponseBrowserReadNetworkToolUseBlock</a></code>
- <code><a href="./src/resources/messages/messages.ts">ResponseBrowserReadPageToolUseBlock</a></code>
- <code><a href="./src/resources/messages/messages.ts">ResponseBrowserRightClickToolUseBlock</a></code>
- <code><a href="./src/resources/messages/messages.ts">ResponseBrowserScreenshotToolUseBlock</a></code>
- <code><a href="./src/resources/messages/messages.ts">ResponseBrowserScrollToToolUseBlock</a></code>
- <code><a href="./src/resources/messages/messages.ts">ResponseBrowserScrollToolUseBlock</a></code>
- <code><a href="./src/resources/messages/messages.ts">ResponseBrowserSwitchTabToolUseBlock</a></code>
- <code><a href="./src/resources/messages/messages.ts">ResponseBrowserTripleClickToolUseBlock</a></code>
- <code><a href="./src/resources/messages/messages.ts">ResponseBrowserTypeToolUseBlock</a></code>
- <code><a href="./src/resources/messages/messages.ts">ResponseBrowserWaitToolUseBlock</a></code>
- <code><a href="./src/resources/messages/messages.ts">ResponseBrowserZoomToolUseBlock</a></code>
- <code><a href="./src/resources/messages/messages.ts">ResponseComputerToolUseBlock</a></code>
- <code><a href="./src/resources/messages/messages.ts">ResponseComputerCursorPositionToolUseBlock</a></code>
- <code><a href="./src/resources/messages/messages.ts">ResponseComputerDoubleClickToolUseBlock</a></code>
- <code><a href="./src/resources/messages/messages.ts">ResponseComputerHoldKeyToolUseBlock</a></code>
- <code><a href="./src/resources/messages/messages.ts">ResponseComputerKeyToolUseBlock</a></code>
- <code><a href="./src/resources/messages/messages.ts">ResponseComputerLeftClickDragToolUseBlock</a></code>
- <code><a href="./src/resources/messages/messages.ts">ResponseComputerLeftClickToolUseBlock</a></code>
- <code><a href="./src/resources/messages/messages.ts">ResponseComputerLeftMouseDownToolUseBlock</a></code>
- <code><a href="./src/resources/messages/messages.ts">ResponseComputerLeftMouseUpToolUseBlock</a></code>
- <code><a href="./src/resources/messages/messages.ts">ResponseComputerMiddleClickToolUseBlock</a></code>
- <code><a href="./src/resources/messages/messages.ts">ResponseComputerMouseMoveToolUseBlock</a></code>
- <code><a href="./src/resources/messages/messages.ts">ResponseComputerRightClickToolUseBlock</a></code>
- <code><a href="./src/resources/messages/messages.ts">ResponseComputerScreenshotToolUseBlock</a></code>
- <code><a href="./src/resources/messages/messages.ts">ResponseComputerScrollToolUseBlock</a></code>
- <code><a href="./src/resources/messages/messages.ts">ResponseComputerTripleClickToolUseBlock</a></code>
- <code><a href="./src/resources/messages/messages.ts">ResponseComputerTypeToolUseBlock</a></code>
- <code><a href="./src/resources/messages/messages.ts">ResponseComputerWaitToolUseBlock</a></code>
- <code><a href="./src/resources/messages/messages.ts">ResponseComputerZoomToolUseBlock</a></code>
- <code><a href="./src/resources/messages/messages.ts">MessageStreamEvent</a></code>
- <code><a href="./src/resources/messages/messages.ts">MessageStartEvent</a></code>
- <code><a href="./src/resources/messages/messages.ts">MessageStopEvent</a></code>
- <code><a href="./src/resources/messages/messages.ts">ContentBlockStartEvent</a></code>
- <code><a href="./src/resources/messages/messages.ts">ContentBlockDeltaEvent</a></code>
- <code><a href="./src/resources/messages/messages.ts">ContentBlockStopEvent</a></code>
- <code><a href="./src/resources/messages/messages.ts">AvailableToolsLimitExceededError</a></code>
- <code><a href="./src/resources/messages/messages.ts">CompactionBlockAmbiguousError</a></code>
- <code><a href="./src/resources/messages/messages.ts">CompactionBlockMisplacedError</a></code>
- <code><a href="./src/resources/messages/messages.ts">CompactionContentMismatchError</a></code>
- <code><a href="./src/resources/messages/messages.ts">CompactionIncompleteTurnError</a></code>
- <code><a href="./src/resources/messages/messages.ts">CompactionNothingToSummarizeError</a></code>
- <code><a href="./src/resources/messages/messages.ts">CompactionSignatureInvalidError</a></code>
- <code><a href="./src/resources/messages/messages.ts">CompactionTooManyToolReferencesError</a></code>
- <code><a href="./src/resources/messages/messages.ts">CompactionToolChangesMismatchError</a></code>
- <code><a href="./src/resources/messages/messages.ts">DocumentTextLimitExceededError</a></code>
- <code><a href="./src/resources/messages/messages.ts">ImageDimensionsTooLargeError</a></code>
- <code><a href="./src/resources/messages/messages.ts">MediaDownloadFailedError</a></code>
- <code><a href="./src/resources/messages/messages.ts">MediaProcessingFailedError</a></code>
- <code><a href="./src/resources/messages/messages.ts">ThreadAlreadyContinuedError</a></code>
- <code><a href="./src/resources/messages/messages.ts">ThreadContinueInFlightError</a></code>
- <code><a href="./src/resources/messages/messages.ts">ThreadFingerprintMismatchError</a></code>
- <code><a href="./src/resources/messages/messages.ts">ThreadUnsupportedRequestError</a></code>
- <code><a href="./src/resources/messages/messages.ts">ToolNameConflictError</a></code>
- <code><a href="./src/resources/messages/messages.ts">ToolReferenceUnresolvedError</a></code>
- <code><a href="./src/resources/messages/messages.ts">ThreadNotFoundError</a></code>
- <code><a href="./src/resources/messages/messages.ts">SchemaCompilationRateLimitExceededError</a></code>
- <code><a href="./src/resources/messages/messages.ts">CompactionUnavailableError</a></code>

Methods:

- <code title="post /v1/messages">client.messages.<a href="./src/resources/messages/messages.ts">create</a>({ ...params }) -> Message</code>
- <code title="post /v1/messages/count_tokens">client.messages.<a href="./src/resources/messages/messages.ts">countTokens</a>({ ...params }) -> MessageTokensCount</code>
- <code>client.messages.<a href="./src/resources/messages.ts">stream</a>(body, options?) -> MessageStream</code>
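A minimal sketch of how these three methods might be combined: check the prompt size with `countTokens` before calling `create`, or accumulate text deltas from `stream`. The `*Like` interfaces and both helpers are hypothetical. The field names (`input_tokens`, `max_tokens`, `content_block_delta`, `text_delta`) are assumptions to verify against the linked source.

```typescript
// Hypothetical subsets of the SDK types; field names are assumptions.
interface PromptParams {
  model: string;
  messages: { role: 'user' | 'assistant'; content: string }[];
}
type CreateParams = PromptParams & { max_tokens: number };
interface StreamEventLike {
  type: string;
  delta?: { type?: string; text?: string };
}
interface MessagesLike {
  countTokens(params: PromptParams): Promise<{ input_tokens: number }>;
  create(params: CreateParams): Promise<{ content: { type: string; text?: string }[] }>;
  stream(body: CreateParams): AsyncIterable<StreamEventLike>;
}

// Hypothetical helper: refuse to send prompts that exceed an input budget.
async function askWithinBudget(
  messages: MessagesLike,
  params: PromptParams,
  maxInputTokens: number,
): Promise<string> {
  const { input_tokens } = await messages.countTokens(params);
  if (input_tokens > maxInputTokens) {
    throw new Error(`prompt uses ${input_tokens} tokens, budget is ${maxInputTokens}`);
  }
  const message = await messages.create({ ...params, max_tokens: 1024 });
  // Keep only text blocks; tool use and thinking blocks are skipped.
  return message.content
    .filter((block) => block.type === 'text')
    .map((block) => block.text ?? '')
    .join('');
}

// Hypothetical helper: concatenate the text deltas of a streamed response.
async function streamText(messages: MessagesLike, body: CreateParams): Promise<string> {
  let text = '';
  for await (const event of messages.stream(body)) {
    if (event.type === 'content_block_delta' && event.delta?.type === 'text_delta') {
      text += event.delta.text ?? '';
    }
  }
  return text;
}
```

Accepting a narrow interface rather than the whole client keeps the helpers easy to exercise with a stub in place of `client.messages`.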

## Batches

Types:

- <code><a href="./src/resources/messages/batches.ts">DeletedMessageBatch</a></code>
- <code><a href="./src/resources/messages/batches.ts">MessageBatch</a></code>
- <code><a href="./src/resources/messages/batches.ts">MessageBatchCanceledResult</a></code>
- <code><a href="./src/resources/messages/batches.ts">MessageBatchErroredResult</a></code>
- <code><a href="./src/resources/messages/batches.ts">MessageBatchExpiredResult</a></code>
- <code><a href="./src/resources/messages/batches.ts">MessageBatchIndividualResponse</a></code>
- <code><a href="./src/resources/messages/batches.ts">MessageBatchRequestCounts</a></code>
- <code><a href="./src/resources/messages/batches.ts">MessageBatchResult</a></code>
- <code><a href="./src/resources/messages/batches.ts">MessageBatchSucceededResult</a></code>

Methods:

- <code title="post /v1/messages/batches">client.messages.batches.<a href="./src/resources/messages/batches.ts">create</a>({ ...params }) -> MessageBatch</code>
- <code title="get /v1/messages/batches/{message_batch_id}">client.messages.batches.<a href="./src/resources/messages/batches.ts">retrieve</a>(messageBatchID, { ...params }) -> MessageBatch</code>
- <code title="get /v1/messages/batches">client.messages.batches.<a href="./src/resources/messages/batches.ts">list</a>({ ...params }) -> MessageBatchesPage</code>
- <code title="delete /v1/messages/batches/{message_batch_id}">client.messages.batches.<a href="./src/resources/messages/batches.ts">delete</a>(messageBatchID, { ...params }) -> DeletedMessageBatch</code>
- <code title="post /v1/messages/batches/{message_batch_id}/cancel">client.messages.batches.<a href="./src/resources/messages/batches.ts">cancel</a>(messageBatchID, { ...params }) -> MessageBatch</code>
- <code title="get /v1/messages/batches/{message_batch_id}/results">client.messages.batches.<a href="./src/resources/messages/batches.ts">results</a>(messageBatchID, { ...params }) -> MessageBatchIndividualResponse</code>
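One plausible batch lifecycle is `create`, poll with `retrieve`, then read `results`. This sketch assumes that `processing_status` reaches `'ended'`, that each request carries a `custom_id`, and that `results` resolves to an async iterable of `MessageBatchIndividualResponse` entries. The interfaces and `runBatch` are hypothetical.

```typescript
// Hypothetical subsets of the SDK types; field names are assumptions.
interface BatchRequestLike {
  custom_id: string;
  params: object;
}
interface BatchLike {
  id: string;
  processing_status: string;
}
interface BatchEntryLike {
  custom_id: string;
  result: { type: string };
}
interface BatchesLike {
  create(params: { requests: BatchRequestLike[] }): Promise<BatchLike>;
  retrieve(messageBatchID: string): Promise<BatchLike>;
  results(messageBatchID: string): Promise<AsyncIterable<BatchEntryLike>>;
}

// Hypothetical helper: returns a map from custom_id to result type.
async function runBatch(
  batches: BatchesLike,
  requests: BatchRequestLike[],
  pollMs = 30_000,
): Promise<Map<string, string>> {
  let batch = await batches.create({ requests });
  // Assumption: 'ended' is the terminal processing status.
  while (batch.processing_status !== 'ended') {
    await new Promise((resolve) => setTimeout(resolve, pollMs));
    batch = await batches.retrieve(batch.id);
  }
  const outcomes = new Map<string, string>();
  for await (const entry of await batches.results(batch.id)) {
    outcomes.set(entry.custom_id, entry.result.type);
  }
  return outcomes;
}
```

Keying on `custom_id` avoids relying on results arriving in request order. The succeeded, errored, canceled, and expired result types listed in this section suggest that each entry should be checked individually.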

# Models

Types:

- <code><a href="./src/resources/models.ts">CapabilitySupport</a></code>
- <code><a href="./src/resources/models.ts">ContextManagementCapability</a></code>
- <code><a href="./src/resources/models.ts">EffortCapability</a></code>
- <code><a href="./src/resources/models.ts">ModelCapabilities</a></code>
- <code><a href="./src/resources/models.ts">ModelInfo</a></code>
- <code><a href="./src/resources/models.ts">ModelLine</a></code>
- <code><a href="./src/resources/models.ts">ServerToolsCapability</a></code>
- <code><a href="./src/resources/models.ts">ThinkingCapability</a></code>
- <code><a href="./src/resources/models.ts">ThinkingTypes</a></code>

Methods:

- <code title="get /v1/models/{model_id}">client.models.<a href="./src/resources/models.ts">retrieve</a>(modelID, { ...params }) -> ModelInfo</code>
- <code title="get /v1/models">client.models.<a href="./src/resources/models.ts">list</a>({ ...params }) -> ModelInfosPage</code>
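A short sketch of discovering model IDs at run time instead of hard-coding them. It assumes the value returned by `list` can be consumed with `for await` across pages and that `ModelInfo` exposes `id` and `display_name`; `ModelsLike` and `findModelIDs` are hypothetical names.

```typescript
// Hypothetical subset of ModelInfo; field names are assumptions.
interface ModelInfoLike {
  id: string;
  display_name: string;
}
interface ModelsLike {
  // Assumption: iterating the result walks every page.
  list(): AsyncIterable<ModelInfoLike>;
}

// Hypothetical helper: case-insensitive match on the ID or display name.
async function findModelIDs(models: ModelsLike, query: string): Promise<string[]> {
  const needle = query.toLowerCase();
  const ids: string[] = [];
  for await (const model of models.list()) {
    if (model.id.toLowerCase().includes(needle) || model.display_name.toLowerCase().includes(needle)) {
      ids.push(model.id);
    }
  }
  return ids;
}
```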

# Files

Types:

- <code><a href="./src/resources/files.ts">DeletedFile</a></code>
- <code><a href="./src/resources/files.ts">FileExpiredErrorDetails</a></code>
- <code><a href="./src/resources/files.ts">FileMetadata</a></code>
- <code><a href="./src/resources/files.ts">FileNotDownloadableErrorDetails</a></code>
- <code><a href="./src/resources/files.ts">StorageQuotaExceededErrorDetails</a></code>
- <code><a href="./src/resources/files.ts">FileNotDownloadableError</a></code>
- <code><a href="./src/resources/files.ts">StorageQuotaExceededError</a></code>
- <code><a href="./src/resources/files.ts">FileExpiredError</a></code>

Methods:

- <code title="get /v1/files">client.files.<a href="./src/resources/files.ts">list</a>({ ...params }) -> FileMetadataPageCursor</code>
- <code title="delete /v1/files/{file_id}">client.files.<a href="./src/resources/files.ts">delete</a>(fileID, { ...params }) -> DeletedFile</code>
- <code title="get /v1/files/{file_id}/content">client.files.<a href="./src/resources/files.ts">download</a>(fileID, { ...params }) -> Response</code>
- <code title="get /v1/files/{file_id}">client.files.<a href="./src/resources/files.ts">retrieveMetadata</a>(fileID, { ...params }) -> FileMetadata</code>
- <code title="post /v1/files">client.files.<a href="./src/resources/files.ts">upload</a>({ ...params }) -> FileMetadata</code>
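The `FileNotDownloadableError` type suggests that not every file can be fetched, so one cautious approach is to call `retrieveMetadata` before `download`. This sketch assumes `FileMetadata` has an optional `downloadable` flag and that the returned `Response` supports `arrayBuffer()`; `FilesLike` and `downloadIfAllowed` are hypothetical.

```typescript
// Hypothetical subset of client.files; the `downloadable` field is an assumption.
interface FilesLike {
  retrieveMetadata(fileID: string): Promise<{ id: string; downloadable?: boolean }>;
  download(fileID: string): Promise<{ arrayBuffer(): Promise<ArrayBuffer> }>;
}

// Hypothetical helper: returns the file bytes, or null if the file is not marked downloadable.
async function downloadIfAllowed(files: FilesLike, fileID: string): Promise<Uint8Array | null> {
  const metadata = await files.retrieveMetadata(fileID);
  if (!metadata.downloadable) {
    return null;
  }
  const response = await files.download(fileID);
  // Read as bytes so binary content is not corrupted by text decoding.
  return new Uint8Array(await response.arrayBuffer());
}
```

The metadata check does not remove the need for error handling, since a file could expire or be deleted between the two calls.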

# Skills

Types:

- <code><a href="./src/resources/skills/skills.ts">DeletedSkill</a></code>
- <code><a href="./src/resources/skills/skills.ts">Skill</a></code>
- <code><a href="./src/resources/skills/skills.ts">SkillReadBlockedUndecryptableErrorDetails</a></code>
- <code><a href="./src/resources/skills/skills.ts">SkillSource</a></code>
- <code><a href="./src/resources/skills/skills.ts">SkillReadBlockedUndecryptableError</a></code>

Methods:

- <code title="post /v1/skills">client.skills.<a href="./src/resources/skills/skills.ts">create</a>({ ...params }) -> Skill</code>
- <code title="get /v1/skills/{skill_id}">client.skills.<a href="./src/resources/skills/skills.ts">retrieve</a>(skillID, { ...params }) -> Skill</code>
- <code title="get /v1/skills">client.skills.<a href="./src/resources/skills/skills.ts">list</a>({ ...params }) -> SkillsPageCursor</code>
- <code title="delete /v1/skills/{skill_id}">client.skills.<a href="./src/resources/skills/skills.ts">delete</a>(skillID, { ...params }) -> DeletedSkill</code>
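Because `list` returns a cursor page, callers that need only the first few skills can stop iterating early. This is a minimal sketch, assuming the list result is async iterable and fetches later pages lazily, and that `Skill` has an `id`; `SkillsLike` and `firstSkillIDs` are hypothetical.

```typescript
// Hypothetical subset of client.skills; lazy async iteration is an assumption.
interface SkillsLike {
  list(): AsyncIterable<{ id: string }>;
}

// Hypothetical helper: collect at most `limit` skill IDs.
async function firstSkillIDs(skills: SkillsLike, limit: number): Promise<string[]> {
  const ids: string[] = [];
  if (limit <= 0) {
    return ids;
  }
  for await (const skill of skills.list()) {
    ids.push(skill.id);
    if (ids.length >= limit) {
      break; // Stop pulling items once enough have been collected.
    }
  }
  return ids;
}
```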

## Versions

Types:

- <code><a href="./src/resources/skills/versions.ts">DeletedSkillVersion</a></code>
- <code><a href="./src/resources/skills/versions.ts">SkillVersion</a></code>

Methods:

- <code title="post /v1/skills/{skill_id}/versions">client.skills.versions.<a href="./src/resources/skills/versions.ts">create</a>(skillID, { ...params }) -> SkillVersion</code>
- <code title="get /v1/skills/{skill_id}/versions/{version}">client.skills.versions.<a href="./src/resources/skills/versions.ts">retrieve</a>(version, { ...params }) -> SkillVersion</code>
- <code title="get /v1/skills/{skill_id}/versions">client.skills.versions.<a href="./src/resources/skills/versions.ts">list</a>(skillID, { ...params }) -> SkillVersionsPageCursor</code>
- <code title="delete /v1/skills/{skill_id}/versions/{version}">client.skills.versions.<a href="./src/resources/skills/versions.ts">delete</a>(version, { ...params }) -> DeletedSkillVersion</code>
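Note the argument order: `create` and `list` take `skillID` first, while `retrieve` and `delete` take `version` first even though their paths also contain `{skill_id}`. The sketch below passes the skill ID in the params object as `skill_id` and addresses each `SkillVersion` by its `skver_…` `id`; `VersionsLike` and `pruneVersions` are hypothetical.

```typescript
// Hypothetical subset of client.skills.versions.
interface VersionsLike {
  list(skillID: string): AsyncIterable<{ id: string }>;
  delete(version: string, params: { skill_id: string }): Promise<unknown>;
}

// Hypothetical helper: delete every version whose ID is not in `keep` and return the deleted version IDs.
async function pruneVersions(
  versions: VersionsLike,
  skillID: string,
  keep: Set<string>,
): Promise<string[]> {
  // Collect first so deletions do not interfere with cursor pagination.
  const stale: string[] = [];
  for await (const item of versions.list(skillID)) {
    if (!keep.has(item.id)) {
      stale.push(item.id);
    }
  }
  for (const version of stale) {
    await versions.delete(version, { skill_id: skillID });
  }
  return stale;
}
```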

# UserProfiles

Types:

- <code><a href="./src/resources/user-profiles/user-profiles.ts">DeletedUserProfile</a></code>
- <code><a href="./src/resources/user-profiles/user-profiles.ts">UserProfile</a></code>
- <code><a href="./src/resources/user-profiles/user-profiles.ts">UserProfileAccessType</a></code>
- <code><a href="./src/resources/user-profiles/user-profiles.ts">UserProfileBillingNotAuthorizedErrorDetails</a></code>
- <code><a href="./src/resources/user-profiles/user-profiles.ts">UserProfileCyberProgram</a></code>
- <code><a href="./src/resources/user-profiles/user-profiles.ts">UserProfileCyberRequirements</a></code>
- <code><a href="./src/resources/user-profiles/user-profiles.ts">UserProfileCyberTier</a></code>
- <code><a href="./src/resources/user-profiles/user-profiles.ts">UserProfileEfsFeature</a></code>
- <code><a href="./src/resources/user-profiles/user-profiles.ts">UserProfileEfsProgram</a></code>
- <code><a href="./src/resources/user-profiles/user-profiles.ts">UserProfileEnforcementAction</a></code>
- <code><a href="./src/resources/user-profiles/user-profiles.ts">UserProfileEnforcementActionBan</a></code>
- <code><a href="./src/resources/user-profiles/user-profiles.ts">UserProfileEnforcementActionNextStep</a></code>
- <code><a href="./src/resources/user-profiles/user-profiles.ts">UserProfileEnforcementActionReason</a></code>
- <code><a href="./src/resources/user-profiles/user-profiles.ts">UserProfileEnforcementActionRestriction</a></code>
- <code><a href="./src/resources/user-profiles/user-profiles.ts">UserProfileEnforcementStatus</a></code>
- <code><a href="./src/resources/user-profiles/user-profiles.ts">UserProfileExternalUserAccountStatus</a></code>
- <code><a href="./src/resources/user-profiles/user-profiles.ts">UserProfileExternalUserDetails</a></code>
- <code><a href="./src/resources/user-profiles/user-profiles.ts">UserProfileExternalUserDetailsParams</a></code>
- <code><a href="./src/resources/user-profiles/user-profiles.ts">UserProfileExternalUserEntityType</a></code>
- <code><a href="./src/resources/user-profiles/user-profiles.ts">UserProfileListOrder</a></code>
- <code><a href="./src/resources/user-profiles/user-profiles.ts">UserProfileListOrderBy</a></code>
- <code><a href="./src/resources/user-profiles/user-profiles.ts">UserProfileNotBillableErrorDetails</a></code>
- <code><a href="./src/resources/user-profiles/user-profiles.ts">UserProfileNotFoundErrorDetails</a></code>
- <code><a href="./src/resources/user-profiles/user-profiles.ts">UserProfileProgramStatus</a></code>
- <code><a href="./src/resources/user-profiles/user-profiles.ts">UserProfilePrograms</a></code>
- <code><a href="./src/resources/user-profiles/user-profiles.ts">UserProfileRequiredErrorDetails</a></code>
- <code><a href="./src/resources/user-profiles/user-profiles.ts">UserProfileNotFoundError</a></code>
- <code><a href="./src/resources/user-profiles/user-profiles.ts">UserProfileRequiredError</a></code>
- <code><a href="./src/resources/user-profiles/user-profiles.ts">UserProfileBillingNotAuthorizedError</a></code>
- <code><a href="./src/resources/user-profiles/user-profiles.ts">UserProfileNotBillableError</a></code>

Methods:

- <code title="post /v1/user_profiles">client.userProfiles.<a href="./src/resources/user-profiles/user-profiles.ts">create</a>({ ...params }) -> UserProfile</code>
- <code title="get /v1/user_profiles/{user_profile_id}">client.userProfiles.<a href="./src/resources/user-profiles/user-profiles.ts">retrieve</a>(userProfileID, { ...params }) -> UserProfile</code>
- <code title="post /v1/user_profiles/{user_profile_id}">client.userProfiles.<a href="./src/resources/user-profiles/user-profiles.ts">update</a>(userProfileID, { ...params }) -> UserProfile</code>
- <code title="get /v1/user_profiles">client.userProfiles.<a href="./src/resources/user-profiles/user-profiles.ts">list</a>({ ...params }) -> UserProfilesPageCursor</code>
- <code title="delete /v1/user_profiles/{user_profile_id}">client.userProfiles.<a href="./src/resources/user-profiles/user-profiles.ts">delete</a>(userProfileID, { ...params }) -> DeletedUserProfile</code>
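For short-lived profiles, such as those in integration tests, `create` and `delete` can be paired so that cleanup always runs. This sketch treats the creation params as opaque and assumes only that `UserProfile` has an `id`; `UserProfilesLike` and `withUserProfile` are hypothetical.

```typescript
// Hypothetical subset of client.userProfiles; the `id` field is an assumption.
interface UserProfilesLike<Params> {
  create(params: Params): Promise<{ id: string }>;
  delete(userProfileID: string): Promise<unknown>;
}

// Hypothetical helper: run `use` with a fresh profile, then delete the profile.
async function withUserProfile<Params, Result>(
  profiles: UserProfilesLike<Params>,
  params: Params,
  use: (userProfileID: string) => Promise<Result>,
): Promise<Result> {
  const profile = await profiles.create(params);
  try {
    return await use(profile.id);
  } finally {
    // Runs whether `use` resolves or rejects.
    await profiles.delete(profile.id);
  }
}
```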

## ActionURLs

Types:

- <code><a href="./src/resources/user-profiles/action-urls.ts">UserProfileActionURL</a></code>
- <code><a href="./src/resources/user-profiles/action-urls.ts">UserProfileEnrollEndUserAction</a></code>

Methods:

- <code title="post /v1/user_profiles/{user_profile_id}/action_urls">client.userProfiles.actionURLs.<a href="./src/resources/user-profiles/action-urls.ts">create</a>(userProfileID, { ...params }) -> UserProfileActionURL</code>
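An action URL is created under an existing profile, so a caller would typically need the profile ID first. The sketch below leaves both params objects and the returned `UserProfileActionURL` opaque, assuming only an `id` on the profile; the interface and `createProfileWithActionURL` are hypothetical.

```typescript
// Hypothetical subset of client.userProfiles; only the `id` field is assumed.
interface ProfilesWithActionURLs<ProfileParams, ActionParams, ActionURL> {
  create(params: ProfileParams): Promise<{ id: string }>;
  actionURLs: {
    create(userProfileID: string, params: ActionParams): Promise<ActionURL>;
  };
}

// Hypothetical helper: create a profile, then an action URL scoped to that profile.
async function createProfileWithActionURL<ProfileParams, ActionParams, ActionURL>(
  profiles: ProfilesWithActionURLs<ProfileParams, ActionParams, ActionURL>,
  profileParams: ProfileParams,
  actionParams: ActionParams,
): Promise<{ userProfileID: string; actionURL: ActionURL }> {
  const profile = await profiles.create(profileParams);
  // The profile ID fills the {user_profile_id} path segment.
  const actionURL = await profiles.actionURLs.create(profile.id, actionParams);
  return { userProfileID: profile.id, actionURL };
}
```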

# Organization

Types:

- <code><a href="./src/resources/organization/organization.ts">APIKeyRequesterUnconfirmedErrorDetails</a></code>
- <code><a href="./src/resources/organization/organization.ts">ChangeOutcomeUnknownErrorDetails</a></code>
- <code><a href="./src/resources/organization/organization.ts">ConcurrentMembershipChangeErrorDetails</a></code>
- <code><a href="./src/resources/organization/organization.ts">OrgMemberLimitExceededErrorDetails</a></code>
- <code><a href="./src/resources/organization/organization.ts">OrganizationInfo</a></code>
- <code><a href="./src/resources/organization/organization.ts">OrganizationRole</a></code>
- <code><a href="./src/resources/organization/organization.ts">RBACRoleNotFoundErrorDetails</a></code>
- <code><a href="./src/resources/organization/organization.ts">OrgMemberLimitExceededError</a></code>
- <code><a href="./src/resources/organization/organization.ts">APIKeyRequesterUnconfirmedError</a></code>
- <code><a href="./src/resources/organization/organization.ts">RBACRoleNotFoundError</a></code>
- <code><a href="./src/resources/organization/organization.ts">ConcurrentMembershipChangeError</a></code>
- <code><a href="./src/resources/organization/organization.ts">ChangeOutcomeUnknownError</a></code>

Methods:

- <code title="get /v1/organizations/me">client.organization.<a href="./src/resources/organization/organization.ts">retrieve</a>() -> OrganizationInfo</code>
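`retrieve` takes no arguments and maps to `/v1/organizations/me`, so it can serve as a check of which organization the current credentials belong to. A minimal sketch, assuming `OrganizationInfo` exposes `id` and `name`; `OrganizationLike` and `requireOrganization` are hypothetical.

```typescript
// Hypothetical subset of client.organization; `id` and `name` are assumptions.
interface OrganizationLike {
  retrieve(): Promise<{ id: string; name: string }>;
}

// Hypothetical helper: throw unless the credentials belong to the expected organization.
async function requireOrganization(
  organization: OrganizationLike,
  expectedID: string,
): Promise<string> {
  const info = await organization.retrieve();
  if (info.id !== expectedID) {
    throw new Error(`expected organization ${expectedID}, got ${info.id}`);
  }
  return info.name;
}
```

Running such a guard at the start of an administrative script can stop changes from landing in the wrong organization.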

## APIKeys

Types:

- <code><a href="./src/resources/organization/api-keys.ts">APIKey</a></code>
- <code><a href="./src/resources/organization/api-keys.ts">APIKeyCreatedBy</a></code>
- <code><a href="./src/resources/organization/api-keys.ts">APIKeyOrganizationScope</a></code>
- <code><a href="./src/resources/organization/api-keys.ts">APIKeyServiceAccountActor</a></code>
- <code><a href="./src/resources/organization/api-keys.ts">APIKeyType</a></code>
- <code><a href="./src/resources/organization/api-keys.ts">APIKeyUserActor</a></code>
- <code><a href="./src/resources/organization/api-keys.ts">APIKeyWorkspaceScope</a></code>
- <code><a href="./src/resources/organization/api-keys.ts">OrgAPIKeyLimitExceededErrorDetails</a></code>
- <code><a href="./src/resources/organization/api-keys.ts">WorkspaceAPIKeyLimitExceededErrorDetails</a></code>
- <code><a href="./src/resources/organization/api-keys.ts">OrgAPIKeyLimitExceededError</a></code>
- <code><a href="./src/resources/organization/api-keys.ts">WorkspaceAPIKeyLimitExceededError</a></code>

Methods:

- <code title="get /v1/organizations/api_keys/{api_key_id}">client.organization.apiKeys.<a href="./src/resources/organization/api-keys.ts">retrieve</a>(apiKeyID) -> APIKey</code>
- <code title="post /v1/organizations/api_keys/{api_key_id}">client.organization.apiKeys.<a href="./src/resources/organization/api-keys.ts">update</a>(apiKeyID, { ...params }) -> APIKey</code>
- <code title="get /v1/organizations/api_keys">client.organization.apiKeys.<a href="./src/resources/organization/api-keys.ts">list</a>({ ...params }) -> APIKeysPage</code>
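
A minimal sketch of reading a bounded number of keys from `list`, assuming the returned page object can be consumed with `for await` and fetches further pages on demand. `Listable` and `takeFirst` are hypothetical names, not SDK exports.

```typescript
// Hypothetical structural type. Assumption: list() returns an
// auto-paginating async iterable of items.
interface Listable<Item, Params> {
  list(params?: Params): AsyncIterable<Item>;
}

// Hypothetical helper: collect at most `max` items, then stop iterating.
async function takeFirst<Item, Params>(
  resource: Listable<Item, Params>,
  max: number,
  params?: Params,
): Promise<Item[]> {
  const items: Item[] = [];
  if (max <= 0) return items;
  for await (const item of resource.list(params)) {
    items.push(item);
    if (items.length >= max) break; // Leaving early avoids requesting more pages.
  }
  return items;
}
```

Under those assumptions, `await takeFirst(client.organization.apiKeys, 50)` returns up to 50 `APIKey` values.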

## ExternalKeys

Types:

- <code><a href="./src/resources/organization/external-keys.ts">AWSExternalKeyConfig</a></code>
- <code><a href="./src/resources/organization/external-keys.ts">AzureExternalKeyConfig</a></code>
- <code><a href="./src/resources/organization/external-keys.ts">AzureExternalKeyConfigParam</a></code>
- <code><a href="./src/resources/organization/external-keys.ts">ExternalKey</a></code>
- <code><a href="./src/resources/organization/external-keys.ts">ExternalKeyAttachedAttachment</a></code>
- <code><a href="./src/resources/organization/external-keys.ts">ExternalKeyChangedErrorDetails</a></code>
- <code><a href="./src/resources/organization/external-keys.ts">ExternalKeyInWorkspacePolicyErrorDetails</a></code>
- <code><a href="./src/resources/organization/external-keys.ts">ExternalKeyUnattachedAttachment</a></code>
- <code><a href="./src/resources/organization/external-keys.ts">ExternalKeyValidationFailedErrorDetails</a></code>
- <code><a href="./src/resources/organization/external-keys.ts">ExternalKeyValidationTimedOutErrorDetails</a></code>
- <code><a href="./src/resources/organization/external-keys.ts">GCPExternalKeyConfig</a></code>
- <code><a href="./src/resources/organization/external-keys.ts">ExternalKeyDeleteResponse</a></code>
- <code><a href="./src/resources/organization/external-keys.ts">ExternalKeyValidateResponse</a></code>
- <code><a href="./src/resources/organization/external-keys.ts">ExternalKeyInWorkspacePolicyError</a></code>
- <code><a href="./src/resources/organization/external-keys.ts">ExternalKeyValidationFailedError</a></code>
- <code><a href="./src/resources/organization/external-keys.ts">ExternalKeyValidationTimedOutError</a></code>
- <code><a href="./src/resources/organization/external-keys.ts">ExternalKeyChangedError</a></code>

Methods:

- <code title="post /v1/organizations/external_keys">client.organization.externalKeys.<a href="./src/resources/organization/external-keys.ts">create</a>({ ...params }) -> ExternalKey</code>
- <code title="get /v1/organizations/external_keys/{external_key_id}">client.organization.externalKeys.<a href="./src/resources/organization/external-keys.ts">retrieve</a>(externalKeyID) -> ExternalKey</code>
- <code title="post /v1/organizations/external_keys/{external_key_id}">client.organization.externalKeys.<a href="./src/resources/organization/external-keys.ts">update</a>(externalKeyID, { ...params }) -> ExternalKey</code>
- <code title="get /v1/organizations/external_keys">client.organization.externalKeys.<a href="./src/resources/organization/external-keys.ts">list</a>({ ...params }) -> ExternalKeysPageCursor</code>
- <code title="delete /v1/organizations/external_keys/{external_key_id}">client.organization.externalKeys.<a href="./src/resources/organization/external-keys.ts">delete</a>(externalKeyID) -> ExternalKeyDeleteResponse</code>
- <code title="post /v1/organizations/external_keys/{external_key_id}/validate">client.organization.externalKeys.<a href="./src/resources/organization/external-keys.ts">validate</a>(externalKeyID) -> ExternalKeyValidateResponse</code>
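
`create`, `validate`, and `delete` can be chained so that a key that fails validation is not left behind. This sketch assumes `ExternalKey` has an `id` field. `validate` returns HTTP 200 for both outcomes and reports the result in the `status` field of `ExternalKeyValidateResponse`. `ExternalKeysLike` and `createValidatedKey` are hypothetical names.

```typescript
// Hypothetical structural type. Assumption: keys expose an `id` field.
interface ExternalKeysLike<Params, Key extends { id: string }> {
  create(params: Params): PromiseLike<Key>;
  validate(externalKeyID: string): PromiseLike<{ status: "failure" | "success"; error: string | null }>;
  delete(externalKeyID: string): PromiseLike<unknown>;
}

// Hypothetical helper: create a key, validate it, and roll back on failure.
async function createValidatedKey<Params, Key extends { id: string }>(
  keys: ExternalKeysLike<Params, Key>,
  params: Params,
): Promise<Key> {
  const key = await keys.create(params);
  // A failed validation comes back as `status: "failure"`, with the message in `error`.
  const validation = await keys.validate(key.id);
  if (validation.status === "failure") {
    await keys.delete(key.id); // Remove the key that did not validate.
    throw new Error(validation.error ?? "External key validation failed");
  }
  return key;
}
```

The sketch treats every `failure` alike; a caller may prefer to validate again instead of deleting when the `error` message says to try again.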

## Federation

### Issuers

Types:

- <code><a href="./src/resources/organization/federation/issuers.ts">FederationIssuer</a></code>
- <code><a href="./src/resources/organization/federation/issuers.ts">FederationIssuerPollStatus</a></code>
- <code><a href="./src/resources/organization/federation/issuers.ts">JWKSDiscovery</a></code>
- <code><a href="./src/resources/organization/federation/issuers.ts">JWKSExplicitURL</a></code>
- <code><a href="./src/resources/organization/federation/issuers.ts">JWKSInline</a></code>

Methods:

- <code title="post /v1/organizations/federation_issuers">client.organization.federation.issuers.<a href="./src/resources/organization/federation/issuers.ts">create</a>({ ...params }) -> FederationIssuer</code>
- <code title="get /v1/organizations/federation_issuers/{federation_issuer_id}">client.organization.federation.issuers.<a href="./src/resources/organization/federation/issuers.ts">retrieve</a>(federationIssuerID) -> FederationIssuer</code>
- <code title="post /v1/organizations/federation_issuers/{federation_issuer_id}">client.organization.federation.issuers.<a href="./src/resources/organization/federation/issuers.ts">update</a>(federationIssuerID, { ...params }) -> FederationIssuer</code>
- <code title="get /v1/organizations/federation_issuers">client.organization.federation.issuers.<a href="./src/resources/organization/federation/issuers.ts">list</a>({ ...params }) -> FederationIssuersPageCursor</code>
- <code title="post /v1/organizations/federation_issuers/{federation_issuer_id}/archive">client.organization.federation.issuers.<a href="./src/resources/organization/federation/issuers.ts">archive</a>(federationIssuerID) -> FederationIssuer</code>

### Rules

Types:

- <code><a href="./src/resources/organization/federation/rules/rules.ts">FederationRule</a></code>
- <code><a href="./src/resources/organization/federation/rules/rules.ts">FederationRuleMatch</a></code>
- <code><a href="./src/resources/organization/federation/rules/rules.ts">FederationRuleWorkspace</a></code>
- <code><a href="./src/resources/organization/federation/rules/rules.ts">ServiceAccountTarget</a></code>

Methods:

- <code title="post /v1/organizations/federation_rules">client.organization.federation.rules.<a href="./src/resources/organization/federation/rules/rules.ts">create</a>({ ...params }) -> FederationRule</code>
- <code title="get /v1/organizations/federation_rules/{federation_rule_id}">client.organization.federation.rules.<a href="./src/resources/organization/federation/rules/rules.ts">retrieve</a>(federationRuleID) -> FederationRule</code>
- <code title="post /v1/organizations/federation_rules/{federation_rule_id}">client.organization.federation.rules.<a href="./src/resources/organization/federation/rules/rules.ts">update</a>(federationRuleID, { ...params }) -> FederationRule</code>
- <code title="get /v1/organizations/federation_rules">client.organization.federation.rules.<a href="./src/resources/organization/federation/rules/rules.ts">list</a>({ ...params }) -> FederationRulesPageCursor</code>
- <code title="post /v1/organizations/federation_rules/{federation_rule_id}/archive">client.organization.federation.rules.<a href="./src/resources/organization/federation/rules/rules.ts">archive</a>(federationRuleID) -> FederationRule</code>

#### Workspaces

Types:

- <code><a href="./src/resources/organization/federation/rules/workspaces.ts">WorkspaceRemoveResponse</a></code>

Methods:

- <code title="get /v1/organizations/federation_rules/{federation_rule_id}/workspaces">client.organization.federation.rules.workspaces.<a href="./src/resources/organization/federation/rules/workspaces.ts">list</a>(federationRuleID, { ...params }) -> FederationRuleWorkspacesPageCursor</code>
- <code title="post /v1/organizations/federation_rules/{federation_rule_id}/workspaces">client.organization.federation.rules.workspaces.<a href="./src/resources/organization/federation/rules/workspaces.ts">add</a>(federationRuleID, { ...params }) -> FederationRuleWorkspace</code>
- <code title="delete /v1/organizations/federation_rules/{federation_rule_id}/workspaces/{workspace_id}">client.organization.federation.rules.workspaces.<a href="./src/resources/organization/federation/rules/workspaces.ts">remove</a>(workspaceID, { ...params }) -> WorkspaceRemoveResponse</code>
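
`add` takes the rule ID positionally, while `remove` takes the workspace ID positionally, so the rule ID in its path has to come from `params`. A minimal sketch of moving a rule between workspaces, assuming the `params` keys are `workspace_id` and `federation_rule_id` (inferred from the path templates). `RuleWorkspacesLike` and `moveRuleWorkspace` are hypothetical names.

```typescript
// Hypothetical structural type. The params keys are assumptions.
interface RuleWorkspacesLike {
  add(federationRuleID: string, params: { workspace_id: string }): PromiseLike<unknown>;
  remove(workspaceID: string, params: { federation_rule_id: string }): PromiseLike<unknown>;
}

// Hypothetical helper: attach the new workspace, then detach the old one.
async function moveRuleWorkspace(
  workspaces: RuleWorkspacesLike,
  ruleID: string,
  fromWorkspaceID: string,
  toWorkspaceID: string,
): Promise<void> {
  // Rule ID is positional here.
  await workspaces.add(ruleID, { workspace_id: toWorkspaceID });
  // Workspace ID is positional here; the rule ID moves into params.
  await workspaces.remove(fromWorkspaceID, { federation_rule_id: ruleID });
}
```

Adding first means a failed `add` leaves the original attachment in place.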

## Invites

Types:

- <code><a href="./src/resources/organization/invites.ts">AlreadyMemberErrorDetails</a></code>
- <code><a href="./src/resources/organization/invites.ts">CannotInviteEmailsWithUnverifiedDomainsErrorDetails</a></code>
- <code><a href="./src/resources/organization/invites.ts">EmailDomainNotAllowedErrorDetails</a></code>
- <code><a href="./src/resources/organization/invites.ts">InviteAlreadyExistsErrorDetails</a></code>
- <code><a href="./src/resources/organization/invites.ts">OrganizationInvite</a></code>
- <code><a href="./src/resources/organization/invites.ts">InviteDeleteResponse</a></code>
- <code><a href="./src/resources/organization/invites.ts">AlreadyMemberError</a></code>
- <code><a href="./src/resources/organization/invites.ts">CannotInviteEmailsWithUnverifiedDomainsError</a></code>
- <code><a href="./src/resources/organization/invites.ts">EmailDomainNotAllowedError</a></code>
- <code><a href="./src/resources/organization/invites.ts">InviteAlreadyExistsError</a></code>

Methods:

- <code title="post /v1/organizations/invites">client.organization.invites.<a href="./src/resources/organization/invites.ts">create</a>({ ...params }) -> OrganizationInvite</code>
- <code title="get /v1/organizations/invites/{invite_id}">client.organization.invites.<a href="./src/resources/organization/invites.ts">retrieve</a>(inviteID) -> OrganizationInvite</code>
- <code title="get /v1/organizations/invites">client.organization.invites.<a href="./src/resources/organization/invites.ts">list</a>({ ...params }) -> OrganizationInvitesPage</code>
- <code title="delete /v1/organizations/invites/{invite_id}">client.organization.invites.<a href="./src/resources/organization/invites.ts">delete</a>(inviteID) -> InviteDeleteResponse</code>
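
No `update` method is listed for invites, so changing one comes down to `delete` followed by `create`. A minimal sketch. `InvitesLike` and `replaceInvite` are hypothetical names.

```typescript
// Hypothetical structural type covering the two methods used here.
interface InvitesLike<Params, Invite> {
  create(params: Params): PromiseLike<Invite>;
  delete(inviteID: string): PromiseLike<unknown>;
}

// Hypothetical helper: replace an invite with a new one.
async function replaceInvite<Params, Invite>(
  invites: InvitesLike<Params, Invite>,
  inviteID: string,
  params: Params,
): Promise<Invite> {
  await invites.delete(inviteID);
  return await invites.create(params);
}
```

The two calls are not atomic: if `create` fails, the original invite has already been deleted.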

## ServiceAccounts

Types:

- <code><a href="./src/resources/organization/service-accounts/service-accounts.ts">ServiceAccount</a></code>
- <code><a href="./src/resources/organization/service-accounts/service-accounts.ts">ServiceAccountWorkspaceMember</a></code>

Methods:

- <code title="post /v1/organizations/service_accounts">client.organization.serviceAccounts.<a href="./src/resources/organization/service-accounts/service-accounts.ts">create</a>({ ...params }) -> ServiceAccount</code>
- <code title="get /v1/organizations/service_accounts/{service_account_id}">client.organization.serviceAccounts.<a href="./src/resources/organization/service-accounts/service-accounts.ts">retrieve</a>(serviceAccountID) -> ServiceAccount</code>
- <code title="post /v1/organizations/service_accounts/{service_account_id}">client.organization.serviceAccounts.<a href="./src/resources/organization/service-accounts/service-accounts.ts">update</a>(serviceAccountID, { ...params }) -> ServiceAccount</code>
- <code title="get /v1/organizations/service_accounts">client.organization.serviceAccounts.<a href="./src/resources/organization/service-accounts/service-accounts.ts">list</a>({ ...params }) -> ServiceAccountsPageCursor</code>
- <code title="post /v1/organizations/service_accounts/{service_account_id}/archive">client.organization.serviceAccounts.<a href="./src/resources/organization/service-accounts/service-accounts.ts">archive</a>(serviceAccountID) -> ServiceAccount</code>

### Workspaces

Types:

- <code><a href="./src/resources/organization/service-accounts/workspaces.ts">WorkspaceRemoveResponse</a></code>

Methods:

- <code title="get /v1/organizations/service_accounts/{service_account_id}/workspaces">client.organization.serviceAccounts.workspaces.<a href="./src/resources/organization/service-accounts/workspaces.ts">list</a>(serviceAccountID, { ...params }) -> ServiceAccountWorkspaceMembersPageCursor</code>
- <code title="post /v1/organizations/service_accounts/{service_account_id}/workspaces">client.organization.serviceAccounts.workspaces.<a href="./src/resources/organization/service-accounts/workspaces.ts">add</a>(serviceAccountID, { ...params }) -> ServiceAccountWorkspaceMember</code>
- <code title="delete /v1/organizations/service_accounts/{service_account_id}/workspaces/{workspace_id}">client.organization.serviceAccounts.workspaces.<a href="./src/resources/organization/service-accounts/workspaces.ts">remove</a>(workspaceID, { ...params }) -> WorkspaceRemoveResponse</code>

## Users

Types:

- <code><a href="./src/resources/organization/users.ts">CannotRemoveLastMemberErrorDetails</a></code>
- <code><a href="./src/resources/organization/users.ts">OrganizationUser</a></code>
- <code><a href="./src/resources/organization/users.ts">UserRemoveResponse</a></code>
- <code><a href="./src/resources/organization/users.ts">CannotRemoveLastMemberError</a></code>

Methods:

- <code title="get /v1/organizations/users/{user_id}">client.organization.users.<a href="./src/resources/organization/users.ts">retrieve</a>(userID) -> OrganizationUser</code>
- <code title="post /v1/organizations/users/{user_id}">client.organization.users.<a href="./src/resources/organization/users.ts">update</a>(userID, { ...params }) -> OrganizationUser</code>
- <code title="get /v1/organizations/users">client.organization.users.<a href="./src/resources/organization/users.ts">list</a>({ ...params }) -> OrganizationUsersPage</code>
- <code title="delete /v1/organizations/users/{user_id}">client.organization.users.<a href="./src/resources/organization/users.ts">remove</a>(userID) -> UserRemoveResponse</code>

## Workspaces

Types:

- <code><a href="./src/resources/organization/workspaces/workspaces.ts">AllowedInferenceGeo</a></code>
- <code><a href="./src/resources/organization/workspaces/workspaces.ts">BAAConfirmationRequiredErrorDetails</a></code>
- <code><a href="./src/resources/organization/workspaces/workspaces.ts">DataResidency</a></code>
- <code><a href="./src/resources/organization/workspaces/workspaces.ts">DataResidencyCreateConfig</a></code>
- <code><a href="./src/resources/organization/workspaces/workspaces.ts">DataResidencyUpdateConfig</a></code>
- <code><a href="./src/resources/organization/workspaces/workspaces.ts">KeyProfileMismatchErrorDetails</a></code>
- <code><a href="./src/resources/organization/workspaces/workspaces.ts">NoBillingWorkspaceRole</a></code>
- <code><a href="./src/resources/organization/workspaces/workspaces.ts">StorageAttachedDuringArchiveErrorDetails</a></code>
- <code><a href="./src/resources/organization/workspaces/workspaces.ts">StorageProfileMismatchErrorDetails</a></code>
- <code><a href="./src/resources/organization/workspaces/workspaces.ts">UserProfileClearedErrorDetails</a></code>
- <code><a href="./src/resources/organization/workspaces/workspaces.ts">Workspace</a></code>
- <code><a href="./src/resources/organization/workspaces/workspaces.ts">WorkspaceCreatedIncompleteErrorDetails</a></code>
- <code><a href="./src/resources/organization/workspaces/workspaces.ts">WorkspaceMember</a></code>
- <code><a href="./src/resources/organization/workspaces/workspaces.ts">WorkspaceMemberLimitExceededErrorDetails</a></code>
- <code><a href="./src/resources/organization/workspaces/workspaces.ts">WorkspacePolicyField</a></code>
- <code><a href="./src/resources/organization/workspaces/workspaces.ts">WorkspacePolicyViolationErrorDetails</a></code>
- <code><a href="./src/resources/organization/workspaces/workspaces.ts">WorkspaceRole</a></code>
- <code><a href="./src/resources/organization/workspaces/workspaces.ts">BAAConfirmationRequiredError</a></code>
- <code><a href="./src/resources/organization/workspaces/workspaces.ts">KeyProfileMismatchError</a></code>
- <code><a href="./src/resources/organization/workspaces/workspaces.ts">StorageProfileMismatchError</a></code>
- <code><a href="./src/resources/organization/workspaces/workspaces.ts">UserProfileClearedError</a></code>
- <code><a href="./src/resources/organization/workspaces/workspaces.ts">WorkspaceMemberLimitExceededError</a></code>
- <code><a href="./src/resources/organization/workspaces/workspaces.ts">WorkspacePolicyViolationError</a></code>
- <code><a href="./src/resources/organization/workspaces/workspaces.ts">StorageAttachedDuringArchiveError</a></code>
- <code><a href="./src/resources/organization/workspaces/workspaces.ts">WorkspaceCreatedIncompleteError</a></code>

Methods:

- <code title="post /v1/organizations/workspaces">client.organization.workspaces.<a href="./src/resources/organization/workspaces/workspaces.ts">create</a>({ ...params }) -> Workspace</code>
- <code title="get /v1/organizations/workspaces/{workspace_id}">client.organization.workspaces.<a href="./src/resources/organization/workspaces/workspaces.ts">retrieve</a>(workspaceID) -> Workspace</code>
- <code title="post /v1/organizations/workspaces/{workspace_id}">client.organization.workspaces.<a href="./src/resources/organization/workspaces/workspaces.ts">update</a>(workspaceID, { ...params }) -> Workspace</code>
- <code title="get /v1/organizations/workspaces">client.organization.workspaces.<a href="./src/resources/organization/workspaces/workspaces.ts">list</a>({ ...params }) -> WorkspacesPage</code>
- <code title="post /v1/organizations/workspaces/{workspace_id}/archive">client.organization.workspaces.<a href="./src/resources/organization/workspaces/workspaces.ts">archive</a>(workspaceID) -> Workspace</code>
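
Workspaces list `archive` but no `delete`, and `StorageAttachedDuringArchiveError` suggests an individual archive call can fail. A minimal sketch of archiving several workspaces and recording failures per ID, assuming failures surface as rejected promises. `ArchivableLike` and `archiveAll` are hypothetical names.

```typescript
// Hypothetical structural type covering only archive().
interface ArchivableLike {
  archive(id: string): PromiseLike<unknown>;
}

// Hypothetical helper: archive IDs one at a time and keep going on errors.
async function archiveAll(
  resource: ArchivableLike,
  ids: string[],
): Promise<{ archived: string[]; failed: Map<string, unknown> }> {
  const archived: string[] = [];
  const failed = new Map<string, unknown>();
  for (const id of ids) {
    try {
      await resource.archive(id);
      archived.push(id);
    } catch (err) {
      failed.set(id, err); // Assumption: failures are thrown, not returned.
    }
  }
  return { archived, failed };
}
```

Federation issuers, federation rules, and service accounts list the same single-ID `archive` shape, so the helper should fit them too.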

### RateLimits

Types:

- <code><a href="./src/resources/organization/workspaces/rate-limits.ts">WorkspaceRateLimit</a></code>
- <code><a href="./src/resources/organization/workspaces/rate-limits.ts">WorkspaceRateLimitOrganizationSource</a></code>
- <code><a href="./src/resources/organization/workspaces/rate-limits.ts">WorkspaceRateLimitType</a></code>
- <code><a href="./src/resources/organization/workspaces/rate-limits.ts">WorkspaceRateLimitUpdateValue</a></code>
- <code><a href="./src/resources/organization/workspaces/rate-limits.ts">WorkspaceRateLimitValue</a></code>
- <code><a href="./src/resources/organization/workspaces/rate-limits.ts">WorkspaceRateLimitWorkspaceSource</a></code>

Methods:

- <code title="post /v1/organizations/workspaces/{workspace_id}/rate_limits/{rate_limit_id}">client.organization.workspaces.rateLimits.<a href="./src/resources/organization/workspaces/rate-limits.ts">update</a>(rateLimitID, { ...params }) -> WorkspaceRateLimit</code>
- <code title="get /v1/organizations/workspaces/{workspace_id}/rate_limits">client.organization.workspaces.rateLimits.<a href="./src/resources/organization/workspaces/rate-limits.ts">list</a>(workspaceID, { ...params }) -> WorkspaceRateLimitsPageCursor</code>

### Members

Types:

- <code><a href="./src/resources/organization/workspaces/members.ts">MemberRemoveResponse</a></code>

Methods:

- <code title="get /v1/organizations/workspaces/{workspace_id}/members/{user_id}">client.organization.workspaces.members.<a href="./src/resources/organization/workspaces/members.ts">retrieve</a>(userID, { ...params }) -> WorkspaceMember</code>
- <code title="post /v1/organizations/workspaces/{workspace_id}/members/{user_id}">client.organization.workspaces.members.<a href="./src/resources/organization/workspaces/members.ts">update</a>(userID, { ...params }) -> WorkspaceMember</code>
- <code title="get /v1/organizations/workspaces/{workspace_id}/members">client.organization.workspaces.members.<a href="./src/resources/organization/workspaces/members.ts">list</a>(workspaceID, { ...params }) -> WorkspaceMembersPage</code>
- <code title="post /v1/organizations/workspaces/{workspace_id}/members">client.organization.workspaces.members.<a href="./src/resources/organization/workspaces/members.ts">add</a>(workspaceID, { ...params }) -> WorkspaceMember</code>
- <code title="delete /v1/organizations/workspaces/{workspace_id}/members/{user_id}">client.organization.workspaces.members.<a href="./src/resources/organization/workspaces/members.ts">remove</a>(userID, { ...params }) -> MemberRemoveResponse</code>
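
`add` and `update` are separate calls, so setting a role for a user who may not yet be a member takes a lookup first. A minimal sketch, assuming the `params` keys `workspace_id`, `user_id`, and `workspace_role`, and assuming a missing member rejects with `status` 404. `MembersLike` and `setMemberRole` are hypothetical names.

```typescript
// Hypothetical structural type. All params keys are assumptions.
interface MembersLike<Role, Member> {
  retrieve(userID: string, params: { workspace_id: string }): PromiseLike<Member>;
  update(userID: string, params: { workspace_id: string; workspace_role: Role }): PromiseLike<Member>;
  add(workspaceID: string, params: { user_id: string; workspace_role: Role }): PromiseLike<Member>;
}

// Hypothetical helper: add the user if absent, otherwise update the role.
async function setMemberRole<Role, Member>(
  members: MembersLike<Role, Member>,
  workspaceID: string,
  userID: string,
  role: Role,
): Promise<Member> {
  try {
    await members.retrieve(userID, { workspace_id: workspaceID });
  } catch (err) {
    // Assumption: "not a member" is reported as an error with status 404.
    if ((err as { status?: number } | null)?.status !== 404) throw err;
    return await members.add(workspaceID, { user_id: userID, workspace_role: role });
  }
  return await members.update(userID, { workspace_id: workspaceID, workspace_role: role });
}
```

Membership can change between the lookup and the write, so callers should still handle errors from `add` and `update`.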

### ServiceAccounts

Types:

- <code><a href="./src/resources/organization/workspaces/service-accounts.ts">ServiceAccountRemoveResponse</a></code>

Methods:

- <code title="get /v1/organizations/workspaces/{workspace_id}/service_accounts/{service_account_id}">client.organization.workspaces.serviceAccounts.<a href="./src/resources/organization/workspaces/service-accounts.ts">retrieve</a>(serviceAccountID, { ...params }) -> ServiceAccountWorkspaceMember</code>
- <code title="post /v1/organizations/workspaces/{workspace_id}/service_accounts/{service_account_id}">client.organization.workspaces.serviceAccounts.<a href="./src/resources/organization/workspaces/service-accounts.ts">update</a>(serviceAccountID, { ...params }) -> ServiceAccountWorkspaceMember</code>
- <code title="get /v1/organizations/workspaces/{workspace_id}/service_accounts">client.organization.workspaces.serviceAccounts.<a href="./src/resources/organization/workspaces/service-accounts.ts">list</a>(workspaceID, { ...params }) -> ServiceAccountWorkspaceMembersPageCursor</code>
- <code title="post /v1/organizations/workspaces/{workspace_id}/service_accounts">client.organization.workspaces.serviceAccounts.<a href="./src/resources/organization/workspaces/service-accounts.ts">add</a>(workspaceID, { ...params }) -> ServiceAccountWorkspaceMember</code>
- <code title="delete /v1/organizations/workspaces/{workspace_id}/service_accounts/{service_account_id}">client.organization.workspaces.serviceAccounts.<a href="./src/resources/organization/workspaces/service-accounts.ts">remove</a>(serviceAccountID, { ...params }) -> ServiceAccountRemoveResponse</code>
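
The `list`, `add`, and `remove` methods mirror `client.organization.serviceAccounts.workspaces`, with the positional ID swapped: `remove` takes the service account ID here and the workspace ID there. A minimal sketch of both call shapes, where the remaining path ID is passed as `workspace_id` or `service_account_id`. `OrganizationLike` and `removeMembership` are hypothetical names.

```typescript
// Hypothetical structural type.
interface OrganizationLike {
  workspaces: {
    serviceAccounts: {
      remove(serviceAccountID: string, params: { workspace_id: string }): PromiseLike<unknown>;
    };
  };
  serviceAccounts: {
    workspaces: {
      remove(workspaceID: string, params: { service_account_id: string }): PromiseLike<unknown>;
    };
  };
}

// Hypothetical helper: named IDs guard against passing them in the wrong slot.
async function removeMembership(
  org: OrganizationLike,
  via: 'workspace' | 'serviceAccount',
  ids: { workspaceID: string; serviceAccountID: string },
): Promise<void> {
  if (via === 'workspace') {
    await org.workspaces.serviceAccounts.remove(ids.serviceAccountID, {
      workspace_id: ids.workspaceID,
    });
  } else {
    await org.serviceAccounts.workspaces.remove(ids.workspaceID, {
      service_account_id: ids.serviceAccountID,
    });
  }
}
```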

## RateLimits

Types:

- <code><a href="./src/resources/organization/rate-limits.ts">OrganizationRateLimit</a></code>
- <code><a href="./src/resources/organization/rate-limits.ts">OrganizationRateLimitBatchGroup</a></code>
- <code><a href="./src/resources/organization/rate-limits.ts">OrganizationRateLimitFilesGroup</a></code>
- <code><a href="./src/resources/organization/rate-limits.ts">OrganizationRateLimitModelGroup</a></code>
- <code><a href="./src/resources/organization/rate-limits.ts">OrganizationRateLimitSkillsGroup</a></code>
- <code><a href="./src/resources/organization/rate-limits.ts">OrganizationRateLimitTokenCountGroup</a></code>
- <code><a href="./src/resources/organization/rate-limits.ts">OrganizationRateLimitValue</a></code>
- <code><a href="./src/resources/organization/rate-limits.ts">OrganizationRateLimitWebSearchGroup</a></code>

Methods:

- <code title="get /v1/organizations/rate_limits">client.organization.rateLimits.<a href="./src/resources/organization/rate-limits.ts">list</a>({ ...params }) -> OrganizationRateLimitsPageCursor</code>

## ComplianceSettings

Types:

- <code><a href="./src/resources/organization/compliance-settings.ts">ComplianceAPIInUseErrorDetails</a></code>
- <code><a href="./src/resources/organization/compliance-settings.ts">ComplianceSettingsState</a></code>
- <code><a href="./src/resources/organization/compliance-settings.ts">ComplianceSettingsStateDisabled</a></code>
- <code><a href="./src/resources/organization/compliance-settings.ts">ComplianceSettingsStateDisabledParam</a></code>
- <code><a href="./src/resources/organization/compliance-settings.ts">ComplianceSettingsStateEnabled</a></code>
- <code><a href="./src/resources/organization/compliance-settings.ts">ComplianceSettingsStateEnabledParam</a></code>
- <code><a href="./src/resources/organization/compliance-settings.ts">ComplianceSettingsStateParam</a></code>
- <code><a href="./src/resources/organization/compliance-settings.ts">OrganizationComplianceSettings</a></code>
- <code><a href="./src/resources/organization/compliance-settings.ts">ComplianceAPIInUseError</a></code>

Methods:

- <code title="get /v1/organizations/compliance_settings">client.organization.complianceSettings.<a href="./src/resources/organization/compliance-settings.ts">retrieve</a>() -> OrganizationComplianceSettings</code>
- <code title="post /v1/organizations/compliance_settings">client.organization.complianceSettings.<a href="./src/resources/organization/compliance-settings.ts">update</a>({ ...params }) -> OrganizationComplianceSettings</code>
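
Neither method takes an ID, so the settings behave as one object per organization. A minimal sketch of writing only when the current state differs; the settings fields are left generic because they are not listed here. `SingletonSettingsLike` and `updateIfNeeded` are hypothetical names.

```typescript
// Hypothetical structural type for a resource with no ID in its path.
interface SingletonSettingsLike<Settings, Params> {
  retrieve(): PromiseLike<Settings>;
  update(params: Params): PromiseLike<Settings>;
}

// Hypothetical helper: skip the write when `needsChange` returns false.
async function updateIfNeeded<Settings, Params>(
  resource: SingletonSettingsLike<Settings, Params>,
  needsChange: (current: Settings) => boolean,
  params: Params,
): Promise<Settings> {
  const current = await resource.retrieve();
  return needsChange(current) ? await resource.update(params) : current;
}
```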

## Analytics

Types:

- <code><a href="./src/resources/organization/analytics/analytics.ts">AnalyticsArtifactActivity</a></code>
- <code><a href="./src/resources/organization/analytics/analytics.ts">AnalyticsArtifactGroupBy</a></code>
- <code><a href="./src/resources/organization/analytics/analytics.ts">AnalyticsChatCoworkUnifiedChatMetrics</a></code>
- <code><a href="./src/resources/organization/analytics/analytics.ts">AnalyticsChatCoworkUnifiedMetrics</a></code>
- <code><a href="./src/resources/organization/analytics/analytics.ts">AnalyticsChatCoworkUnifiedSessionsMetrics</a></code>
- <code><a href="./src/resources/organization/analytics/analytics.ts">AnalyticsChatMetrics</a></code>
- <code><a href="./src/resources/organization/analytics/analytics.ts">AnalyticsClaudeCodeMetrics</a></code>
- <code><a href="./src/resources/organization/analytics/analytics.ts">AnalyticsClaudeTagMetrics</a></code>
- <code><a href="./src/resources/organization/analytics/analytics.ts">AnalyticsConnectorActivity</a></code>
- <code><a href="./src/resources/organization/analytics/analytics.ts">AnalyticsConnectorChatCoworkUnifiedChatMetrics</a></code>
- <code><a href="./src/resources/organization/analytics/analytics.ts">AnalyticsConnectorChatCoworkUnifiedMetrics</a></code>
- <code><a href="./src/resources/organization/analytics/analytics.ts">AnalyticsConnectorChatCoworkUnifiedSessionsMetrics</a></code>
- <code><a href="./src/resources/organization/analytics/analytics.ts">AnalyticsConnectorChatMetrics</a></code>
- <code><a href="./src/resources/organization/analytics/analytics.ts">AnalyticsConnectorClaudeCodeMetrics</a></code>
- <code><a href="./src/resources/organization/analytics/analytics.ts">AnalyticsConnectorCoworkMetrics</a></code>
- <code><a href="./src/resources/organization/analytics/analytics.ts">AnalyticsConnectorGroupBy</a></code>
- <code><a href="./src/resources/organization/analytics/analytics.ts">AnalyticsConnectorOfficeMetrics</a></code>
- <code><a href="./src/resources/organization/analytics/analytics.ts">AnalyticsConnectorOfficeProductMetrics</a></code>
- <code><a href="./src/resources/organization/analytics/analytics.ts">AnalyticsCoreCodeMetrics</a></code>
- <code><a href="./src/resources/organization/analytics/analytics.ts">AnalyticsCoworkMetrics</a></code>
- <code><a href="./src/resources/organization/analytics/analytics.ts">AnalyticsDesignMetrics</a></code>
- <code><a href="./src/resources/organization/analytics/analytics.ts">AnalyticsLinesOfCode</a></code>
- <code><a href="./src/resources/organization/analytics/analytics.ts">AnalyticsOfficeMetrics</a></code>
- <code><a href="./src/resources/organization/analytics/analytics.ts">AnalyticsOfficeProductMetrics</a></code>
- <code><a href="./src/resources/organization/analytics/analytics.ts">AnalyticsOrder</a></code>
- <code><a href="./src/resources/organization/analytics/analytics.ts">AnalyticsPluginActivity</a></code>
- <code><a href="./src/resources/organization/analytics/analytics.ts">AnalyticsPluginChatCoworkUnifiedMetrics</a></code>
- <code><a href="./src/resources/organization/analytics/analytics.ts">AnalyticsPluginClaudeCodeMetrics</a></code>
- <code><a href="./src/resources/organization/analytics/analytics.ts">AnalyticsPluginCoworkMetrics</a></code>
- <code><a href="./src/resources/organization/analytics/analytics.ts">AnalyticsPluginGroupBy</a></code>
- <code><a href="./src/resources/organization/analytics/analytics.ts">AnalyticsProjectActivity</a></code>
- <code><a href="./src/resources/organization/analytics/analytics.ts">AnalyticsProjectGroupBy</a></code>
- <code><a href="./src/resources/organization/analytics/analytics.ts">AnalyticsScienceMetrics</a></code>
- <code><a href="./src/resources/organization/analytics/analytics.ts">AnalyticsSingleDayActivitySummary</a></code>
- <code><a href="./src/resources/organization/analytics/analytics.ts">AnalyticsSkillActivity</a></code>
- <code><a href="./src/resources/organization/analytics/analytics.ts">AnalyticsSkillChatCoworkUnifiedChatMetrics</a></code>
- <code><a href="./src/resources/organization/analytics/analytics.ts">AnalyticsSkillChatCoworkUnifiedMetrics</a></code>
- <code><a href="./src/resources/organization/analytics/analytics.ts">AnalyticsSkillChatCoworkUnifiedSessionsMetrics</a></code>
- <code><a href="./src/resources/organization/analytics/analytics.ts">AnalyticsSkillChatMetrics</a></code>
- <code><a href="./src/resources/organization/analytics/analytics.ts">AnalyticsSkillClaudeCodeMetrics</a></code>
- <code><a href="./src/resources/organization/analytics/analytics.ts">AnalyticsSkillCoworkMetrics</a></code>
- <code><a href="./src/resources/organization/analytics/analytics.ts">AnalyticsSkillGroupBy</a></code>
- <code><a href="./src/resources/organization/analytics/analytics.ts">AnalyticsSkillOfficeMetrics</a></code>
- <code><a href="./src/resources/organization/analytics/analytics.ts">AnalyticsSkillOfficeProductMetrics</a></code>
- <code><a href="./src/resources/organization/analytics/analytics.ts">AnalyticsToolActionCounts</a></code>
- <code><a href="./src/resources/organization/analytics/analytics.ts">AnalyticsToolActions</a></code>
- <code><a href="./src/resources/organization/analytics/analytics.ts">AnalyticsUser</a></code>
- <code><a href="./src/resources/organization/analytics/analytics.ts">AnalyticsUserActivity</a></code>
- <code><a href="./src/resources/organization/analytics/analytics.ts">AnalyticsUserGroupBy</a></code>

### Summaries

Methods:

- <code title="get /v1/organizations/analytics/summaries">client.organization.analytics.summaries.<a href="./src/resources/organization/analytics/summaries.ts">list</a>({ ...params }) -> AnalyticsSingleDayActivitySummariesPageCursor</code>

### Users

Methods:

- <code title="get /v1/organizations/analytics/users">client.organization.analytics.users.<a href="./src/resources/organization/analytics/users.ts">list</a>({ ...params }) -> AnalyticsUserActivitiesPageCursor</code>

### Apps

#### Chat

##### Projects

Methods:

- <code title="get /v1/organizations/analytics/apps/chat/projects">client.organization.analytics.apps.chat.projects.<a href="./src/resources/organization/analytics/apps/chat/projects.ts">list</a>({ ...params }) -> AnalyticsProjectActivitiesPageCursor</code>

### Connectors

Methods:

- <code title="get /v1/organizations/analytics/connectors">client.organization.analytics.connectors.<a href="./src/resources/organization/analytics/connectors.ts">list</a>({ ...params }) -> AnalyticsConnectorActivitiesPageCursor</code>

### Plugins

Methods:

- <code title="get /v1/organizations/analytics/plugins">client.organization.analytics.plugins.<a href="./src/resources/organization/analytics/plugins.ts">list</a>({ ...params }) -> AnalyticsPluginActivitiesPageCursor</code>

### Skills

Methods:

- <code title="get /v1/organizations/analytics/skills">client.organization.analytics.skills.<a href="./src/resources/organization/analytics/skills.ts">list</a>({ ...params }) -> AnalyticsSkillActivitiesPageCursor</code>

### Artifacts

Methods:

- <code title="get /v1/organizations/analytics/artifacts">client.organization.analytics.artifacts.<a href="./src/resources/organization/analytics/artifacts.ts">list</a>({ ...params }) -> AnalyticsArtifactActivitiesPageCursor</code>
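
Every analytics sub-resource above exposes only `list({ ...params })`, so they can be queried through one code path. A minimal sketch that counts rows per endpoint concurrently, assuming each `list` is async-iterable and the chosen endpoints accept the same `params`. `AnalyticsListLike` and `countRows` are hypothetical names.

```typescript
// Hypothetical structural type. Assumption: list() is async-iterable.
interface AnalyticsListLike<Params> {
  list(params: Params): AsyncIterable<unknown>;
}

// Hypothetical helper: drain each endpoint concurrently and count its rows.
async function countRows<Params>(
  endpoints: Record<string, AnalyticsListLike<Params>>,
  params: Params, // Assumption: one params object suits every endpoint passed in.
): Promise<Record<string, number>> {
  const counts: Record<string, number> = {};
  await Promise.all(
    Object.keys(endpoints).map(async (label) => {
      let total = 0;
      for await (const _row of endpoints[label]!.list(params)) total += 1;
      counts[label] = total;
    }),
  );
  return counts;
}
```

For example, pass `{ skills: client.organization.analytics.skills, plugins: client.organization.analytics.plugins }` as `endpoints`.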

## SpendLimits

Types:

- <code><a href="./src/resources/organization/spend-limits/spend-limits.ts">SpendLimit</a></code>
- <code><a href="./src/resources/organization/spend-limits/spend-limits.ts">SpendLimitAutoRaise</a></code>
- <code><a href="./src/resources/organization/spend-limits/spend-limits.ts">SpendLimitAutoRaiseRevertsTo</a></code>
- <code><a href="./src/resources/organization/spend-limits/spend-limits.ts">SpendLimitAutoRaiseRevertsToAmount</a></code>
- <code><a href="./src/resources/organization/spend-limits/spend-limits.ts">SpendLimitAutoRaiseRevertsToInherited</a></code>
- <code><a href="./src/resources/organization/spend-limits/spend-limits.ts">SpendLimitOrganizationScope</a></code>
- <code><a href="./src/resources/organization/spend-limits/spend-limits.ts">SpendLimitOrganizationServiceScope</a></code>
- <code><a href="./src/resources/organization/spend-limits/spend-limits.ts">SpendLimitPeriod</a></code>
- <code><a href="./src/resources/organization/spend-limits/spend-limits.ts">SpendLimitRBACGroupScope</a></code>
- <code><a href="./src/resources/organization/spend-limits/spend-limits.ts">SpendLimitScopedAPIKeyActor</a></code>
- <code><a href="./src/resources/organization/spend-limits/spend-limits.ts">SpendLimitSeatTierScope</a></code>
- <code><a href="./src/resources/organization/spend-limits/spend-limits.ts">SpendLimitUsageTierScope</a></code>
- <code><a href="./src/resources/organization/spend-limits/spend-limits.ts">SpendLimitUserActor</a></code>
- <code><a href="./src/resources/organization/spend-limits/spend-limits.ts">SpendLimitUserScope</a></code>
- <code><a href="./src/resources/organization/spend-limits/spend-limits.ts">SpendLimitWorkspaceScope</a></code>
- <code><a href="./src/resources/organization/spend-limits/spend-limits.ts">SpendSummary</a></code>

### Effective

Methods:

- <code title="get /v1/organizations/spend_limits/effective">client.organization.spendLimits.effective.<a href="./src/resources/organization/spend-limits/effective.ts">list</a>({ ...params }) -> SpendSummariesPageCursor</code>

### IncreaseRequests

Types:

- <code><a href="./src/resources/organization/spend-limits/increase-requests.ts">SpendLimitIncreaseRequest</a></code>
- <code><a href="./src/resources/organization/spend-limits/increase-requests.ts">SpendLimitIncreaseRequestActor</a></code>
- <code><a href="./src/resources/organization/spend-limits/increase-requests.ts">SpendLimitIncreaseRequestAutoApprovalResolution</a></code>
- <code><a href="./src/resources/organization/spend-limits/increase-requests.ts">SpendLimitIncreaseRequestDecisionResolution</a></code>
- <code><a href="./src/resources/organization/spend-limits/increase-requests.ts">SpendLimitIncreaseRequestResolution</a></code>
- <code><a href="./src/resources/organization/spend-limits/increase-requests.ts">SpendLimitIncreaseRequestResolvedBy</a></code>
- <code><a href="./src/resources/organization/spend-limits/increase-requests.ts">SpendLimitIncreaseRequestStatus</a></code>
- <code><a href="./src/resources/organization/spend-limits/increase-requests.ts">IncreaseRequestApproveResponse</a></code>

Methods:

- <code title="get /v1/organizations/spend_limit_increase_requests/{spend_limit_increase_request_id}">client.organization.spendLimits.increaseRequests.<a href="./src/resources/organization/spend-limits/increase-requests.ts">retrieve</a>(spendLimitIncreaseRequestID) -> SpendLimitIncreaseRequest</code>
- <code title="get /v1/organizations/spend_limit_increase_requests">client.organization.spendLimits.increaseRequests.<a href="./src/resources/organization/spend-limits/increase-requests.ts">list</a>({ ...params }) -> SpendLimitIncreaseRequestsPageCursor</code>
- <code title="post /v1/organizations/spend_limit_increase_requests/{spend_limit_increase_request_id}/approve">client.organization.spendLimits.increaseRequests.<a href="./src/resources/organization/spend-limits/increase-requests.ts">approve</a>(spendLimitIncreaseRequestID, { ...params }) -> IncreaseRequestApproveResponse</code>
- <code title="post /v1/organizations/spend_limit_increase_requests/{spend_limit_increase_request_id}/deny">client.organization.spendLimits.increaseRequests.<a href="./src/resources/organization/spend-limits/increase-requests.ts">deny</a>(spendLimitIncreaseRequestID, { ...params }) -> SpendLimitIncreaseRequest</code>
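
`approve` and `deny` return different types (`IncreaseRequestApproveResponse` and `SpendLimitIncreaseRequest`), so code that can take either path has to keep them apart. A sketch of one way to do that, where `Fields`, `IncreaseRequestsLike`, `Decision`, and `decideRequest` are hypothetical stand-ins and the request and parameter fields are left to the caller.

```typescript
// Hypothetical stand-in for the SDK's request, response, and parameter types.
type Fields = Record<string, unknown>;

// Assumption: mirrors the method shapes of spendLimits.increaseRequests.
interface IncreaseRequestsLike {
  retrieve(id: string): Promise<Fields>;
  approve(id: string, params: Fields): Promise<Fields>;
  deny(id: string, params: Fields): Promise<Fields>;
}

// Tagged union so callers know which response type they received.
type Decision =
  | { kind: 'approved'; response: Fields }
  | { kind: 'denied'; request: Fields };

async function decideRequest(
  requests: IncreaseRequestsLike,
  id: string,
  shouldApprove: (request: Fields) => boolean,
  params: { approve: Fields; deny: Fields },
): Promise<Decision> {
  // Fetch the request first so the policy callback sees its current contents.
  const request = await requests.retrieve(id);
  if (shouldApprove(request)) {
    return { kind: 'approved', response: await requests.approve(id, params.approve) };
  }
  return { kind: 'denied', request: await requests.deny(id, params.deny) };
}
```

In real code, the SDK's exported types would replace `Fields`.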

## RBACGroups

Types:

- <code><a href="./src/resources/organization/rbac-groups/rbac-groups.ts">DeletedRBACGroup</a></code>
- <code><a href="./src/resources/organization/rbac-groups/rbac-groups.ts">RBACGroup</a></code>
- <code><a href="./src/resources/organization/rbac-groups/rbac-groups.ts">RBACGroupGrantsOwnerAccessErrorDetails</a></code>
- <code><a href="./src/resources/organization/rbac-groups/rbac-groups.ts">RBACGroupOwnerAccessUnconfirmedErrorDetails</a></code>
- <code><a href="./src/resources/organization/rbac-groups/rbac-groups.ts">RBACGroupGrantsOwnerAccessError</a></code>
- <code><a href="./src/resources/organization/rbac-groups/rbac-groups.ts">RBACGroupOwnerAccessUnconfirmedError</a></code>

Methods:

- <code title="post /v1/organizations/rbac_groups">client.organization.rbacGroups.<a href="./src/resources/organization/rbac-groups/rbac-groups.ts">create</a>({ ...params }) -> RBACGroup</code>
- <code title="get /v1/organizations/rbac_groups/{rbac_group_id}">client.organization.rbacGroups.<a href="./src/resources/organization/rbac-groups/rbac-groups.ts">retrieve</a>(rbacGroupID) -> RBACGroup</code>
- <code title="post /v1/organizations/rbac_groups/{rbac_group_id}">client.organization.rbacGroups.<a href="./src/resources/organization/rbac-groups/rbac-groups.ts">update</a>(rbacGroupID, { ...params }) -> RBACGroup</code>
- <code title="get /v1/organizations/rbac_groups">client.organization.rbacGroups.<a href="./src/resources/organization/rbac-groups/rbac-groups.ts">list</a>({ ...params }) -> RBACGroupsPageCursor</code>
- <code title="delete /v1/organizations/rbac_groups/{rbac_group_id}">client.organization.rbacGroups.<a href="./src/resources/organization/rbac-groups/rbac-groups.ts">delete</a>(rbacGroupID) -> DeletedRBACGroup</code>

### Members

Types:

- <code><a href="./src/resources/organization/rbac-groups/members.ts">DeletedRBACGroupMember</a></code>
- <code><a href="./src/resources/organization/rbac-groups/members.ts">RBACGroupMember</a></code>

Methods:

- <code title="get /v1/organizations/rbac_groups/{rbac_group_id}/members">client.organization.rbacGroups.members.<a href="./src/resources/organization/rbac-groups/members.ts">list</a>(rbacGroupID, { ...params }) -> RBACGroupMembersPageCursor</code>
- <code title="post /v1/organizations/rbac_groups/{rbac_group_id}/members">client.organization.rbacGroups.members.<a href="./src/resources/organization/rbac-groups/members.ts">add</a>(rbacGroupID, { ...params }) -> RBACGroupMember</code>
- <code title="delete /v1/organizations/rbac_groups/{rbac_group_id}/members/{user_id}">client.organization.rbacGroups.members.<a href="./src/resources/organization/rbac-groups/members.ts">remove</a>(userID, { ...params }) -> DeletedRBACGroupMember</code>
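
`add` takes the group ID positionally, while `remove` takes the user ID positionally even though its path also contains `{rbac_group_id}`. A sketch of moving a user between groups, assuming `remove` receives the group through an `rbac_group_id` parameter and `add` receives the user through a `user_id` parameter. Both parameter names, `MembersLike`, and `moveMember` are assumptions.

```typescript
// Assumption: parameter names follow the snake_case path placeholders.
interface MembersLike {
  add(rbacGroupID: string, params: { user_id: string }): Promise<unknown>;
  remove(userID: string, params: { rbac_group_id: string }): Promise<unknown>;
}

// Hypothetical helper that moves one user from one group to another.
async function moveMember(
  members: MembersLike,
  userID: string,
  fromGroupID: string,
  toGroupID: string,
): Promise<void> {
  if (fromGroupID === toGroupID) return; // avoid removing the only membership
  // Add first: if this call throws, the original membership is untouched.
  await members.add(toGroupID, { user_id: userID });
  await members.remove(userID, { rbac_group_id: fromGroupID });
}
```

The two calls are not atomic, so a failure in `remove` leaves the user in both groups.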

## RBACRoles

Types:

- <code><a href="./src/resources/organization/rbac-roles/rbac-roles.ts">RBACRole</a></code>
- <code><a href="./src/resources/organization/rbac-roles/rbac-roles.ts">RBACRoleSource</a></code>
- <code><a href="./src/resources/organization/rbac-roles/rbac-roles.ts">RBACRoleSourceBuiltIn</a></code>
- <code><a href="./src/resources/organization/rbac-roles/rbac-roles.ts">RBACRoleSourceCustom</a></code>

Methods:

- <code title="get /v1/organizations/rbac_roles/{rbac_role_id}">client.organization.rbacRoles.<a href="./src/resources/organization/rbac-roles/rbac-roles.ts">retrieve</a>(rbacRoleID) -> RBACRole</code>
- <code title="get /v1/organizations/rbac_roles">client.organization.rbacRoles.<a href="./src/resources/organization/rbac-roles/rbac-roles.ts">list</a>({ ...params }) -> RBACRolesPageCursor</code>

### Permissions

Types:

- <code><a href="./src/resources/organization/rbac-roles/permissions.ts">RBACAllConnectorsPermissionResource</a></code>
- <code><a href="./src/resources/organization/rbac-roles/permissions.ts">RBACConnectorPermissionResource</a></code>
- <code><a href="./src/resources/organization/rbac-roles/permissions.ts">RBACConnectorScopePermissionResource</a></code>
- <code><a href="./src/resources/organization/rbac-roles/permissions.ts">RBACConnectorToolPermissionResource</a></code>
- <code><a href="./src/resources/organization/rbac-roles/permissions.ts">RBACOrganizationPermissionResource</a></code>
- <code><a href="./src/resources/organization/rbac-roles/permissions.ts">RBACRolePermission</a></code>

Methods:

- <code title="get /v1/organizations/rbac_roles/{rbac_role_id}/permissions">client.organization.rbacRoles.permissions.<a href="./src/resources/organization/rbac-roles/permissions.ts">list</a>(rbacRoleID, { ...params }) -> RBACRolePermissionsPageCursor</code>
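
Permissions are listed per role, so a full overview combines `rbacRoles.list` with `rbacRoles.permissions.list`. A minimal sketch, assuming both results are async iterable, their parameters are optional, and each role has an `id` field. `Permission`, `RolesLike`, and `permissionsByRole` are hypothetical names.

```typescript
// Hypothetical stand-in for RBACRolePermission.
type Permission = Record<string, unknown>;

// Assumption: roles expose `id`, and both list results support `for await`.
interface RolesLike {
  list(): AsyncIterable<{ id: string }>;
  permissions: { list(rbacRoleID: string): AsyncIterable<Permission> };
}

async function permissionsByRole(roles: RolesLike): Promise<Map<string, Permission[]>> {
  const result = new Map<string, Permission[]>();
  for await (const role of roles.list()) {
    const permissions: Permission[] = [];
    // One permissions listing per role, run sequentially.
    for await (const permission of roles.permissions.list(role.id)) {
      permissions.push(permission);
    }
    result.set(role.id, permissions); // roles with no permissions map to []
  }
  return result;
}
```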

## Plugins

Types:

- <code><a href="./src/resources/organization/plugins/plugins.ts">DeletedPlugin</a></code>
- <code><a href="./src/resources/organization/plugins/plugins.ts">Plugin</a></code>
- <code><a href="./src/resources/organization/plugins/plugins.ts">PluginActor</a></code>
- <code><a href="./src/resources/organization/plugins/plugins.ts">PluginAPIActor</a></code>
- <code><a href="./src/resources/organization/plugins/plugins.ts">PluginComponent</a></code>
- <code><a href="./src/resources/organization/plugins/plugins.ts">PluginContentScan</a></code>
- <code><a href="./src/resources/organization/plugins/plugins.ts">PluginInstallationPreference</a></code>
- <code><a href="./src/resources/organization/plugins/plugins.ts">PluginInstallationTarget</a></code>
- <code><a href="./src/resources/organization/plugins/plugins.ts">PluginNameTakenErrorDetails</a></code>
- <code><a href="./src/resources/organization/plugins/plugins.ts">PluginOwner</a></code>
- <code><a href="./src/resources/organization/plugins/plugins.ts">PluginOwnerOrganization</a></code>
- <code><a href="./src/resources/organization/plugins/plugins.ts">PluginOwnerType</a></code>
- <code><a href="./src/resources/organization/plugins/plugins.ts">PluginOwnerUser</a></code>
- <code><a href="./src/resources/organization/plugins/plugins.ts">PluginReach</a></code>
- <code><a href="./src/resources/organization/plugins/plugins.ts">PluginShareTarget</a></code>
- <code><a href="./src/resources/organization/plugins/plugins.ts">PluginTargetOrganization</a></code>
- <code><a href="./src/resources/organization/plugins/plugins.ts">PluginTargetOrganizationMember</a></code>
- <code><a href="./src/resources/organization/plugins/plugins.ts">PluginTargetRBACGroup</a></code>
- <code><a href="./src/resources/organization/plugins/plugins.ts">PluginUserActor</a></code>
- <code><a href="./src/resources/organization/plugins/plugins.ts">RegistrationPendingErrorDetails</a></code>
- <code><a href="./src/resources/organization/plugins/plugins.ts">ScanFailedErrorDetails</a></code>
- <code><a href="./src/resources/organization/plugins/plugins.ts">ScanPendingErrorDetails</a></code>
- <code><a href="./src/resources/organization/plugins/plugins.ts">ScanFailedError</a></code>
- <code><a href="./src/resources/organization/plugins/plugins.ts">PluginNameTakenError</a></code>
- <code><a href="./src/resources/organization/plugins/plugins.ts">ScanPendingError</a></code>
- <code><a href="./src/resources/organization/plugins/plugins.ts">RegistrationPendingError</a></code>

Methods:

- <code title="post /v1/organizations/plugins">client.organization.plugins.<a href="./src/resources/organization/plugins/plugins.ts">create</a>({ ...params }) -> Plugin</code>
- <code title="get /v1/organizations/plugins/{plugin_id}">client.organization.plugins.<a href="./src/resources/organization/plugins/plugins.ts">retrieve</a>(pluginID, { ...params }) -> Plugin</code>
- <code title="post /v1/organizations/plugins/{plugin_id}">client.organization.plugins.<a href="./src/resources/organization/plugins/plugins.ts">update</a>(pluginID, { ...params }) -> Plugin</code>
- <code title="get /v1/organizations/plugins">client.organization.plugins.<a href="./src/resources/organization/plugins/plugins.ts">list</a>({ ...params }) -> PluginsPageCursor</code>
- <code title="delete /v1/organizations/plugins/{plugin_id}">client.organization.plugins.<a href="./src/resources/organization/plugins/plugins.ts">delete</a>(pluginID) -> DeletedPlugin</code>

### Versions

Types:

- <code><a href="./src/resources/organization/plugins/versions.ts">PluginVersion</a></code>

Methods:

- <code title="post /v1/organizations/plugins/{plugin_id}/versions">client.organization.plugins.versions.<a href="./src/resources/organization/plugins/versions.ts">create</a>(pluginID, { ...params }) -> PluginVersion</code>
- <code title="get /v1/organizations/plugins/{plugin_id}/versions/{version}">client.organization.plugins.versions.<a href="./src/resources/organization/plugins/versions.ts">retrieve</a>(version, { ...params }) -> PluginVersion</code>
- <code title="get /v1/organizations/plugins/{plugin_id}/versions">client.organization.plugins.versions.<a href="./src/resources/organization/plugins/versions.ts">list</a>(pluginID, { ...params }) -> PluginVersionsPageCursor</code>
- <code title="get /v1/organizations/plugins/{plugin_id}/versions/{version}/content">client.organization.plugins.versions.<a href="./src/resources/organization/plugins/versions.ts">download</a>(version, { ...params }) -> Response</code>
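
Unlike the other methods here, `download` returns a raw `Response` rather than a parsed object, so the caller reads the body. A sketch that buffers the content in memory, assuming a Fetch-style `Response`, a string `version`, and a `plugin_id` parameter for the plugin. `VersionsLike` and `downloadVersion` are hypothetical names.

```typescript
// Assumption: `plugin_id` is passed in params, and the response is Fetch-style.
interface VersionsLike {
  download(
    version: string,
    params: { plugin_id: string },
  ): Promise<{ arrayBuffer(): Promise<ArrayBuffer> }>;
}

// Hypothetical helper that returns the version's content as bytes.
async function downloadVersion(
  versions: VersionsLike,
  pluginID: string,
  version: string,
): Promise<Uint8Array> {
  const response = await versions.download(version, { plugin_id: pluginID });
  // Reads the entire body into memory.
  return new Uint8Array(await response.arrayBuffer());
}
```

For large payloads, streaming the response body to disk would avoid holding the whole download in memory.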

### InstallationSettings

Types:

- <code><a href="./src/resources/organization/plugins/installation-settings.ts">DeletedPluginInstallationSetting</a></code>
- <code><a href="./src/resources/organization/plugins/installation-settings.ts">PluginInstallationSetting</a></code>

Methods:

- <code title="post /v1/organizations/plugins/{plugin_id}/installation_settings/{target}">client.organization.plugins.installationSettings.<a href="./src/resources/organization/plugins/installation-settings.ts">update</a>(target, { ...params }) -> PluginInstallationSetting</code>
- <code title="get /v1/organizations/plugins/{plugin_id}/installation_settings">client.organization.plugins.installationSettings.<a href="./src/resources/organization/plugins/installation-settings.ts">list</a>(pluginID, { ...params }) -> PluginInstallationSettingsPageCursor</code>
- <code title="delete /v1/organizations/plugins/{plugin_id}/installation_settings/{target}">client.organization.plugins.installationSettings.<a href="./src/resources/organization/plugins/installation-settings.ts">remove</a>(target, { ...params }) -> DeletedPluginInstallationSetting</code>

### Shares

Types:

- <code><a href="./src/resources/organization/plugins/shares.ts">PluginShare</a></code>

Methods:

- <code title="get /v1/organizations/plugins/{plugin_id}/shares">client.organization.plugins.shares.<a href="./src/resources/organization/plugins/shares.ts">list</a>(pluginID, { ...params }) -> PluginSharesPageCursor</code>

## PluginMarketplaces

Types:

- <code><a href="./src/resources/organization/plugin-marketplaces.ts">PluginMarketplace</a></code>
- <code><a href="./src/resources/organization/plugin-marketplaces.ts">PluginMarketplaceSource</a></code>
- <code><a href="./src/resources/organization/plugin-marketplaces.ts">PluginMarketplaceValidationPluginErrorObject</a></code>
- <code><a href="./src/resources/organization/plugin-marketplaces.ts">PluginMarketplaceValidationPluginWarning</a></code>
- <code><a href="./src/resources/organization/plugin-marketplaces.ts">PluginMarketplaceValidationPluginWarnings</a></code>
- <code><a href="./src/resources/organization/plugin-marketplaces.ts">PluginMarketplaceValidationReport</a></code>

Methods:

- <code title="get /v1/organizations/plugin_marketplaces/{marketplace_id}">client.organization.pluginMarketplaces.<a href="./src/resources/organization/plugin-marketplaces.ts">retrieve</a>(marketplaceID, { ...params }) -> PluginMarketplace</code>
- <code title="post /v1/organizations/plugin_marketplaces/{marketplace_id}">client.organization.pluginMarketplaces.<a href="./src/resources/organization/plugin-marketplaces.ts">update</a>(marketplaceID, { ...params }) -> PluginMarketplace</code>
- <code title="get /v1/organizations/plugin_marketplaces">client.organization.pluginMarketplaces.<a href="./src/resources/organization/plugin-marketplaces.ts">list</a>({ ...params }) -> PluginMarketplacesPageCursor</code>
- <code title="post /v1/organizations/plugin_marketplaces/validate_archive">client.organization.pluginMarketplaces.<a href="./src/resources/organization/plugin-marketplaces.ts">validateArchive</a>({ ...params }) -> PluginMarketplaceValidationReport</code>
- <code title="post /v1/organizations/plugin_marketplaces/validate_repository">client.organization.pluginMarketplaces.<a href="./src/resources/organization/plugin-marketplaces.ts">validateRepository</a>({ ...params }) -> PluginMarketplaceValidationReport</code>

## TelemetryDestinations

Types:

- <code><a href="./src/resources/organization/telemetry-destinations/telemetry-destinations.ts">DeletedTelemetryDestination</a></code>
- <code><a href="./src/resources/organization/telemetry-destinations/telemetry-destinations.ts">TelemetryDestination</a></code>
- <code><a href="./src/resources/organization/telemetry-destinations/telemetry-destinations.ts">TelemetryDestinationContentMode</a></code>
- <code><a href="./src/resources/organization/telemetry-destinations/telemetry-destinations.ts">TelemetryDestinationDeliveryHealth</a></code>
- <code><a href="./src/resources/organization/telemetry-destinations/telemetry-destinations.ts">TelemetryDestinationDisabledReason</a></code>
- <code><a href="./src/resources/organization/telemetry-destinations/telemetry-destinations.ts">TelemetryDestinationDisabledReasonCaller</a></code>
- <code><a href="./src/resources/organization/telemetry-destinations/telemetry-destinations.ts">TelemetryDestinationDisabledReasonInvalidAddress</a></code>
- <code><a href="./src/resources/organization/telemetry-destinations/telemetry-destinations.ts">TelemetryDestinationDisabledReasonRedirect</a></code>
- <code><a href="./src/resources/organization/telemetry-destinations/telemetry-destinations.ts">TelemetryDestinationDisabledReasonSustainedFailure</a></code>
- <code><a href="./src/resources/organization/telemetry-destinations/telemetry-destinations.ts">TelemetryDestinationSignalDeliveryHealth</a></code>
- <code><a href="./src/resources/organization/telemetry-destinations/telemetry-destinations.ts">TelemetryDestinationState</a></code>
- <code><a href="./src/resources/organization/telemetry-destinations/telemetry-destinations.ts">TelemetryDestinationStateDisabled</a></code>
- <code><a href="./src/resources/organization/telemetry-destinations/telemetry-destinations.ts">TelemetryDestinationStateDisabledParams</a></code>
- <code><a href="./src/resources/organization/telemetry-destinations/telemetry-destinations.ts">TelemetryDestinationStateEnabled</a></code>
- <code><a href="./src/resources/organization/telemetry-destinations/telemetry-destinations.ts">TelemetryDestinationStateEnabledParams</a></code>
- <code><a href="./src/resources/organization/telemetry-destinations/telemetry-destinations.ts">TelemetryDestinationStateParams</a></code>
- <code><a href="./src/resources/organization/telemetry-destinations/telemetry-destinations.ts">TelemetryDestinationTestFailure</a></code>
- <code><a href="./src/resources/organization/telemetry-destinations/telemetry-destinations.ts">TelemetryDestinationTestResponse</a></code>
- <code><a href="./src/resources/organization/telemetry-destinations/telemetry-destinations.ts">TelemetryDestinationTestResult</a></code>
- <code><a href="./src/resources/organization/telemetry-destinations/telemetry-destinations.ts">TelemetryDestinationTestSuccess</a></code>
- <code><a href="./src/resources/organization/telemetry-destinations/telemetry-destinations.ts">TelemetryDestinationTraces</a></code>
- <code><a href="./src/resources/organization/telemetry-destinations/telemetry-destinations.ts">TelemetryDestinationTracesParams</a></code>
- <code><a href="./src/resources/organization/telemetry-destinations/telemetry-destinations.ts">TelemetryDestinationWorkspaces</a></code>
- <code><a href="./src/resources/organization/telemetry-destinations/telemetry-destinations.ts">TelemetryDestinationWorkspacesAll</a></code>
- <code><a href="./src/resources/organization/telemetry-destinations/telemetry-destinations.ts">TelemetryDestinationWorkspacesAllParams</a></code>
- <code><a href="./src/resources/organization/telemetry-destinations/telemetry-destinations.ts">TelemetryDestinationWorkspacesExclude</a></code>
- <code><a href="./src/resources/organization/telemetry-destinations/telemetry-destinations.ts">TelemetryDestinationWorkspacesExcludeParams</a></code>
- <code><a href="./src/resources/organization/telemetry-destinations/telemetry-destinations.ts">TelemetryDestinationWorkspacesInclude</a></code>
- <code><a href="./src/resources/organization/telemetry-destinations/telemetry-destinations.ts">TelemetryDestinationWorkspacesIncludeParams</a></code>
- <code><a href="./src/resources/organization/telemetry-destinations/telemetry-destinations.ts">TelemetryDestinationWorkspacesParams</a></code>

Methods:

- <code title="post /v1/organizations/telemetry_destinations">client.organization.telemetryDestinations.<a href="./src/resources/organization/telemetry-destinations/telemetry-destinations.ts">create</a>({ ...params }) -> TelemetryDestination</code>
- <code title="get /v1/organizations/telemetry_destinations/{destination_id}">client.organization.telemetryDestinations.<a href="./src/resources/organization/telemetry-destinations/telemetry-destinations.ts">retrieve</a>(destinationID) -> TelemetryDestination</code>
- <code title="post /v1/organizations/telemetry_destinations/{destination_id}">client.organization.telemetryDestinations.<a href="./src/resources/organization/telemetry-destinations/telemetry-destinations.ts">update</a>(destinationID, { ...params }) -> TelemetryDestination</code>
- <code title="get /v1/organizations/telemetry_destinations">client.organization.telemetryDestinations.<a href="./src/resources/organization/telemetry-destinations/telemetry-destinations.ts">list</a>({ ...params }) -> TelemetryDestinationsPageCursor</code>
- <code title="delete /v1/organizations/telemetry_destinations/{destination_id}">client.organization.telemetryDestinations.<a href="./src/resources/organization/telemetry-destinations/telemetry-destinations.ts">delete</a>(destinationID) -> DeletedTelemetryDestination</code>
- <code title="post /v1/organizations/telemetry_destinations/{destination_id}/test">client.organization.telemetryDestinations.<a href="./src/resources/organization/telemetry-destinations/telemetry-destinations.ts">test</a>(destinationID) -> TelemetryDestinationTestResponse</code>
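
`create`, `test`, and `delete` can be chained so that a destination is kept only if its test passes. A sketch that leaves reading the ID of the created destination to a caller-supplied `idOf` callback. The shape of `TelemetryDestinationTestResponse` is left to a caller-supplied `passed` callback, and `Fields`, `DestinationsLike`, and `createTestedDestination` are hypothetical names.

```typescript
// Hypothetical stand-in for the SDK's parameter and response types.
type Fields = Record<string, unknown>;

interface DestinationsLike {
  create(params: Fields): Promise<Fields>;
  test(destinationID: string): Promise<Fields>;
  delete(destinationID: string): Promise<unknown>;
}

async function createTestedDestination(
  destinations: DestinationsLike,
  params: Fields,
  idOf: (destination: Fields) => string,
  passed: (result: Fields) => boolean,
): Promise<Fields | null> {
  const destination = await destinations.create(params);
  const destinationID = idOf(destination);
  let keep = false;
  try {
    keep = passed(await destinations.test(destinationID));
  } finally {
    // Clean up when the test fails and also when the test call throws.
    if (!keep) await destinations.delete(destinationID);
  }
  return keep ? destination : null;
}
```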

### Workspaces

Types:

- <code><a href="./src/resources/organization/telemetry-destinations/workspaces.ts">DeletedTelemetryDestinationWorkspace</a></code>
- <code><a href="./src/resources/organization/telemetry-destinations/workspaces.ts">TelemetryDestinationWorkspace</a></code>

Methods:

- <code title="get /v1/organizations/telemetry_destinations/{destination_id}/workspaces">client.organization.telemetryDestinations.workspaces.<a href="./src/resources/organization/telemetry-destinations/workspaces.ts">list</a>(destinationID, { ...params }) -> TelemetryDestinationWorkspacesPageCursor</code>
- <code title="post /v1/organizations/telemetry_destinations/{destination_id}/workspaces/{workspace_id}">client.organization.telemetryDestinations.workspaces.<a href="./src/resources/organization/telemetry-destinations/workspaces.ts">add</a>(workspaceID, { ...params }) -> TelemetryDestinationWorkspace</code>
- <code title="delete /v1/organizations/telemetry_destinations/{destination_id}/workspaces/{workspace_id}">client.organization.telemetryDestinations.workspaces.<a href="./src/resources/organization/telemetry-destinations/workspaces.ts">remove</a>(workspaceID, { ...params }) -> DeletedTelemetryDestinationWorkspace</code>

## Academy

### Enrollments

Types:

- <code><a href="./src/resources/organization/academy/enrollments.ts">AcademyEnrollment</a></code>
- <code><a href="./src/resources/organization/academy/enrollments.ts">AcademyEnrollmentCompletedStatus</a></code>
- <code><a href="./src/resources/organization/academy/enrollments.ts">AcademyEnrollmentEnrolledStatus</a></code>
- <code><a href="./src/resources/organization/academy/enrollments.ts">AcademyEnrollmentInProgressStatus</a></code>
- <code><a href="./src/resources/organization/academy/enrollments.ts">AcademyEnrollmentStatus</a></code>
- <code><a href="./src/resources/organization/academy/enrollments.ts">AcademyEnrollmentUserActor</a></code>
- <code><a href="./src/resources/organization/academy/enrollments.ts">AcademyEnrollmentWithdrawnStatus</a></code>

Methods:

- <code title="get /v1/organizations/academy/enrollments">client.organization.academy.enrollments.<a href="./src/resources/organization/academy/enrollments.ts">list</a>({ ...params }) -> AcademyEnrollmentsPageCursor</code>

# Beta

Types:

- <code><a href="./src/resources/beta/beta.ts">AnthropicBeta</a></code>
- <code><a href="./src/resources/beta/beta.ts">BetaAPIErrorObject</a></code>
- <code><a href="./src/resources/beta/beta.ts">BetaAuthenticationErrorObject</a></code>
- <code><a href="./src/resources/beta/beta.ts">BetaBillingErrorObject</a></code>
- <code><a href="./src/resources/beta/beta.ts">BetaCMEKNotRuledOutErrorDetails</a></code>
- <code><a href="./src/resources/beta/beta.ts">BetaCMEKOperationUnsupportedErrorDetails</a></code>
- <code><a href="./src/resources/beta/beta.ts">BetaCredentialAlreadyExistsErrorDetails</a></code>
- <code><a href="./src/resources/beta/beta.ts">BetaCredentialAuthRequiredErrorDetails</a></code>
- <code><a href="./src/resources/beta/beta.ts">BetaCredentialHostInUseErrorDetails</a></code>
- <code><a href="./src/resources/beta/beta.ts">BetaCredentialHostNotAllowedErrorDetails</a></code>
- <code><a href="./src/resources/beta/beta.ts">BetaCredentialHostRestrictedErrorDetails</a></code>
- <code><a href="./src/resources/beta/beta.ts">BetaCredentialLimitExceededErrorDetails</a></code>
- <code><a href="./src/resources/beta/beta.ts">BetaCredentialReadOnlyErrorDetails</a></code>
- <code><a href="./src/resources/beta/beta.ts">BetaCurrency</a></code>
- <code><a href="./src/resources/beta/beta.ts">BetaErrorObject</a></code>
- <code><a href="./src/resources/beta/beta.ts">BetaErrorResponse</a></code>
- <code><a href="./src/resources/beta/beta.ts">BetaExternalKeyNotFoundErrorDetails</a></code>
- <code><a href="./src/resources/beta/beta.ts">BetaExternalKeyProviderMismatchErrorDetails</a></code>
- <code><a href="./src/resources/beta/beta.ts">BetaGatewayTimeoutErrorObject</a></code>
- <code><a href="./src/resources/beta/beta.ts">BetaGCPProjectControlledByAnotherOrganizationErrorDetails</a></code>
- <code><a href="./src/resources/beta/beta.ts">BetaGCPProjectNotVerifiedErrorDetails</a></code>
- <code><a href="./src/resources/beta/beta.ts">BetaInvalidRequestErrorObject</a></code>
- <code><a href="./src/resources/beta/beta.ts">BetaIPNotInAllowedRangeErrorDetails</a></code>
- <code><a href="./src/resources/beta/beta.ts">BetaMCPServerNameInvalidErrorDetails</a></code>
- <code><a href="./src/resources/beta/beta.ts">BetaMonetaryAmount</a></code>
- <code><a href="./src/resources/beta/beta.ts">BetaNotFoundErrorObject</a></code>
- <code><a href="./src/resources/beta/beta.ts">BetaOrganizationMCPServersDisabledErrorDetails</a></code>
- <code><a href="./src/resources/beta/beta.ts">BetaOrganizationNotEnrolledInBetaErrorDetails</a></code>
- <code><a href="./src/resources/beta/beta.ts">BetaOverloadedErrorObject</a></code>
- <code><a href="./src/resources/beta/beta.ts">BetaPermissionErrorObject</a></code>
- <code><a href="./src/resources/beta/beta.ts">BetaRateLimitErrorObject</a></code>
- <code><a href="./src/resources/beta/beta.ts">BetaRegionNotSupportedErrorDetails</a></code>
- <code><a href="./src/resources/beta/beta.ts">BetaRemoteSessionsNotEnabledErrorDetails</a></code>
- <code><a href="./src/resources/beta/beta.ts">BetaRequestBodyTimeoutErrorDetails</a></code>
- <code><a href="./src/resources/beta/beta.ts">BetaStorageInUseErrorDetails</a></code>
- <code><a href="./src/resources/beta/beta.ts">BetaStorageNotApprovedErrorDetails</a></code>
- <code><a href="./src/resources/beta/beta.ts">BetaError</a></code>
- <code><a href="./src/resources/beta/beta.ts">BetaAPIError</a></code>
- <code><a href="./src/resources/beta/beta.ts">BetaAuthenticationError</a></code>
- <code><a href="./src/resources/beta/beta.ts">BetaInvalidRequestError</a></code>
- <code><a href="./src/resources/beta/beta.ts">BetaBillingError</a></code>
- <code><a href="./src/resources/beta/beta.ts">BetaGatewayTimeoutError</a></code>
- <code><a href="./src/resources/beta/beta.ts">BetaNotFoundError</a></code>
- <code><a href="./src/resources/beta/beta.ts">BetaOverloadedError</a></code>
- <code><a href="./src/resources/beta/beta.ts">BetaPermissionError</a></code>
- <code><a href="./src/resources/beta/beta.ts">BetaRateLimitError</a></code>
- <code><a href="./src/resources/beta/beta.ts">BetaCMEKNotRuledOutError</a></code>
- <code><a href="./src/resources/beta/beta.ts">BetaCMEKOperationUnsupportedError</a></code>
- <code><a href="./src/resources/beta/beta.ts">BetaCredentialAuthRequiredError</a></code>
- <code><a href="./src/resources/beta/beta.ts">BetaCredentialHostNotAllowedError</a></code>
- <code><a href="./src/resources/beta/beta.ts">BetaCredentialHostRestrictedError</a></code>
- <code><a href="./src/resources/beta/beta.ts">BetaCredentialLimitExceededError</a></code>
- <code><a href="./src/resources/beta/beta.ts">BetaCredentialReadOnlyError</a></code>
- <code><a href="./src/resources/beta/beta.ts">BetaExternalKeyNotFoundError</a></code>
- <code><a href="./src/resources/beta/beta.ts">BetaExternalKeyProviderMismatchError</a></code>
- <code><a href="./src/resources/beta/beta.ts">BetaGCPProjectNotVerifiedError</a></code>
- <code><a href="./src/resources/beta/beta.ts">BetaMCPServerNameInvalidError</a></code>
- <code><a href="./src/resources/beta/beta.ts">BetaOrganizationNotEnrolledInBetaError</a></code>
- <code><a href="./src/resources/beta/beta.ts">BetaRegionNotSupportedError</a></code>
- <code><a href="./src/resources/beta/beta.ts">BetaRequestBodyTimeoutError</a></code>
- <code><a href="./src/resources/beta/beta.ts">BetaStorageNotApprovedError</a></code>
- <code><a href="./src/resources/beta/beta.ts">BetaIPNotInAllowedRangeError</a></code>
- <code><a href="./src/resources/beta/beta.ts">BetaOrganizationMCPServersDisabledError</a></code>
- <code><a href="./src/resources/beta/beta.ts">BetaRemoteSessionsNotEnabledError</a></code>
- <code><a href="./src/resources/beta/beta.ts">BetaCredentialAlreadyExistsError</a></code>
- <code><a href="./src/resources/beta/beta.ts">BetaCredentialHostInUseError</a></code>
- <code><a href="./src/resources/beta/beta.ts">BetaGCPProjectControlledByAnotherOrganizationError</a></code>
- <code><a href="./src/resources/beta/beta.ts">BetaStorageInUseError</a></code>

## Models

Types:

- <code><a href="./src/resources/beta/models.ts">BetaCapabilitySupport</a></code>
- <code><a href="./src/resources/beta/models.ts">BetaCompactionCapability</a></code>
- <code><a href="./src/resources/beta/models.ts">BetaContextManagementCapability</a></code>
- <code><a href="./src/resources/beta/models.ts">BetaEffortCapability</a></code>
- <code><a href="./src/resources/beta/models.ts">BetaModelCapabilities</a></code>
- <code><a href="./src/resources/beta/models.ts">BetaModelInfo</a></code>
- <code><a href="./src/resources/beta/models.ts">BetaModelLine</a></code>
- <code><a href="./src/resources/beta/models.ts">BetaServerToolsCapability</a></code>
- <code><a href="./src/resources/beta/models.ts">BetaThinkingCapability</a></code>
- <code><a href="./src/resources/beta/models.ts">BetaThinkingTypes</a></code>

Methods:

- <code title="get /v1/models/{model_id}">client.beta.models.<a href="./src/resources/beta/models.ts">retrieve</a>(modelID, { ...params }) -> BetaModelInfo</code>
- <code title="get /v1/models">client.beta.models.<a href="./src/resources/beta/models.ts">list</a>({ ...params }) -> BetaModelInfosPage</code>
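
`retrieve` can double as an existence check for a model ID. A minimal sketch, assuming an unknown ID makes the call throw an error whose `status` is 404, the parameters are optional, and the result has an `id` field. `ModelsLike` and `findModel` are hypothetical names.

```typescript
// Assumption: a model exposes `id`, and params can be omitted.
interface ModelsLike {
  retrieve(modelID: string): Promise<{ id: string }>;
}

// Hypothetical helper that returns null instead of throwing for unknown IDs.
async function findModel(models: ModelsLike, modelID: string): Promise<{ id: string } | null> {
  try {
    return await models.retrieve(modelID);
  } catch (err) {
    // Assumption: thrown API errors carry a numeric HTTP `status`.
    const notFound =
      typeof err === 'object' && err !== null && (err as { status?: unknown }).status === 404;
    if (notFound) return null;
    throw err; // authentication, rate limit, and network errors still surface
  }
}
```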

## Messages

Types:

- <code><a href="./src/resources/beta/messages/messages.ts">BetaAdvisorMessageIterationUsage</a></code>
- <code><a href="./src/resources/beta/messages/messages.ts">BetaAdvisorRedactedResultBlock</a></code>
- <code><a href="./src/resources/beta/messages/messages.ts">BetaAdvisorRedactedResultBlockParam</a></code>
- <code><a href="./src/resources/beta/messages/messages.ts">BetaAdvisorResultBlock</a></code>
- <code><a href="./src/resources/beta/messages/messages.ts">BetaAdvisorResultBlockParam</a></code>
- <code><a href="./src/resources/beta/messages/messages.ts">BetaAdvisorTool20260301</a></code>
- <code><a href="./src/resources/beta/messages/messages.ts">BetaAdvisorToolResultBlock</a></code>
- <code><a href="./src/resources/beta/messages/messages.ts">BetaAdvisorToolResultBlockParam</a></code>
- <code><a href="./src/resources/beta/messages/messages.ts">BetaAdvisorToolResultErrorObject</a></code>
- <code><a href="./src/resources/beta/messages/messages.ts">BetaAdvisorToolResultErrorParam</a></code>
- <code><a href="./src/resources/beta/messages/messages.ts">BetaAllThinkingTurns</a></code>
- <code><a href="./src/resources/beta/messages/messages.ts">BetaAssistantMessageParam</a></code>
- <code><a href="./src/resources/beta/messages/messages.ts">BetaBase64ImageSource</a></code>
- <code><a href="./src/resources/beta/messages/messages.ts">BetaBase64PDFSource</a></code>
- <code><a href="./src/resources/beta/messages/messages.ts">BetaBashCodeExecutionOutputBlock</a></code>
- <code><a href="./src/resources/beta/messages/messages.ts">BetaBashCodeExecutionOutputBlockParam</a></code>
- <code><a href="./src/resources/beta/messages/messages.ts">BetaBashCodeExecutionResultBlock</a></code>
- <code><a href="./src/resources/beta/messages/messages.ts">BetaBashCodeExecutionResultBlockParam</a></code>
- <code><a href="./src/resources/beta/messages/messages.ts">BetaBashCodeExecutionToolResultBlock</a></code>
- <code><a href="./src/resources/beta/messages/messages.ts">BetaBashCodeExecutionToolResultBlockParam</a></code>
- <code><a href="./src/resources/beta/messages/messages.ts">BetaBashCodeExecutionToolResultErrorObject</a></code>
- <code><a href="./src/resources/beta/messages/messages.ts">BetaBashCodeExecutionToolResultErrorParam</a></code>
- <code><a href="./src/resources/beta/messages/messages.ts">BetaBillTo</a></code>
- <code><a href="./src/resources/beta/messages/messages.ts">BetaBillingPolicy</a></code>
- <code><a href="./src/resources/beta/messages/messages.ts">BetaBrowserClickTarget</a></code>
- <code><a href="./src/resources/beta/messages/messages.ts">BetaBrowserCloseTabConfig</a></code>
- <code><a href="./src/resources/beta/messages/messages.ts">BetaBrowserCloseTabInput</a></code>
- <code><a href="./src/resources/beta/messages/messages.ts">BetaBrowserCloseTabToolUseBlock</a></code>
- <code><a href="./src/resources/beta/messages/messages.ts">BetaBrowserCoordinateTarget</a></code>
- <code><a href="./src/resources/beta/messages/messages.ts">BetaBrowserDoubleClickConfig</a></code>
- <code><a href="./src/resources/beta/messages/messages.ts">BetaBrowserDoubleClickInput</a></code>
- <code><a href="./src/resources/beta/messages/messages.ts">BetaBrowserDoubleClickToolUseBlock</a></code>
- <code><a href="./src/resources/beta/messages/messages.ts">BetaBrowserFileUploadConfig</a></code>
- <code><a href="./src/resources/beta/messages/messages.ts">BetaBrowserFileUploadInput</a></code>
- <code><a href="./src/resources/beta/messages/messages.ts">BetaBrowserFileUploadToolUseBlock</a></code>
- <code><a href="./src/resources/beta/messages/messages.ts">BetaBrowserFindConfig</a></code>
- <code><a href="./src/resources/beta/messages/messages.ts">BetaBrowserFindInput</a></code>
- <code><a href="./src/resources/beta/messages/messages.ts">BetaBrowserFindToolUseBlock</a></code>
- <code><a href="./src/resources/beta/messages/messages.ts">BetaBrowserFormInputConfig</a></code>
- <code><a href="./src/resources/beta/messages/messages.ts">BetaBrowserFormInputInput</a></code>
- <code><a href="./src/resources/beta/messages/messages.ts">BetaBrowserFormInputToolUseBlock</a></code>
- <code><a href="./src/resources/beta/messages/messages.ts">BetaBrowserFormInputValue</a></code>
- <code><a href="./src/resources/beta/messages/messages.ts">BetaBrowserGetPageTextConfig</a></code>
- <code><a href="./src/resources/beta/messages/messages.ts">BetaBrowserGetPageTextInput</a></code>
- <code><a href="./src/resources/beta/messages/messages.ts">BetaBrowserGetPageTextToolUseBlock</a></code>
- <code><a href="./src/resources/beta/messages/messages.ts">BetaBrowserHoldKeyConfig</a></code>
- <code><a href="./src/resources/beta/messages/messages.ts">BetaBrowserHoldKeyInput</a></code>
- <code><a href="./src/resources/beta/messages/messages.ts">BetaBrowserHoldKeyToolUseBlock</a></code>
- <code><a href="./src/resources/beta/messages/messages.ts">BetaBrowserHoverConfig</a></code>
- <code><a href="./src/resources/beta/messages/messages.ts">BetaBrowserHoverInput</a></code>
- <code><a href="./src/resources/beta/messages/messages.ts">BetaBrowserHoverToolUseBlock</a></code>
- <code><a href="./src/resources/beta/messages/messages.ts">BetaBrowserJavascriptExecConfig</a></code>
- <code><a href="./src/resources/beta/messages/messages.ts">BetaBrowserJavascriptExecInput</a></code>
- <code><a href="./src/resources/beta/messages/messages.ts">BetaBrowserJavascriptExecToolUseBlock</a></code>
- <code><a href="./src/resources/beta/messages/messages.ts">BetaBrowserKeyConfig</a></code>
- <code><a href="./src/resources/beta/messages/messages.ts">BetaBrowserKeyInput</a></code>
- <code><a href="./src/resources/beta/messages/messages.ts">BetaBrowserKeyToolUseBlock</a></code>
- <code><a href="./src/resources/beta/messages/messages.ts">BetaBrowserLeftClickConfig</a></code>
- <code><a href="./src/resources/beta/messages/messages.ts">BetaBrowserLeftClickDragConfig</a></code>
- <code><a href="./src/resources/beta/messages/messages.ts">BetaBrowserLeftClickDragInput</a></code>
- <code><a href="./src/resources/beta/messages/messages.ts">BetaBrowserLeftClickDragToolUseBlock</a></code>
- <code><a href="./src/resources/beta/messages/messages.ts">BetaBrowserLeftClickInput</a></code>
- <code><a href="./src/resources/beta/messages/messages.ts">BetaBrowserLeftClickToolUseBlock</a></code>
- <code><a href="./src/resources/beta/messages/messages.ts">BetaBrowserLeftMouseDownConfig</a></code>
- <code><a href="./src/resources/beta/messages/messages.ts">BetaBrowserLeftMouseDownInput</a></code>
- <code><a href="./src/resources/beta/messages/messages.ts">BetaBrowserLeftMouseDownToolUseBlock</a></code>
- <code><a href="./src/resources/beta/messages/messages.ts">BetaBrowserLeftMouseUpConfig</a></code>
- <code><a href="./src/resources/beta/messages/messages.ts">BetaBrowserLeftMouseUpInput</a></code>
- <code><a href="./src/resources/beta/messages/messages.ts">BetaBrowserLeftMouseUpToolUseBlock</a></code>
- <code><a href="./src/resources/beta/messages/messages.ts">BetaBrowserListTabsConfig</a></code>
- <code><a href="./src/resources/beta/messages/messages.ts">BetaBrowserListTabsInput</a></code>
- <code><a href="./src/resources/beta/messages/messages.ts">BetaBrowserListTabsToolUseBlock</a></code>
- <code><a href="./src/resources/beta/messages/messages.ts">BetaBrowserMemberInput</a></code>
- <code><a href="./src/resources/beta/messages/messages.ts">BetaBrowserMemberName</a></code>
- <code><a href="./src/resources/beta/messages/messages.ts">BetaBrowserMiddleClickConfig</a></code>
- <code><a href="./src/resources/beta/messages/messages.ts">BetaBrowserMiddleClickInput</a></code>
- <code><a href="./src/resources/beta/messages/messages.ts">BetaBrowserMiddleClickToolUseBlock</a></code>
- <code><a href="./src/resources/beta/messages/messages.ts">BetaBrowserMouseMoveConfig</a></code>
- <code><a href="./src/resources/beta/messages/messages.ts">BetaBrowserMouseMoveInput</a></code>
- <code><a href="./src/resources/beta/messages/messages.ts">BetaBrowserMouseMoveToolUseBlock</a></code>
- <code><a href="./src/resources/beta/messages/messages.ts">BetaBrowserNavigateConfig</a></code>
- <code><a href="./src/resources/beta/messages/messages.ts">BetaBrowserNavigateInput</a></code>
- <code><a href="./src/resources/beta/messages/messages.ts">BetaBrowserNavigateToolUseBlock</a></code>
- <code><a href="./src/resources/beta/messages/messages.ts">BetaBrowserNewTabConfig</a></code>
- <code><a href="./src/resources/beta/messages/messages.ts">BetaBrowserNewTabInput</a></code>
- <code><a href="./src/resources/beta/messages/messages.ts">BetaBrowserNewTabToolUseBlock</a></code>
- <code><a href="./src/resources/beta/messages/messages.ts">BetaBrowserReadConsoleConfig</a></code>
- <code><a href="./src/resources/beta/messages/messages.ts">BetaBrowserReadConsoleInput</a></code>
- <code><a href="./src/resources/beta/messages/messages.ts">BetaBrowserReadConsoleToolUseBlock</a></code>
- <code><a href="./src/resources/beta/messages/messages.ts">BetaBrowserReadNetworkConfig</a></code>
- <code><a href="./src/resources/beta/messages/messages.ts">BetaBrowserReadNetworkInput</a></code>
- <code><a href="./src/resources/beta/messages/messages.ts">BetaBrowserReadNetworkToolUseBlock</a></code>
- <code><a href="./src/resources/beta/messages/messages.ts">BetaBrowserReadPageConfig</a></code>
- <code><a href="./src/resources/beta/messages/messages.ts">BetaBrowserReadPageFilter</a></code>
- <code><a href="./src/resources/beta/messages/messages.ts">BetaBrowserReadPageInput</a></code>
- <code><a href="./src/resources/beta/messages/messages.ts">BetaBrowserReadPageToolUseBlock</a></code>
- <code><a href="./src/resources/beta/messages/messages.ts">BetaBrowserRefTarget</a></code>
- <code><a href="./src/resources/beta/messages/messages.ts">BetaBrowserRightClickConfig</a></code>
- <code><a href="./src/resources/beta/messages/messages.ts">BetaBrowserRightClickInput</a></code>
- <code><a href="./src/resources/beta/messages/messages.ts">BetaBrowserRightClickToolUseBlock</a></code>
- <code><a href="./src/resources/beta/messages/messages.ts">BetaBrowserScreenshotConfig</a></code>
- <code><a href="./src/resources/beta/messages/messages.ts">BetaBrowserScreenshotInput</a></code>
- <code><a href="./src/resources/beta/messages/messages.ts">BetaBrowserScreenshotToolUseBlock</a></code>
- <code><a href="./src/resources/beta/messages/messages.ts">BetaBrowserScrollConfig</a></code>
- <code><a href="./src/resources/beta/messages/messages.ts">BetaBrowserScrollDirection</a></code>
- <code><a href="./src/resources/beta/messages/messages.ts">BetaBrowserScrollInput</a></code>
- <code><a href="./src/resources/beta/messages/messages.ts">BetaBrowserScrollToConfig</a></code>
- <code><a href="./src/resources/beta/messages/messages.ts">BetaBrowserScrollToInput</a></code>
- <code><a href="./src/resources/beta/messages/messages.ts">BetaBrowserScrollToToolUseBlock</a></code>
- <code><a href="./src/resources/beta/messages/messages.ts">BetaBrowserScrollToolUseBlock</a></code>
- <code><a href="./src/resources/beta/messages/messages.ts">BetaBrowserStateBlockParam</a></code>
- <code><a href="./src/resources/beta/messages/messages.ts">BetaBrowserStateChange</a></code>
- <code><a href="./src/resources/beta/messages/messages.ts">BetaBrowserStateChangeDownloadCompleted</a></code>
- <code><a href="./src/resources/beta/messages/messages.ts">BetaBrowserStateChangeDownloadFailed</a></code>
- <code><a href="./src/resources/beta/messages/messages.ts">BetaBrowserStateChangeDownloadStarted</a></code>
- <code><a href="./src/resources/beta/messages/messages.ts">BetaBrowserStateChangeTabOpened</a></code>
- <code><a href="./src/resources/beta/messages/messages.ts">BetaBrowserStateTabEntry</a></code>
- <code><a href="./src/resources/beta/messages/messages.ts">BetaBrowserSwitchTabConfig</a></code>
- <code><a href="./src/resources/beta/messages/messages.ts">BetaBrowserSwitchTabInput</a></code>
- <code><a href="./src/resources/beta/messages/messages.ts">BetaBrowserSwitchTabToolUseBlock</a></code>
- <code><a href="./src/resources/beta/messages/messages.ts">BetaBrowserToolUseBlock</a></code>
- <code><a href="./src/resources/beta/messages/messages.ts">BetaBrowserToolset20260801</a></code>
- <code><a href="./src/resources/beta/messages/messages.ts">BetaBrowserToolsetConfigs</a></code>
- <code><a href="./src/resources/beta/messages/messages.ts">BetaBrowserTripleClickConfig</a></code>
- <code><a href="./src/resources/beta/messages/messages.ts">BetaBrowserTripleClickInput</a></code>
- <code><a href="./src/resources/beta/messages/messages.ts">BetaBrowserTripleClickToolUseBlock</a></code>
- <code><a href="./src/resources/beta/messages/messages.ts">BetaBrowserTypeConfig</a></code>
- <code><a href="./src/resources/beta/messages/messages.ts">BetaBrowserTypeInput</a></code>
- <code><a href="./src/resources/beta/messages/messages.ts">BetaBrowserTypeToolUseBlock</a></code>
- <code><a href="./src/resources/beta/messages/messages.ts">BetaBrowserWaitConfig</a></code>
- <code><a href="./src/resources/beta/messages/messages.ts">BetaBrowserWaitInput</a></code>
- <code><a href="./src/resources/beta/messages/messages.ts">BetaBrowserWaitToolUseBlock</a></code>
- <code><a href="./src/resources/beta/messages/messages.ts">BetaBrowserZoomConfig</a></code>
- <code><a href="./src/resources/beta/messages/messages.ts">BetaBrowserZoomInput</a></code>
- <code><a href="./src/resources/beta/messages/messages.ts">BetaBrowserZoomToolUseBlock</a></code>
- <code><a href="./src/resources/beta/messages/messages.ts">BetaCacheControlEphemeral</a></code>
- <code><a href="./src/resources/beta/messages/messages.ts">BetaCacheCreation</a></code>
- <code><a href="./src/resources/beta/messages/messages.ts">BetaCacheMissMessagesChanged</a></code>
- <code><a href="./src/resources/beta/messages/messages.ts">BetaCacheMissModelChanged</a></code>
- <code><a href="./src/resources/beta/messages/messages.ts">BetaCacheMissPreviousMessageNotFound</a></code>
- <code><a href="./src/resources/beta/messages/messages.ts">BetaCacheMissReason</a></code>
- <code><a href="./src/resources/beta/messages/messages.ts">BetaCacheMissSystemChanged</a></code>
- <code><a href="./src/resources/beta/messages/messages.ts">BetaCacheMissToolsChanged</a></code>
- <code><a href="./src/resources/beta/messages/messages.ts">BetaCacheMissUnavailable</a></code>
- <code><a href="./src/resources/beta/messages/messages.ts">BetaCitationCharLocation</a></code>
- <code><a href="./src/resources/beta/messages/messages.ts">BetaCitationCharLocationParam</a></code>
- <code><a href="./src/resources/beta/messages/messages.ts">BetaCitationConfig</a></code>
- <code><a href="./src/resources/beta/messages/messages.ts">BetaCitationContentBlockLocation</a></code>
- <code><a href="./src/resources/beta/messages/messages.ts">BetaCitationContentBlockLocationParam</a></code>
- <code><a href="./src/resources/beta/messages/messages.ts">BetaCitationPageLocation</a></code>
- <code><a href="./src/resources/beta/messages/messages.ts">BetaCitationPageLocationParam</a></code>
- <code><a href="./src/resources/beta/messages/messages.ts">BetaCitationSearchResultLocation</a></code>
- <code><a href="./src/resources/beta/messages/messages.ts">BetaCitationSearchResultLocationParam</a></code>
- <code><a href="./src/resources/beta/messages/messages.ts">BetaCitationWebSearchResultLocationParam</a></code>
- <code><a href="./src/resources/beta/messages/messages.ts">BetaCitationsConfigParam</a></code>
- <code><a href="./src/resources/beta/messages/messages.ts">BetaCitationsDelta</a></code>
- <code><a href="./src/resources/beta/messages/messages.ts">BetaCitationsWebSearchResultLocation</a></code>
- <code><a href="./src/resources/beta/messages/messages.ts">BetaClearThinking20251015Edit</a></code>
- <code><a href="./src/resources/beta/messages/messages.ts">BetaClearThinking20251015EditResponse</a></code>
- <code><a href="./src/resources/beta/messages/messages.ts">BetaClearToolUses20250919Edit</a></code>
- <code><a href="./src/resources/beta/messages/messages.ts">BetaClearToolUses20250919EditResponse</a></code>
- <code><a href="./src/resources/beta/messages/messages.ts">BetaClientToolUnion</a></code>
- <code><a href="./src/resources/beta/messages/messages.ts">BetaCodeExecutionOutputBlock</a></code>
- <code><a href="./src/resources/beta/messages/messages.ts">BetaCodeExecutionOutputBlockParam</a></code>
- <code><a href="./src/resources/beta/messages/messages.ts">BetaCodeExecutionResultBlock</a></code>
- <code><a href="./src/resources/beta/messages/messages.ts">BetaCodeExecutionResultBlockParam</a></code>
- <code><a href="./src/resources/beta/messages/messages.ts">BetaCodeExecutionTool20250522</a></code>
- <code><a href="./src/resources/beta/messages/messages.ts">BetaCodeExecutionTool20250825</a></code>
- <code><a href="./src/resources/beta/messages/messages.ts">BetaCodeExecutionTool20260120</a></code>
- <code><a href="./src/resources/beta/messages/messages.ts">BetaCodeExecutionTool20260521</a></code>
- <code><a href="./src/resources/beta/messages/messages.ts">BetaCodeExecutionToolResultBlock</a></code>
- <code><a href="./src/resources/beta/messages/messages.ts">BetaCodeExecutionToolResultBlockContent</a></code>
- <code><a href="./src/resources/beta/messages/messages.ts">BetaCodeExecutionToolResultBlockParam</a></code>
- <code><a href="./src/resources/beta/messages/messages.ts">BetaCodeExecutionToolResultBlockParamContent</a></code>
- <code><a href="./src/resources/beta/messages/messages.ts">BetaCodeExecutionToolResultErrorCode</a></code>
- <code><a href="./src/resources/beta/messages/messages.ts">BetaCodeExecutionToolResultErrorObject</a></code>
- <code><a href="./src/resources/beta/messages/messages.ts">BetaCodeExecutionToolResultErrorParam</a></code>
- <code><a href="./src/resources/beta/messages/messages.ts">BetaCompact20260112Edit</a></code>
- <code><a href="./src/resources/beta/messages/messages.ts">BetaCompactionBlock</a></code>
- <code><a href="./src/resources/beta/messages/messages.ts">BetaCompactionBlockParam</a></code>
- <code><a href="./src/resources/beta/messages/messages.ts">BetaCompactionConfig</a></code>
- <code><a href="./src/resources/beta/messages/messages.ts">BetaCompactionContentBlockDelta</a></code>
- <code><a href="./src/resources/beta/messages/messages.ts">BetaCompactionIterationUsage</a></code>
- <code><a href="./src/resources/beta/messages/messages.ts">BetaCompactionStopDetails</a></code>
- <code><a href="./src/resources/beta/messages/messages.ts">BetaComputerCursorPositionConfig</a></code>
- <code><a href="./src/resources/beta/messages/messages.ts">BetaComputerCursorPositionInput</a></code>
- <code><a href="./src/resources/beta/messages/messages.ts">BetaComputerCursorPositionToolUseBlock</a></code>
- <code><a href="./src/resources/beta/messages/messages.ts">BetaComputerDoubleClickConfig</a></code>
- <code><a href="./src/resources/beta/messages/messages.ts">BetaComputerDoubleClickInput</a></code>
- <code><a href="./src/resources/beta/messages/messages.ts">BetaComputerDoubleClickToolUseBlock</a></code>
- <code><a href="./src/resources/beta/messages/messages.ts">BetaComputerHoldKeyConfig</a></code>
- <code><a href="./src/resources/beta/messages/messages.ts">BetaComputerHoldKeyInput</a></code>
- <code><a href="./src/resources/beta/messages/messages.ts">BetaComputerHoldKeyToolUseBlock</a></code>
- <code><a href="./src/resources/beta/messages/messages.ts">BetaComputerKeyConfig</a></code>
- <code><a href="./src/resources/beta/messages/messages.ts">BetaComputerKeyInput</a></code>
- <code><a href="./src/resources/beta/messages/messages.ts">BetaComputerKeyToolUseBlock</a></code>
- <code><a href="./src/resources/beta/messages/messages.ts">BetaComputerLeftClickConfig</a></code>
- <code><a href="./src/resources/beta/messages/messages.ts">BetaComputerLeftClickDragConfig</a></code>
- <code><a href="./src/resources/beta/messages/messages.ts">BetaComputerLeftClickDragInput</a></code>
- <code><a href="./src/resources/beta/messages/messages.ts">BetaComputerLeftClickDragToolUseBlock</a></code>
- <code><a href="./src/resources/beta/messages/messages.ts">BetaComputerLeftClickInput</a></code>
- <code><a href="./src/resources/beta/messages/messages.ts">BetaComputerLeftClickToolUseBlock</a></code>
- <code><a href="./src/resources/beta/messages/messages.ts">BetaComputerLeftMouseDownConfig</a></code>
- <code><a href="./src/resources/beta/messages/messages.ts">BetaComputerLeftMouseDownInput</a></code>
- <code><a href="./src/resources/beta/messages/messages.ts">BetaComputerLeftMouseDownToolUseBlock</a></code>
- <code><a href="./src/resources/beta/messages/messages.ts">BetaComputerLeftMouseUpConfig</a></code>
- <code><a href="./src/resources/beta/messages/messages.ts">BetaComputerLeftMouseUpInput</a></code>
- <code><a href="./src/resources/beta/messages/messages.ts">BetaComputerLeftMouseUpToolUseBlock</a></code>
- <code><a href="./src/resources/beta/messages/messages.ts">BetaComputerMemberInput</a></code>
- <code><a href="./src/resources/beta/messages/messages.ts">BetaComputerMemberName</a></code>
- <code><a href="./src/resources/beta/messages/messages.ts">BetaComputerMiddleClickConfig</a></code>
- <code><a href="./src/resources/beta/messages/messages.ts">BetaComputerMiddleClickInput</a></code>
- <code><a href="./src/resources/beta/messages/messages.ts">BetaComputerMiddleClickToolUseBlock</a></code>
- <code><a href="./src/resources/beta/messages/messages.ts">BetaComputerMouseMoveConfig</a></code>
- <code><a href="./src/resources/beta/messages/messages.ts">BetaComputerMouseMoveInput</a></code>
- <code><a href="./src/resources/beta/messages/messages.ts">BetaComputerMouseMoveToolUseBlock</a></code>
- <code><a href="./src/resources/beta/messages/messages.ts">BetaComputerRightClickConfig</a></code>
- <code><a href="./src/resources/beta/messages/messages.ts">BetaComputerRightClickInput</a></code>
- <code><a href="./src/resources/beta/messages/messages.ts">BetaComputerRightClickToolUseBlock</a></code>
- <code><a href="./src/resources/beta/messages/messages.ts">BetaComputerScreenshotConfig</a></code>
- <code><a href="./src/resources/beta/messages/messages.ts">BetaComputerScreenshotInput</a></code>
- <code><a href="./src/resources/beta/messages/messages.ts">BetaComputerScreenshotToolUseBlock</a></code>
- <code><a href="./src/resources/beta/messages/messages.ts">BetaComputerScrollConfig</a></code>
- <code><a href="./src/resources/beta/messages/messages.ts">BetaComputerScrollDirection</a></code>
- <code><a href="./src/resources/beta/messages/messages.ts">BetaComputerScrollInput</a></code>
- <code><a href="./src/resources/beta/messages/messages.ts">BetaComputerScrollToolUseBlock</a></code>
- <code><a href="./src/resources/beta/messages/messages.ts">BetaComputerToolUseBlock</a></code>
- <code><a href="./src/resources/beta/messages/messages.ts">BetaComputerToolset20260801</a></code>
- <code><a href="./src/resources/beta/messages/messages.ts">BetaComputerToolsetConfigs</a></code>
- <code><a href="./src/resources/beta/messages/messages.ts">BetaComputerTripleClickConfig</a></code>
- <code><a href="./src/resources/beta/messages/messages.ts">BetaComputerTripleClickInput</a></code>
- <code><a href="./src/resources/beta/messages/messages.ts">BetaComputerTripleClickToolUseBlock</a></code>
- <code><a href="./src/resources/beta/messages/messages.ts">BetaComputerTypeConfig</a></code>
- <code><a href="./src/resources/beta/messages/messages.ts">BetaComputerTypeInput</a></code>
- <code><a href="./src/resources/beta/messages/messages.ts">BetaComputerTypeToolUseBlock</a></code>
- <code><a href="./src/resources/beta/messages/messages.ts">BetaComputerWaitConfig</a></code>
- <code><a href="./src/resources/beta/messages/messages.ts">BetaComputerWaitInput</a></code>
- <code><a href="./src/resources/beta/messages/messages.ts">BetaComputerWaitToolUseBlock</a></code>
- <code><a href="./src/resources/beta/messages/messages.ts">BetaComputerZoomConfig</a></code>
- <code><a href="./src/resources/beta/messages/messages.ts">BetaComputerZoomInput</a></code>
- <code><a href="./src/resources/beta/messages/messages.ts">BetaComputerZoomToolUseBlock</a></code>
- <code><a href="./src/resources/beta/messages/messages.ts">BetaContainer</a></code>
- <code><a href="./src/resources/beta/messages/messages.ts">BetaContainerParams</a></code>
- <code><a href="./src/resources/beta/messages/messages.ts">BetaContainerSkill</a></code>
- <code><a href="./src/resources/beta/messages/messages.ts">BetaContainerUploadBlock</a></code>
- <code><a href="./src/resources/beta/messages/messages.ts">BetaContainerUploadBlockParam</a></code>
- <code><a href="./src/resources/beta/messages/messages.ts">BetaContentBlock</a></code>
- <code><a href="./src/resources/beta/messages/messages.ts">BetaContentBlockParam</a></code>
- <code><a href="./src/resources/beta/messages/messages.ts">BetaContentBlockSource</a></code>
- <code><a href="./src/resources/beta/messages/messages.ts">BetaContentBlockSourceContent</a></code>
- <code><a href="./src/resources/beta/messages/messages.ts">BetaContextManagementConfig</a></code>
- <code><a href="./src/resources/beta/messages/messages.ts">BetaContextManagementResponse</a></code>
- <code><a href="./src/resources/beta/messages/messages.ts">BetaCountTokensContextManagementResponse</a></code>
- <code><a href="./src/resources/beta/messages/messages.ts">BetaDiagnostics</a></code>
- <code><a href="./src/resources/beta/messages/messages.ts">BetaDiagnosticsParam</a></code>
- <code><a href="./src/resources/beta/messages/messages.ts">BetaDirectCaller</a></code>
- <code><a href="./src/resources/beta/messages/messages.ts">BetaDocumentBlock</a></code>
- <code><a href="./src/resources/beta/messages/messages.ts">BetaEncryptedCodeExecutionResultBlock</a></code>
- <code><a href="./src/resources/beta/messages/messages.ts">BetaEncryptedCodeExecutionResultBlockParam</a></code>
- <code><a href="./src/resources/beta/messages/messages.ts">BetaEndTurnStopDetails</a></code>
- <code><a href="./src/resources/beta/messages/messages.ts">BetaFallbackBlock</a></code>
- <code><a href="./src/resources/beta/messages/messages.ts">BetaFallbackBlockParam</a></code>
- <code><a href="./src/resources/beta/messages/messages.ts">BetaFallbackCreditNotApplied</a></code>
- <code><a href="./src/resources/beta/messages/messages.ts">BetaFallbackCreditRedeemed</a></code>
- <code><a href="./src/resources/beta/messages/messages.ts">BetaFallbackCreditTokenParam</a></code>
- <code><a href="./src/resources/beta/messages/messages.ts">BetaFallbackCreditUsage</a></code>
- <code><a href="./src/resources/beta/messages/messages.ts">BetaFallbackInfo</a></code>
- <code><a href="./src/resources/beta/messages/messages.ts">BetaFallbackInfoParam</a></code>
- <code><a href="./src/resources/beta/messages/messages.ts">BetaFallbackMessageIterationUsage</a></code>
- <code><a href="./src/resources/beta/messages/messages.ts">BetaFallbackParam</a></code>
- <code><a href="./src/resources/beta/messages/messages.ts">BetaFallbackRefusalTrigger</a></code>
- <code><a href="./src/resources/beta/messages/messages.ts">BetaFallbacksParam</a></code>
- <code><a href="./src/resources/beta/messages/messages.ts">BetaFileDocumentSource</a></code>
- <code><a href="./src/resources/beta/messages/messages.ts">BetaFileImageSource</a></code>
- <code><a href="./src/resources/beta/messages/messages.ts">BetaImageBlockParam</a></code>
- <code><a href="./src/resources/beta/messages/messages.ts">BetaImageTransformationsParam</a></code>
- <code><a href="./src/resources/beta/messages/messages.ts">BetaIncompleteContentBlock</a></code>
- <code><a href="./src/resources/beta/messages/messages.ts">BetaIncompleteMCPToolUseBlock</a></code>
- <code><a href="./src/resources/beta/messages/messages.ts">BetaIncompleteServerToolUseBlock</a></code>
- <code><a href="./src/resources/beta/messages/messages.ts">BetaIncompleteTextBlock</a></code>
- <code><a href="./src/resources/beta/messages/messages.ts">BetaIncompleteThinkingBlock</a></code>
- <code><a href="./src/resources/beta/messages/messages.ts">BetaIncompleteToolUseBlock</a></code>
- <code><a href="./src/resources/beta/messages/messages.ts">BetaInputJSONDelta</a></code>
- <code><a href="./src/resources/beta/messages/messages.ts">BetaInputTokensClearAtLeast</a></code>
- <code><a href="./src/resources/beta/messages/messages.ts">BetaInputTokensTrigger</a></code>
- <code><a href="./src/resources/beta/messages/messages.ts">BetaInputTransformation</a></code>
- <code><a href="./src/resources/beta/messages/messages.ts">BetaIterationsUsage</a></code>
- <code><a href="./src/resources/beta/messages/messages.ts">BetaJSONOutputFormat</a></code>
- <code><a href="./src/resources/beta/messages/messages.ts">BetaMaxTokensStopDetails</a></code>
- <code><a href="./src/resources/beta/messages/messages.ts">BetaMCPTool</a></code>
- <code><a href="./src/resources/beta/messages/messages.ts">BetaMCPToolConfig</a></code>
- <code><a href="./src/resources/beta/messages/messages.ts">BetaMCPToolDefaultConfig</a></code>
- <code><a href="./src/resources/beta/messages/messages.ts">BetaMCPToolListingBlock</a></code>
- <code><a href="./src/resources/beta/messages/messages.ts">BetaMCPToolListingBlockParam</a></code>
- <code><a href="./src/resources/beta/messages/messages.ts">BetaMCPToolParam</a></code>
- <code><a href="./src/resources/beta/messages/messages.ts">BetaMCPToolResultBlock</a></code>
- <code><a href="./src/resources/beta/messages/messages.ts">BetaMCPToolResultContent</a></code>
- <code><a href="./src/resources/beta/messages/messages.ts">BetaMCPToolResultContentParam</a></code>
- <code><a href="./src/resources/beta/messages/messages.ts">BetaMCPToolResultImageBlock</a></code>
- <code><a href="./src/resources/beta/messages/messages.ts">BetaMCPToolResultImageBlockParam</a></code>
- <code><a href="./src/resources/beta/messages/messages.ts">BetaMCPToolUseBlock</a></code>
- <code><a href="./src/resources/beta/messages/messages.ts">BetaMCPToolUseBlockParam</a></code>
- <code><a href="./src/resources/beta/messages/messages.ts">BetaMCPToolset</a></code>
- <code><a href="./src/resources/beta/messages/messages.ts">BetaMemoryTool20250818</a></code>
- <code><a href="./src/resources/beta/messages/messages.ts">BetaMemoryTool20250818Command</a></code>
- <code><a href="./src/resources/beta/messages/messages.ts">BetaMemoryTool20250818CreateCommand</a></code>
- <code><a href="./src/resources/beta/messages/messages.ts">BetaMemoryTool20250818DeleteCommand</a></code>
- <code><a href="./src/resources/beta/messages/messages.ts">BetaMemoryTool20250818InsertCommand</a></code>
- <code><a href="./src/resources/beta/messages/messages.ts">BetaMemoryTool20250818RenameCommand</a></code>
- <code><a href="./src/resources/beta/messages/messages.ts">BetaMemoryTool20250818StrReplaceCommand</a></code>
- <code><a href="./src/resources/beta/messages/messages.ts">BetaMemoryTool20250818ViewCommand</a></code>
- <code><a href="./src/resources/beta/messages/messages.ts">BetaMessage</a></code>
- <code><a href="./src/resources/beta/messages/messages.ts">BetaMessageContentParam</a></code>
- <code><a href="./src/resources/beta/messages/messages.ts">BetaMessageDeltaUsage</a></code>
- <code><a href="./src/resources/beta/messages/messages.ts">BetaMessageIterationUsage</a></code>
- <code><a href="./src/resources/beta/messages/messages.ts">BetaMessageParam</a></code>
- <code><a href="./src/resources/beta/messages/messages.ts">BetaMessageThreadParam</a></code>
- <code><a href="./src/resources/beta/messages/messages.ts">BetaMessageTokensCount</a></code>
- <code><a href="./src/resources/beta/messages/messages.ts">BetaMetadata</a></code>
- <code><a href="./src/resources/beta/messages/messages.ts">BetaModelContextWindowExceededStopDetails</a></code>
- <code><a href="./src/resources/beta/messages/messages.ts">BetaOutputConfig</a></code>
- <code><a href="./src/resources/beta/messages/messages.ts">BetaOutputTokensDetails</a></code>
- <code><a href="./src/resources/beta/messages/messages.ts">BetaPauseStopDetails</a></code>
- <code><a href="./src/resources/beta/messages/messages.ts">BetaPlainTextSource</a></code>
- <code><a href="./src/resources/beta/messages/messages.ts">BetaRawContentBlockDelta</a></code>
- <code><a href="./src/resources/beta/messages/messages.ts">BetaRawContentBlockDeltaEvent</a></code>
- <code><a href="./src/resources/beta/messages/messages.ts">BetaRawContentBlockStartEvent</a></code>
- <code><a href="./src/resources/beta/messages/messages.ts">BetaRawContentBlockStopEvent</a></code>
- <code><a href="./src/resources/beta/messages/messages.ts">BetaRawMessageDeltaEvent</a></code>
- <code><a href="./src/resources/beta/messages/messages.ts">BetaRawMessageStartEvent</a></code>
- <code><a href="./src/resources/beta/messages/messages.ts">BetaRawMessageStopEvent</a></code>
- <code><a href="./src/resources/beta/messages/messages.ts">BetaRawMessageStreamEvent</a></code>
- <code><a href="./src/resources/beta/messages/messages.ts">BetaRedactedThinkingBlock</a></code>
- <code><a href="./src/resources/beta/messages/messages.ts">BetaRedactedThinkingBlockParam</a></code>
- <code><a href="./src/resources/beta/messages/messages.ts">BetaRefusalStopDetails</a></code>
- <code><a href="./src/resources/beta/messages/messages.ts">BetaRefusalStopDetailsResumption</a></code>
- <code><a href="./src/resources/beta/messages/messages.ts">BetaRequestDocumentBlock</a></code>
- <code><a href="./src/resources/beta/messages/messages.ts">BetaRequestMCPServerToolConfiguration</a></code>
- <code><a href="./src/resources/beta/messages/messages.ts">BetaRequestMCPServerURLDefinition</a></code>
- <code><a href="./src/resources/beta/messages/messages.ts">BetaRequestMCPToolResultBlockParam</a></code>
- <code><a href="./src/resources/beta/messages/messages.ts">BetaRequestToolAdditionBlock</a></code>
- <code><a href="./src/resources/beta/messages/messages.ts">BetaRequestToolRemovalBlock</a></code>
- <code><a href="./src/resources/beta/messages/messages.ts">BetaResponseTool</a></code>
- <code><a href="./src/resources/beta/messages/messages.ts">BetaResponseToolAdditionBlock</a></code>
- <code><a href="./src/resources/beta/messages/messages.ts">BetaResponseToolChangeMCPToolReference</a></code>
- <code><a href="./src/resources/beta/messages/messages.ts">BetaResponseToolChangeMCPToolsetReference</a></code>
- <code><a href="./src/resources/beta/messages/messages.ts">BetaResponseToolChangeToolReference</a></code>
- <code><a href="./src/resources/beta/messages/messages.ts">BetaResponseToolInputSchema</a></code>
- <code><a href="./src/resources/beta/messages/messages.ts">BetaResponseToolRemovalBlock</a></code>
- <code><a href="./src/resources/beta/messages/messages.ts">BetaResponseToolUnion</a></code>
- <code><a href="./src/resources/beta/messages/messages.ts">BetaResumptionAvailable</a></code>
- <code><a href="./src/resources/beta/messages/messages.ts">BetaResumptionAvailableOnOtherModel</a></code>
- <code><a href="./src/resources/beta/messages/messages.ts">BetaResumptionDisabled</a></code>
- <code><a href="./src/resources/beta/messages/messages.ts">BetaResumptionEnabled</a></code>
- <code><a href="./src/resources/beta/messages/messages.ts">BetaResumptionParam</a></code>
- <code><a href="./src/resources/beta/messages/messages.ts">BetaResumptionRequestChangedErrorDetails</a></code>
- <code><a href="./src/resources/beta/messages/messages.ts">BetaResumptionTokenCheckUnavailableErrorDetails</a></code>
- <code><a href="./src/resources/beta/messages/messages.ts">BetaResumptionTokenInvalidErrorDetails</a></code>
- <code><a href="./src/resources/beta/messages/messages.ts">BetaResumptionTokenRequiredErrorDetails</a></code>
- <code><a href="./src/resources/beta/messages/messages.ts">BetaResumptionTokenUnusableErrorDetails</a></code>
- <code><a href="./src/resources/beta/messages/messages.ts">BetaResumptionUnavailable</a></code>
- <code><a href="./src/resources/beta/messages/messages.ts">BetaSchemaEnforcementFailedStopDetails</a></code>
- <code><a href="./src/resources/beta/messages/messages.ts">BetaSearchResultBlockParam</a></code>
- <code><a href="./src/resources/beta/messages/messages.ts">BetaServerTimeoutStopDetails</a></code>
- <code><a href="./src/resources/beta/messages/messages.ts">BetaServerToolCaller</a></code>
- <code><a href="./src/resources/beta/messages/messages.ts">BetaServerToolCaller20260120</a></code>
- <code><a href="./src/resources/beta/messages/messages.ts">BetaServerToolUsage</a></code>
- <code><a href="./src/resources/beta/messages/messages.ts">BetaServerToolUseBlock</a></code>
- <code><a href="./src/resources/beta/messages/messages.ts">BetaServerToolUseBlockParam</a></code>
- <code><a href="./src/resources/beta/messages/messages.ts">BetaSignatureDelta</a></code>
- <code><a href="./src/resources/beta/messages/messages.ts">BetaSkillParams</a></code>
- <code><a href="./src/resources/beta/messages/messages.ts">BetaStopDetails</a></code>
- <code><a href="./src/resources/beta/messages/messages.ts">BetaStopDetailsResumption</a></code>
- <code><a href="./src/resources/beta/messages/messages.ts">BetaStopReason</a></code>
- <code><a href="./src/resources/beta/messages/messages.ts">BetaStopSequenceStopDetails</a></code>
- <code><a href="./src/resources/beta/messages/messages.ts">BetaSummarizeCompaction</a></code>
- <code><a href="./src/resources/beta/messages/messages.ts">BetaSystemMessageOutputConfig</a></code>
- <code><a href="./src/resources/beta/messages/messages.ts">BetaSystemMessageParam</a></code>
- <code><a href="./src/resources/beta/messages/messages.ts">BetaTextBlock</a></code>
- <code><a href="./src/resources/beta/messages/messages.ts">BetaTextBlockParam</a></code>
- <code><a href="./src/resources/beta/messages/messages.ts">BetaTextCitation</a></code>
- <code><a href="./src/resources/beta/messages/messages.ts">BetaTextCitationParam</a></code>
- <code><a href="./src/resources/beta/messages/messages.ts">BetaTextDelta</a></code>
- <code><a href="./src/resources/beta/messages/messages.ts">BetaTextEditorCodeExecutionCreateResultBlock</a></code>
- <code><a href="./src/resources/beta/messages/messages.ts">BetaTextEditorCodeExecutionCreateResultBlockParam</a></code>
- <code><a href="./src/resources/beta/messages/messages.ts">BetaTextEditorCodeExecutionStrReplaceResultBlock</a></code>
- <code><a href="./src/resources/beta/messages/messages.ts">BetaTextEditorCodeExecutionStrReplaceResultBlockParam</a></code>
- <code><a href="./src/resources/beta/messages/messages.ts">BetaTextEditorCodeExecutionToolResultBlock</a></code>
- <code><a href="./src/resources/beta/messages/messages.ts">BetaTextEditorCodeExecutionToolResultBlockParam</a></code>
- <code><a href="./src/resources/beta/messages/messages.ts">BetaTextEditorCodeExecutionToolResultErrorObject</a></code>
- <code><a href="./src/resources/beta/messages/messages.ts">BetaTextEditorCodeExecutionToolResultErrorParam</a></code>
- <code><a href="./src/resources/beta/messages/messages.ts">BetaTextEditorCodeExecutionViewResultBlock</a></code>
- <code><a href="./src/resources/beta/messages/messages.ts">BetaTextEditorCodeExecutionViewResultBlockParam</a></code>
- <code><a href="./src/resources/beta/messages/messages.ts">BetaThinkingBlock</a></code>
- <code><a href="./src/resources/beta/messages/messages.ts">BetaThinkingBlockBinding</a></code>
- <code><a href="./src/resources/beta/messages/messages.ts">BetaThinkingBlockParam</a></code>
- <code><a href="./src/resources/beta/messages/messages.ts">BetaThinkingConfigAdaptive</a></code>
- <code><a href="./src/resources/beta/messages/messages.ts">BetaThinkingConfigBetweenTools</a></code>
- <code><a href="./src/resources/beta/messages/messages.ts">BetaThinkingConfigDisabled</a></code>
- <code><a href="./src/resources/beta/messages/messages.ts">BetaThinkingConfigEnabled</a></code>
- <code><a href="./src/resources/beta/messages/messages.ts">BetaThinkingConfigParam</a></code>
- <code><a href="./src/resources/beta/messages/messages.ts">BetaThinkingDelta</a></code>
- <code><a href="./src/resources/beta/messages/messages.ts">BetaThinkingDroppedInputTransformation</a></code>
- <code><a href="./src/resources/beta/messages/messages.ts">BetaThinkingMismatchAllowedInputTransformation</a></code>
- <code><a href="./src/resources/beta/messages/messages.ts">BetaThinkingPrefixMismatchBehavior</a></code>
- <code><a href="./src/resources/beta/messages/messages.ts">BetaThinkingTurns</a></code>
- <code><a href="./src/resources/beta/messages/messages.ts">BetaThreadContinueParams</a></code>
- <code><a href="./src/resources/beta/messages/messages.ts">BetaThreadCreateParams</a></code>
- <code><a href="./src/resources/beta/messages/messages.ts">BetaTokenTaskBudget</a></code>
- <code><a href="./src/resources/beta/messages/messages.ts">BetaTool</a></code>
- <code><a href="./src/resources/beta/messages/messages.ts">BetaToolBash20241022</a></code>
- <code><a href="./src/resources/beta/messages/messages.ts">BetaToolBash20250124</a></code>
- <code><a href="./src/resources/beta/messages/messages.ts">BetaToolChangeMCPToolReference</a></code>
- <code><a href="./src/resources/beta/messages/messages.ts">BetaToolChangeMCPToolsetReference</a></code>
- <code><a href="./src/resources/beta/messages/messages.ts">BetaToolChangeToolDefinition</a></code>
- <code><a href="./src/resources/beta/messages/messages.ts">BetaToolChangeToolDefinitionParam</a></code>
- <code><a href="./src/resources/beta/messages/messages.ts">BetaToolChangeToolReference</a></code>
- <code><a href="./src/resources/beta/messages/messages.ts">BetaToolChoice</a></code>
- <code><a href="./src/resources/beta/messages/messages.ts">BetaToolChoiceAny</a></code>
- <code><a href="./src/resources/beta/messages/messages.ts">BetaToolChoiceAuto</a></code>
- <code><a href="./src/resources/beta/messages/messages.ts">BetaToolChoiceNone</a></code>
- <code><a href="./src/resources/beta/messages/messages.ts">BetaToolChoiceTool</a></code>
- <code><a href="./src/resources/beta/messages/messages.ts">BetaToolComputerUse20241022</a></code>
- <code><a href="./src/resources/beta/messages/messages.ts">BetaToolComputerUse20250124</a></code>
- <code><a href="./src/resources/beta/messages/messages.ts">BetaToolComputerUse20251124</a></code>
- <code><a href="./src/resources/beta/messages/messages.ts">BetaToolReferenceBlock</a></code>
- <code><a href="./src/resources/beta/messages/messages.ts">BetaToolReferenceBlockParam</a></code>
- <code><a href="./src/resources/beta/messages/messages.ts">BetaToolResultBlockParam</a></code>
- <code><a href="./src/resources/beta/messages/messages.ts">BetaToolSearchToolBm25_20251119</a></code>
- <code><a href="./src/resources/beta/messages/messages.ts">BetaToolSearchToolRegex20251119</a></code>
- <code><a href="./src/resources/beta/messages/messages.ts">BetaToolSearchToolResultBlock</a></code>
- <code><a href="./src/resources/beta/messages/messages.ts">BetaToolSearchToolResultBlockParam</a></code>
- <code><a href="./src/resources/beta/messages/messages.ts">BetaToolSearchToolResultErrorObject</a></code>
- <code><a href="./src/resources/beta/messages/messages.ts">BetaToolSearchToolResultErrorParam</a></code>
- <code><a href="./src/resources/beta/messages/messages.ts">BetaToolSearchToolSearchResultBlock</a></code>
- <code><a href="./src/resources/beta/messages/messages.ts">BetaToolSearchToolSearchResultBlockParam</a></code>
- <code><a href="./src/resources/beta/messages/messages.ts">BetaToolTextEditor20241022</a></code>
- <code><a href="./src/resources/beta/messages/messages.ts">BetaToolTextEditor20250124</a></code>
- <code><a href="./src/resources/beta/messages/messages.ts">BetaToolTextEditor20250429</a></code>
- <code><a href="./src/resources/beta/messages/messages.ts">BetaToolTextEditor20250728</a></code>
- <code><a href="./src/resources/beta/messages/messages.ts">BetaToolUnion</a></code>
- <code><a href="./src/resources/beta/messages/messages.ts">BetaToolUseBlock</a></code>
- <code><a href="./src/resources/beta/messages/messages.ts">BetaToolUseBlockParam</a></code>
- <code><a href="./src/resources/beta/messages/messages.ts">BetaToolUseCaller</a></code>
- <code><a href="./src/resources/beta/messages/messages.ts">BetaToolUseStopDetails</a></code>
- <code><a href="./src/resources/beta/messages/messages.ts">BetaToolUsesKeep</a></code>
- <code><a href="./src/resources/beta/messages/messages.ts">BetaToolUsesTrigger</a></code>
- <code><a href="./src/resources/beta/messages/messages.ts">BetaToolsetToolUseBlock</a></code>
- <code><a href="./src/resources/beta/messages/messages.ts">BetaURLImageSource</a></code>
- <code><a href="./src/resources/beta/messages/messages.ts">BetaURLPDFSource</a></code>
- <code><a href="./src/resources/beta/messages/messages.ts">BetaUsage</a></code>
- <code><a href="./src/resources/beta/messages/messages.ts">BetaUserLocation</a></code>
- <code><a href="./src/resources/beta/messages/messages.ts">BetaUserMessageParam</a></code>
- <code><a href="./src/resources/beta/messages/messages.ts">BetaWaitTool20261101</a></code>
- <code><a href="./src/resources/beta/messages/messages.ts">BetaWebFetchBlock</a></code>
- <code><a href="./src/resources/beta/messages/messages.ts">BetaWebFetchBlockParam</a></code>
- <code><a href="./src/resources/beta/messages/messages.ts">BetaWebFetchTool20250910</a></code>
- <code><a href="./src/resources/beta/messages/messages.ts">BetaWebFetchTool20260209</a></code>
- <code><a href="./src/resources/beta/messages/messages.ts">BetaWebFetchTool20260309</a></code>
- <code><a href="./src/resources/beta/messages/messages.ts">BetaWebFetchTool20260318</a></code>
- <code><a href="./src/resources/beta/messages/messages.ts">BetaWebFetchToolResultBlock</a></code>
- <code><a href="./src/resources/beta/messages/messages.ts">BetaWebFetchToolResultBlockParam</a></code>
- <code><a href="./src/resources/beta/messages/messages.ts">BetaWebFetchToolResultErrorBlock</a></code>
- <code><a href="./src/resources/beta/messages/messages.ts">BetaWebFetchToolResultErrorBlockParam</a></code>
- <code><a href="./src/resources/beta/messages/messages.ts">BetaWebFetchToolResultErrorCode</a></code>
- <code><a href="./src/resources/beta/messages/messages.ts">BetaWebFetchURLSourceAll</a></code>
- <code><a href="./src/resources/beta/messages/messages.ts">BetaWebFetchURLSourceExcept</a></code>
- <code><a href="./src/resources/beta/messages/messages.ts">BetaWebFetchURLSourceNone</a></code>
- <code><a href="./src/resources/beta/messages/messages.ts">BetaWebFetchURLSourceOnly</a></code>
- <code><a href="./src/resources/beta/messages/messages.ts">BetaWebFetchURLSourceToolReference</a></code>
- <code><a href="./src/resources/beta/messages/messages.ts">BetaWebFetchURLSources</a></code>
- <code><a href="./src/resources/beta/messages/messages.ts">BetaWebSearchResultBlock</a></code>
- <code><a href="./src/resources/beta/messages/messages.ts">BetaWebSearchResultBlockParam</a></code>
- <code><a href="./src/resources/beta/messages/messages.ts">BetaWebSearchTool20250305</a></code>
- <code><a href="./src/resources/beta/messages/messages.ts">BetaWebSearchTool20260209</a></code>
- <code><a href="./src/resources/beta/messages/messages.ts">BetaWebSearchTool20260318</a></code>
- <code><a href="./src/resources/beta/messages/messages.ts">BetaWebSearchToolRequestErrorObject</a></code>
- <code><a href="./src/resources/beta/messages/messages.ts">BetaWebSearchToolResultBlock</a></code>
- <code><a href="./src/resources/beta/messages/messages.ts">BetaWebSearchToolResultBlockContent</a></code>
- <code><a href="./src/resources/beta/messages/messages.ts">BetaWebSearchToolResultBlockParam</a></code>
- <code><a href="./src/resources/beta/messages/messages.ts">BetaWebSearchToolResultBlockParamContent</a></code>
- <code><a href="./src/resources/beta/messages/messages.ts">BetaWebSearchToolResultErrorCode</a></code>
- <code><a href="./src/resources/beta/messages/messages.ts">BetaWebSearchToolResultErrorObject</a></code>
- <code><a href="./src/resources/beta/messages/messages.ts">BetaBase64PDFBlock</a></code>
- <code><a href="./src/resources/beta/messages/messages.ts">BetaWebSearchToolResultError</a></code>
- <code><a href="./src/resources/beta/messages/messages.ts">BetaWebSearchToolRequestError</a></code>
- <code><a href="./src/resources/beta/messages/messages.ts">BetaCodeExecutionToolResultError</a></code>
- <code><a href="./src/resources/beta/messages/messages.ts">BetaBashCodeExecutionToolResultError</a></code>
- <code><a href="./src/resources/beta/messages/messages.ts">BetaTextEditorCodeExecutionToolResultError</a></code>
- <code><a href="./src/resources/beta/messages/messages.ts">BetaToolSearchToolResultError</a></code>
- <code><a href="./src/resources/beta/messages/messages.ts">BetaAdvisorToolResultError</a></code>
- <code><a href="./src/resources/beta/messages/messages.ts">BetaResponseToolUseBlockUnion</a></code>
- <code><a href="./src/resources/beta/messages/messages.ts">BetaResponseBrowserToolUseBlock</a></code>
- <code><a href="./src/resources/beta/messages/messages.ts">BetaResponseBrowserCloseTabToolUseBlock</a></code>
- <code><a href="./src/resources/beta/messages/messages.ts">BetaResponseBrowserDoubleClickToolUseBlock</a></code>
- <code><a href="./src/resources/beta/messages/messages.ts">BetaResponseBrowserFileUploadToolUseBlock</a></code>
- <code><a href="./src/resources/beta/messages/messages.ts">BetaResponseBrowserFindToolUseBlock</a></code>
- <code><a href="./src/resources/beta/messages/messages.ts">BetaResponseBrowserFormInputToolUseBlock</a></code>
- <code><a href="./src/resources/beta/messages/messages.ts">BetaResponseBrowserGetPageTextToolUseBlock</a></code>
- <code><a href="./src/resources/beta/messages/messages.ts">BetaResponseBrowserHoldKeyToolUseBlock</a></code>
- <code><a href="./src/resources/beta/messages/messages.ts">BetaResponseBrowserHoverToolUseBlock</a></code>
- <code><a href="./src/resources/beta/messages/messages.ts">BetaResponseBrowserJavascriptExecToolUseBlock</a></code>
- <code><a href="./src/resources/beta/messages/messages.ts">BetaResponseBrowserKeyToolUseBlock</a></code>
- <code><a href="./src/resources/beta/messages/messages.ts">BetaResponseBrowserLeftClickDragToolUseBlock</a></code>
- <code><a href="./src/resources/beta/messages/messages.ts">BetaResponseBrowserLeftClickToolUseBlock</a></code>
- <code><a href="./src/resources/beta/messages/messages.ts">BetaResponseBrowserLeftMouseDownToolUseBlock</a></code>
- <code><a href="./src/resources/beta/messages/messages.ts">BetaResponseBrowserLeftMouseUpToolUseBlock</a></code>
- <code><a href="./src/resources/beta/messages/messages.ts">BetaResponseBrowserListTabsToolUseBlock</a></code>
- <code><a href="./src/resources/beta/messages/messages.ts">BetaResponseBrowserMiddleClickToolUseBlock</a></code>
- <code><a href="./src/resources/beta/messages/messages.ts">BetaResponseBrowserMouseMoveToolUseBlock</a></code>
- <code><a href="./src/resources/beta/messages/messages.ts">BetaResponseBrowserNavigateToolUseBlock</a></code>
- <code><a href="./src/resources/beta/messages/messages.ts">BetaResponseBrowserNewTabToolUseBlock</a></code>
- <code><a href="./src/resources/beta/messages/messages.ts">BetaResponseBrowserReadConsoleToolUseBlock</a></code>
- <code><a href="./src/resources/beta/messages/messages.ts">BetaResponseBrowserReadNetworkToolUseBlock</a></code>
- <code><a href="./src/resources/beta/messages/messages.ts">BetaResponseBrowserReadPageToolUseBlock</a></code>
- <code><a href="./src/resources/beta/messages/messages.ts">BetaResponseBrowserRightClickToolUseBlock</a></code>
- <code><a href="./src/resources/beta/messages/messages.ts">BetaResponseBrowserScreenshotToolUseBlock</a></code>
- <code><a href="./src/resources/beta/messages/messages.ts">BetaResponseBrowserScrollToToolUseBlock</a></code>
- <code><a href="./src/resources/beta/messages/messages.ts">BetaResponseBrowserScrollToolUseBlock</a></code>
- <code><a href="./src/resources/beta/messages/messages.ts">BetaResponseBrowserSwitchTabToolUseBlock</a></code>
- <code><a href="./src/resources/beta/messages/messages.ts">BetaResponseBrowserTripleClickToolUseBlock</a></code>
- <code><a href="./src/resources/beta/messages/messages.ts">BetaResponseBrowserTypeToolUseBlock</a></code>
- <code><a href="./src/resources/beta/messages/messages.ts">BetaResponseBrowserWaitToolUseBlock</a></code>
- <code><a href="./src/resources/beta/messages/messages.ts">BetaResponseBrowserZoomToolUseBlock</a></code>
- <code><a href="./src/resources/beta/messages/messages.ts">BetaResponseComputerToolUseBlock</a></code>
- <code><a href="./src/resources/beta/messages/messages.ts">BetaResponseComputerCursorPositionToolUseBlock</a></code>
- <code><a href="./src/resources/beta/messages/messages.ts">BetaResponseComputerDoubleClickToolUseBlock</a></code>
- <code><a href="./src/resources/beta/messages/messages.ts">BetaResponseComputerHoldKeyToolUseBlock</a></code>
- <code><a href="./src/resources/beta/messages/messages.ts">BetaResponseComputerKeyToolUseBlock</a></code>
- <code><a href="./src/resources/beta/messages/messages.ts">BetaResponseComputerLeftClickDragToolUseBlock</a></code>
- <code><a href="./src/resources/beta/messages/messages.ts">BetaResponseComputerLeftClickToolUseBlock</a></code>
- <code><a href="./src/resources/beta/messages/messages.ts">BetaResponseComputerLeftMouseDownToolUseBlock</a></code>
- <code><a href="./src/resources/beta/messages/messages.ts">BetaResponseComputerLeftMouseUpToolUseBlock</a></code>
- <code><a href="./src/resources/beta/messages/messages.ts">BetaResponseComputerMiddleClickToolUseBlock</a></code>
- <code><a href="./src/resources/beta/messages/messages.ts">BetaResponseComputerMouseMoveToolUseBlock</a></code>
- <code><a href="./src/resources/beta/messages/messages.ts">BetaResponseComputerRightClickToolUseBlock</a></code>
- <code><a href="./src/resources/beta/messages/messages.ts">BetaResponseComputerScreenshotToolUseBlock</a></code>
- <code><a href="./src/resources/beta/messages/messages.ts">BetaResponseComputerScrollToolUseBlock</a></code>
- <code><a href="./src/resources/beta/messages/messages.ts">BetaResponseComputerTripleClickToolUseBlock</a></code>
- <code><a href="./src/resources/beta/messages/messages.ts">BetaResponseComputerTypeToolUseBlock</a></code>
- <code><a href="./src/resources/beta/messages/messages.ts">BetaResponseComputerWaitToolUseBlock</a></code>
- <code><a href="./src/resources/beta/messages/messages.ts">BetaResponseComputerZoomToolUseBlock</a></code>
- <code><a href="./src/resources/beta/messages/messages.ts">BetaResumptionRequestChangedError</a></code>
- <code><a href="./src/resources/beta/messages/messages.ts">BetaResumptionTokenInvalidError</a></code>
- <code><a href="./src/resources/beta/messages/messages.ts">BetaResumptionTokenRequiredError</a></code>
- <code><a href="./src/resources/beta/messages/messages.ts">BetaResumptionTokenUnusableError</a></code>
- <code><a href="./src/resources/beta/messages/messages.ts">BetaResumptionTokenCheckUnavailableError</a></code>
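
The `BetaRaw*Event` and `Beta*Delta` types above describe streamed output. This minimal sketch folds such events into text by narrowing on a `type` discriminator. The local types are trimmed stand-ins: their discriminator values and field names (`text_delta`, `stop_reason`, and so on) are assumptions to check against `messages.ts`, and `collectText` is a hypothetical helper.

```typescript
// Assumption: trimmed stand-ins for BetaTextDelta and BetaThinkingDelta.
type TextDeltaLike = { type: 'text_delta'; text: string };
type ThinkingDeltaLike = { type: 'thinking_delta'; thinking: string };

// Assumption: trimmed stand-in for BetaRawMessageStreamEvent.
type StreamEventLike =
  | { type: 'message_start' }
  | { type: 'content_block_start'; index: number }
  | { type: 'content_block_delta'; index: number; delta: TextDeltaLike | ThinkingDeltaLike }
  | { type: 'content_block_stop'; index: number }
  | { type: 'message_delta'; delta: { stop_reason: string | null } }
  | { type: 'message_stop' };

// Hypothetical helper: joins text deltas and records the last stop reason seen.
function collectText(events: StreamEventLike[]): { text: string; stopReason: string | null } {
  let text = '';
  let stopReason: string | null = null;
  for (const event of events) {
    if (event.type === 'content_block_delta' && event.delta.type === 'text_delta') {
      // Non-text deltas, such as thinking, are skipped.
      text += event.delta.text;
    } else if (event.type === 'message_delta') {
      stopReason = event.delta.stop_reason;
    }
  }
  return { text, stopReason };
}
```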

Methods:

- <code title="post /v1/messages">client.beta.messages.<a href="./src/resources/beta/messages/messages.ts">create</a>({ ...params }) -> BetaMessage</code>
- <code title="post /v1/messages/count_tokens">client.beta.messages.<a href="./src/resources/beta/messages/messages.ts">countTokens</a>({ ...params }) -> BetaMessageTokensCount</code>
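
One way to combine these two methods is to call `countTokens` first and call `create` only when the prompt fits a budget. The sketch below assumes a narrowed interface in place of `client.beta.messages`. The parameter and response fields (`model`, `messages`, `max_tokens`, `input_tokens`, `content`) are assumptions to check against `messages.ts`, and `askWithinBudget` is a hypothetical helper.

```typescript
// Assumption: trimmed stand-in for BetaMessageParam.
type UserTurn = { role: 'user'; content: string };

// Assumption: a narrowed view of client.beta.messages.
interface BetaMessagesLike {
  countTokens(params: { model: string; messages: UserTurn[] }): Promise<{ input_tokens: number }>;
  create(params: {
    model: string;
    max_tokens: number;
    messages: UserTurn[];
  }): Promise<{ content: Array<{ type: string; text?: string }> }>;
}

// Hypothetical helper: returns null, without calling create, when the prompt is too large.
async function askWithinBudget(
  api: BetaMessagesLike,
  model: string,
  prompt: string,
  maxInputTokens: number,
): Promise<string | null> {
  const messages: UserTurn[] = [{ role: 'user', content: prompt }];
  const count = await api.countTokens({ model, messages });
  if (count.input_tokens > maxInputTokens) {
    return null;
  }
  // The output limit of 1024 is an arbitrary illustrative value.
  const message = await api.create({ model, max_tokens: 1024, messages });
  // Keep only text blocks; other block types are ignored here.
  return message.content
    .filter((block) => block.type === 'text')
    .map((block) => block.text || '')
    .join('');
}
```

Taking the resource as a parameter lets a test substitute a fake object for the real client.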

### Batches

Types:

- <code><a href="./src/resources/beta/messages/batches.ts">BetaDeletedMessageBatch</a></code>
- <code><a href="./src/resources/beta/messages/batches.ts">BetaMessageBatch</a></code>
- <code><a href="./src/resources/beta/messages/batches.ts">BetaMessageBatchCanceledResult</a></code>
- <code><a href="./src/resources/beta/messages/batches.ts">BetaMessageBatchErroredResult</a></code>
- <code><a href="./src/resources/beta/messages/batches.ts">BetaMessageBatchExpiredResult</a></code>
- <code><a href="./src/resources/beta/messages/batches.ts">BetaMessageBatchIndividualResponse</a></code>
- <code><a href="./src/resources/beta/messages/batches.ts">BetaMessageBatchRequestCounts</a></code>
- <code><a href="./src/resources/beta/messages/batches.ts">BetaMessageBatchResult</a></code>
- <code><a href="./src/resources/beta/messages/batches.ts">BetaMessageBatchSucceededResult</a></code>
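
The four result types above (succeeded, errored, canceled, expired) can be handled with an exhaustive `switch`. This sketch assumes `BetaMessageBatchResult` is a union discriminated by `type` and that each individual response carries `custom_id` and `result` fields. The `idsToResubmit` helper and its retry policy are hypothetical.

```typescript
// Assumption: trimmed stand-in for BetaMessageBatchResult.
type BatchResultLike =
  | { type: 'succeeded' }
  | { type: 'errored' }
  | { type: 'canceled' }
  | { type: 'expired' };

// Assumption: trimmed stand-in for BetaMessageBatchIndividualResponse.
type IndividualResponseLike = { custom_id: string; result: BatchResultLike };

// Hypothetical policy: resubmit canceled and expired requests, leave errors for inspection.
function shouldResubmit(result: BatchResultLike): boolean {
  switch (result.type) {
    case 'succeeded':
    case 'errored':
      return false;
    case 'canceled':
    case 'expired':
      return true;
  }
}

// Hypothetical helper: lists the custom IDs selected by the policy.
function idsToResubmit(responses: IndividualResponseLike[]): string[] {
  return responses.filter((r) => shouldResubmit(r.result)).map((r) => r.custom_id);
}
```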

Methods:

- <code title="post /v1/messages/batches">client.beta.messages.batches.<a href="./src/resources/beta/messages/batches.ts">create</a>({ ...params }) -> BetaMessageBatch</code>
- <code title="get /v1/messages/batches/{message_batch_id}">client.beta.messages.batches.<a href="./src/resources/beta/messages/batches.ts">retrieve</a>(messageBatchID, { ...params }) -> BetaMessageBatch</code>
- <code title="get /v1/messages/batches">client.beta.messages.batches.<a href="./src/resources/beta/messages/batches.ts">list</a>({ ...params }) -> BetaMessageBatchesPage</code>
- <code title="delete /v1/messages/batches/{message_batch_id}">client.beta.messages.batches.<a href="./src/resources/beta/messages/batches.ts">delete</a>(messageBatchID, { ...params }) -> BetaDeletedMessageBatch</code>
- <code title="post /v1/messages/batches/{message_batch_id}/cancel">client.beta.messages.batches.<a href="./src/resources/beta/messages/batches.ts">cancel</a>(messageBatchID, { ...params }) -> BetaMessageBatch</code>
- <code title="get /v1/messages/batches/{message_batch_id}/results">client.beta.messages.batches.<a href="./src/resources/beta/messages/batches.ts">results</a>(messageBatchID, { ...params }) -> BetaMessageBatchIndividualResponse</code>
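
A batch lifecycle using `create`, `retrieve`, and `results` might look like the sketch below. It assumes a narrowed interface in place of `client.beta.messages.batches`, a `processing_status` field that ends at `'ended'`, and a `results` call that resolves to an async iterable of individual responses. Check these against `batches.ts`; `runBatch` and `pollMs` are hypothetical names.

```typescript
// Assumption: trimmed stand-ins for BetaMessageBatch and its request and response entries.
type BatchLike = { id: string; processing_status: 'in_progress' | 'canceling' | 'ended' };
type BatchRequestLike = { custom_id: string; params: object };
type BatchEntryLike = { custom_id: string; result: { type: string } };

// Assumption: a narrowed view of client.beta.messages.batches.
interface BatchesLike {
  create(params: { requests: BatchRequestLike[] }): Promise<BatchLike>;
  retrieve(messageBatchID: string): Promise<BatchLike>;
  results(messageBatchID: string): Promise<AsyncIterable<BatchEntryLike>>;
}

// Hypothetical helper: submits a batch, waits for it to end, and maps custom_id to result type.
async function runBatch(
  batches: BatchesLike,
  requests: BatchRequestLike[],
  pollMs: number,
): Promise<Map<string, string>> {
  let batch = await batches.create({ requests });
  // Poll at a fixed interval; this sketch has no timeout.
  while (batch.processing_status !== 'ended') {
    await new Promise<void>((resolve) => setTimeout(resolve, pollMs));
    batch = await batches.retrieve(batch.id);
  }
  const outcomes = new Map<string, string>();
  for await (const entry of await batches.results(batch.id)) {
    outcomes.set(entry.custom_id, entry.result.type);
  }
  return outcomes;
}
```

Keying outcomes by `custom_id` avoids relying on results arriving in request order.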

## Agents

Types:

- <code><a href="./src/resources/beta/agents/agents.ts">BetaManagedAgentsAdvisor</a></code>
- <code><a href="./src/resources/beta/agents/agents.ts">BetaManagedAgentsAgent</a></code>
- <code><a href="./src/resources/beta/agents/agents.ts">BetaManagedAgentsAgentReference</a></code>
- <code><a href="./src/resources/beta/agents/agents.ts">BetaManagedAgentsAgentToolConfig</a></code>
- <code><a href="./src/resources/beta/agents/agents.ts">BetaManagedAgentsAgentToolConfigParams</a></code>
- <code><a href="./src/resources/beta/agents/agents.ts">BetaManagedAgentsAgentToolsetDefaultConfig</a></code>
- <code><a href="./src/resources/beta/agents/agents.ts">BetaManagedAgentsAgentToolsetDefaultConfigParams</a></code>
- <code><a href="./src/resources/beta/agents/agents.ts">BetaManagedAgentsAgentToolset20260401</a></code>
- <code><a href="./src/resources/beta/agents/agents.ts">BetaManagedAgentsAgentToolset20260401BashInput</a></code>
- <code><a href="./src/resources/beta/agents/agents.ts">BetaManagedAgentsAgentToolset20260401EditInput</a></code>
- <code><a href="./src/resources/beta/agents/agents.ts">BetaManagedAgentsAgentToolset20260401GlobInput</a></code>
- <code><a href="./src/resources/beta/agents/agents.ts">BetaManagedAgentsAgentToolset20260401GrepInput</a></code>
- <code><a href="./src/resources/beta/agents/agents.ts">BetaManagedAgentsAgentToolset20260401Params</a></code>
- <code><a href="./src/resources/beta/agents/agents.ts">BetaManagedAgentsAgentToolset20260401ReadInput</a></code>
- <code><a href="./src/resources/beta/agents/agents.ts">BetaManagedAgentsAgentToolset20260401WriteInput</a></code>
- <code><a href="./src/resources/beta/agents/agents.ts">BetaManagedAgentsAlwaysAllowPolicy</a></code>
- <code><a href="./src/resources/beta/agents/agents.ts">BetaManagedAgentsAlwaysAskPolicy</a></code>
- <code><a href="./src/resources/beta/agents/agents.ts">BetaManagedAgentsAnthropicSkill</a></code>
- <code><a href="./src/resources/beta/agents/agents.ts">BetaManagedAgentsAnthropicSkillParams</a></code>
- <code><a href="./src/resources/beta/agents/agents.ts">BetaManagedAgentsAutoPolicy</a></code>
- <code><a href="./src/resources/beta/agents/agents.ts">BetaManagedAgentsAWSRoleExecutionIdentity</a></code>
- <code><a href="./src/resources/beta/agents/agents.ts">BetaManagedAgentsAWSRoleExecutionIdentityParams</a></code>
- <code><a href="./src/resources/beta/agents/agents.ts">BetaManagedAgentsBashToolConfig</a></code>
- <code><a href="./src/resources/beta/agents/agents.ts">BetaManagedAgentsBashToolConfigParams</a></code>
- <code><a href="./src/resources/beta/agents/agents.ts">BetaManagedAgentsCustomSkill</a></code>
- <code><a href="./src/resources/beta/agents/agents.ts">BetaManagedAgentsCustomSkillParams</a></code>
- <code><a href="./src/resources/beta/agents/agents.ts">BetaManagedAgentsCustomTool</a></code>
- <code><a href="./src/resources/beta/agents/agents.ts">BetaManagedAgentsCustomToolInputSchema</a></code>
- <code><a href="./src/resources/beta/agents/agents.ts">BetaManagedAgentsCustomToolParams</a></code>
- <code><a href="./src/resources/beta/agents/agents.ts">BetaManagedAgentsEditToolConfig</a></code>
- <code><a href="./src/resources/beta/agents/agents.ts">BetaManagedAgentsEditToolConfigParams</a></code>
- <code><a href="./src/resources/beta/agents/agents.ts">BetaManagedAgentsEffortHigh</a></code>
- <code><a href="./src/resources/beta/agents/agents.ts">BetaManagedAgentsEffortLow</a></code>
- <code><a href="./src/resources/beta/agents/agents.ts">BetaManagedAgentsEffortMax</a></code>
- <code><a href="./src/resources/beta/agents/agents.ts">BetaManagedAgentsEffortMedium</a></code>
- <code><a href="./src/resources/beta/agents/agents.ts">BetaManagedAgentsEffortXhigh</a></code>
- <code><a href="./src/resources/beta/agents/agents.ts">BetaManagedAgentsExecutionIdentity</a></code>
- <code><a href="./src/resources/beta/agents/agents.ts">BetaManagedAgentsExecutionIdentityParams</a></code>
- <code><a href="./src/resources/beta/agents/agents.ts">BetaManagedAgentsGlobToolConfig</a></code>
- <code><a href="./src/resources/beta/agents/agents.ts">BetaManagedAgentsGlobToolConfigParams</a></code>
- <code><a href="./src/resources/beta/agents/agents.ts">BetaManagedAgentsGrepToolConfig</a></code>
- <code><a href="./src/resources/beta/agents/agents.ts">BetaManagedAgentsGrepToolConfigParams</a></code>
- <code><a href="./src/resources/beta/agents/agents.ts">BetaManagedAgentsMCPServerURLDefinition</a></code>
- <code><a href="./src/resources/beta/agents/agents.ts">BetaManagedAgentsMCPToolConfig</a></code>
- <code><a href="./src/resources/beta/agents/agents.ts">BetaManagedAgentsMCPToolConfigParams</a></code>
- <code><a href="./src/resources/beta/agents/agents.ts">BetaManagedAgentsMCPToolset</a></code>
- <code><a href="./src/resources/beta/agents/agents.ts">BetaManagedAgentsMCPToolsetDefaultConfig</a></code>
- <code><a href="./src/resources/beta/agents/agents.ts">BetaManagedAgentsMCPToolsetDefaultConfigParams</a></code>
- <code><a href="./src/resources/beta/agents/agents.ts">BetaManagedAgentsMCPToolsetParams</a></code>
- <code><a href="./src/resources/beta/agents/agents.ts">BetaManagedAgentsModel</a></code>
- <code><a href="./src/resources/beta/agents/agents.ts">BetaManagedAgentsModelConfig</a></code>
- <code><a href="./src/resources/beta/agents/agents.ts">BetaManagedAgentsModelConfigParams</a></code>
- <code><a href="./src/resources/beta/agents/agents.ts">BetaManagedAgentsMultiagentAdvisor</a></code>
- <code><a href="./src/resources/beta/agents/agents.ts">BetaManagedAgentsMultiagentAdvisorDisabled</a></code>
- <code><a href="./src/resources/beta/agents/agents.ts">BetaManagedAgentsMultiagentAdvisorDisabledParams</a></code>
- <code><a href="./src/resources/beta/agents/agents.ts">BetaManagedAgentsMultiagentAdvisorEnabled</a></code>
- <code><a href="./src/resources/beta/agents/agents.ts">BetaManagedAgentsMultiagentAdvisorEnabledParams</a></code>
- <code><a href="./src/resources/beta/agents/agents.ts">BetaManagedAgentsMultiagentAdvisorParams</a></code>
- <code><a href="./src/resources/beta/agents/agents.ts">BetaManagedAgentsMultiagentCoordinator</a></code>
- <code><a href="./src/resources/beta/agents/agents.ts">BetaManagedAgentsMultiagentCoordinatorParams</a></code>
- <code><a href="./src/resources/beta/agents/agents.ts">BetaManagedAgentsMultiagentInlineAgents</a></code>
- <code><a href="./src/resources/beta/agents/agents.ts">BetaManagedAgentsMultiagentInlineAgentsDisabled</a></code>
- <code><a href="./src/resources/beta/agents/agents.ts">BetaManagedAgentsMultiagentInlineAgentsDisabledParams</a></code>
- <code><a href="./src/resources/beta/agents/agents.ts">BetaManagedAgentsMultiagentInlineAgentsEnabled</a></code>
- <code><a href="./src/resources/beta/agents/agents.ts">BetaManagedAgentsMultiagentInlineAgentsEnabledParams</a></code>
- <code><a href="./src/resources/beta/agents/agents.ts">BetaManagedAgentsMultiagentInlineAgentsParams</a></code>
- <code><a href="./src/resources/beta/agents/agents.ts">BetaManagedAgentsMultiagentPredefinedAgentParams</a></code>
- <code><a href="./src/resources/beta/agents/agents.ts">BetaManagedAgentsMultiagentSelfParams</a></code>
- <code><a href="./src/resources/beta/agents/agents.ts">BetaManagedAgentsMultiagentSubagents</a></code>
- <code><a href="./src/resources/beta/agents/agents.ts">BetaManagedAgentsMultiagentSubagentsDisabled</a></code>
- <code><a href="./src/resources/beta/agents/agents.ts">BetaManagedAgentsMultiagentSubagentsDisabledParams</a></code>
- <code><a href="./src/resources/beta/agents/agents.ts">BetaManagedAgentsMultiagentSubagentsEnabled</a></code>
- <code><a href="./src/resources/beta/agents/agents.ts">BetaManagedAgentsMultiagentSubagentsEnabledParams</a></code>
- <code><a href="./src/resources/beta/agents/agents.ts">BetaManagedAgentsMultiagentSubagentsParams</a></code>
- <code><a href="./src/resources/beta/agents/agents.ts">BetaManagedAgentsMultiagentWorkflows</a></code>
- <code><a href="./src/resources/beta/agents/agents.ts">BetaManagedAgentsMultiagentWorkflowsDisabled</a></code>
- <code><a href="./src/resources/beta/agents/agents.ts">BetaManagedAgentsMultiagentWorkflowsDisabledParams</a></code>
- <code><a href="./src/resources/beta/agents/agents.ts">BetaManagedAgentsMultiagentWorkflowsEnabled</a></code>
- <code><a href="./src/resources/beta/agents/agents.ts">BetaManagedAgentsMultiagentWorkflowsEnabledParams</a></code>
- <code><a href="./src/resources/beta/agents/agents.ts">BetaManagedAgentsMultiagentWorkflowsParams</a></code>
- <code><a href="./src/resources/beta/agents/agents.ts">BetaManagedAgentsMultiagent20261001</a></code>
- <code><a href="./src/resources/beta/agents/agents.ts">BetaManagedAgentsMultiagent20261001Params</a></code>
- <code><a href="./src/resources/beta/agents/agents.ts">BetaManagedAgentsReadToolConfig</a></code>
- <code><a href="./src/resources/beta/agents/agents.ts">BetaManagedAgentsReadToolConfigParams</a></code>
- <code><a href="./src/resources/beta/agents/agents.ts">BetaManagedAgentsServiceAccountExecutionIdentity</a></code>
- <code><a href="./src/resources/beta/agents/agents.ts">BetaManagedAgentsServiceAccountExecutionIdentityParams</a></code>
- <code><a href="./src/resources/beta/agents/agents.ts">BetaManagedAgentsSessionThreadAgent</a></code>
- <code><a href="./src/resources/beta/agents/agents.ts">BetaManagedAgentsSkillParams</a></code>
- <code><a href="./src/resources/beta/agents/agents.ts">BetaManagedAgentsURLMCPServerParams</a></code>
- <code><a href="./src/resources/beta/agents/agents.ts">BetaManagedAgentsUserLocation</a></code>
- <code><a href="./src/resources/beta/agents/agents.ts">BetaManagedAgentsWebFetchToolConfig</a></code>
- <code><a href="./src/resources/beta/agents/agents.ts">BetaManagedAgentsWebFetchToolConfigParams</a></code>
- <code><a href="./src/resources/beta/agents/agents.ts">BetaManagedAgentsWebFetchURLSourceAll</a></code>
- <code><a href="./src/resources/beta/agents/agents.ts">BetaManagedAgentsWebFetchURLSourceExcept</a></code>
- <code><a href="./src/resources/beta/agents/agents.ts">BetaManagedAgentsWebFetchURLSourceNone</a></code>
- <code><a href="./src/resources/beta/agents/agents.ts">BetaManagedAgentsWebFetchURLSourceOnly</a></code>
- <code><a href="./src/resources/beta/agents/agents.ts">BetaManagedAgentsWebFetchURLSourceShorthand</a></code>
- <code><a href="./src/resources/beta/agents/agents.ts">BetaManagedAgentsWebFetchURLSourceToolFilter</a></code>
- <code><a href="./src/resources/beta/agents/agents.ts">BetaManagedAgentsWebFetchURLSourceToolFilterParams</a></code>
- <code><a href="./src/resources/beta/agents/agents.ts">BetaManagedAgentsWebFetchURLSourceToolReference</a></code>
- <code><a href="./src/resources/beta/agents/agents.ts">BetaManagedAgentsWebFetchURLSourceUserInput</a></code>
- <code><a href="./src/resources/beta/agents/agents.ts">BetaManagedAgentsWebFetchURLSourceUserInputParams</a></code>
- <code><a href="./src/resources/beta/agents/agents.ts">BetaManagedAgentsWebFetchURLSources</a></code>
- <code><a href="./src/resources/beta/agents/agents.ts">BetaManagedAgentsWebFetchURLSourcesParams</a></code>
- <code><a href="./src/resources/beta/agents/agents.ts">BetaManagedAgentsWebSearchToolConfig</a></code>
- <code><a href="./src/resources/beta/agents/agents.ts">BetaManagedAgentsWebSearchToolConfigParams</a></code>
- <code><a href="./src/resources/beta/agents/agents.ts">BetaManagedAgentsWriteToolConfig</a></code>
- <code><a href="./src/resources/beta/agents/agents.ts">BetaManagedAgentsWriteToolConfigParams</a></code>

Methods:

- <code title="post /v1/agents">client.beta.agents.<a href="./src/resources/beta/agents/agents.ts">create</a>({ ...params }) -> BetaManagedAgentsAgent</code>
- <code title="get /v1/agents/{agent_id}">client.beta.agents.<a href="./src/resources/beta/agents/agents.ts">retrieve</a>(agentID, { ...params }) -> BetaManagedAgentsAgent</code>
- <code title="post /v1/agents/{agent_id}">client.beta.agents.<a href="./src/resources/beta/agents/agents.ts">update</a>(agentID, { ...params }) -> BetaManagedAgentsAgent</code>
- <code title="get /v1/agents">client.beta.agents.<a href="./src/resources/beta/agents/agents.ts">list</a>({ ...params }) -> BetaManagedAgentsAgentsPageCursor</code>
- <code title="post /v1/agents/{agent_id}/archive">client.beta.agents.<a href="./src/resources/beta/agents/agents.ts">archive</a>(agentID, { ...params }) -> BetaManagedAgentsAgent</code>
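
The agent methods above include `archive` but no `delete`. A minimal sketch of combining `list` and `archive` to retire agents in bulk, assuming the page cursor returned by `list` can be consumed with `for await` and that each agent has a string `id`. `AgentsLike` and `archiveMatching` are hypothetical names, not SDK exports.

```typescript
// Hypothetical structural view of `client.beta.agents`.
// Assumptions: `list()` is async-iterable and agents carry a string `id`.
interface AgentsLike<A extends { id: string }> {
  list(params?: object): AsyncIterable<A>;
  archive(agentID: string, params?: object): Promise<A>;
}

// Hypothetical helper: archives every agent the predicate selects
// and returns the archived IDs in list order.
async function archiveMatching<A extends { id: string }>(
  agents: AgentsLike<A>,
  shouldArchive: (agent: A) => boolean,
): Promise<string[]> {
  // Finish listing first so archiving cannot affect later pages.
  const ids: string[] = [];
  for await (const agent of agents.list()) {
    if (shouldArchive(agent)) ids.push(agent.id);
  }
  // Archive sequentially; the first failure rejects and stops the loop.
  for (const id of ids) {
    await agents.archive(id);
  }
  return ids;
}
```

Collecting IDs before archiving avoids changing the collection while a cursor is still walking it.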

### Versions

Methods:

- <code title="get /v1/agents/{agent_id}/versions">client.beta.agents.versions.<a href="./src/resources/beta/agents/versions.ts">list</a>(agentID, { ...params }) -> BetaManagedAgentsAgentsPageCursor</code>
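
`versions.list` returns the same page type as `agents.list` (`BetaManagedAgentsAgentsPageCursor`), scoped to one agent. A minimal sketch that reads a bounded number of versions, assuming the cursor is async-iterable; `VersionsLike` and `takeVersions` are hypothetical names, and no ordering of versions is assumed.

```typescript
// Hypothetical structural view of `client.beta.agents.versions`.
// Assumption: `list()` is async-iterable.
interface VersionsLike<A> {
  list(agentID: string, params?: object): AsyncIterable<A>;
}

// Hypothetical helper: returns at most `max` versions, in the order received.
async function takeVersions<A>(
  versions: VersionsLike<A>,
  agentID: string,
  max: number,
): Promise<A[]> {
  const result: A[] = [];
  if (max <= 0) return result; // nothing requested, so skip the call
  for await (const version of versions.list(agentID)) {
    result.push(version);
    if (result.length >= max) break; // stop pulling further items
  }
  return result;
}
```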

## Environments

Types:

- <code><a href="./src/resources/beta/environments/environments.ts">BetaCloudConfig</a></code>
- <code><a href="./src/resources/beta/environments/environments.ts">BetaCloudConfigParams</a></code>
- <code><a href="./src/resources/beta/environments/environments.ts">BetaEnvironment</a></code>
- <code><a href="./src/resources/beta/environments/environments.ts">BetaEnvironmentArchivedErrorDetails</a></code>
- <code><a href="./src/resources/beta/environments/environments.ts">BetaEnvironmentCreateDisabledErrorDetails</a></code>
- <code><a href="./src/resources/beta/environments/environments.ts">BetaEnvironmentDeleteResponse</a></code>
- <code><a href="./src/resources/beta/environments/environments.ts">BetaEnvironmentNotFoundErrorDetails</a></code>
- <code><a href="./src/resources/beta/environments/environments.ts">BetaEnvironmentUpdateDisabledErrorDetails</a></code>
- <code><a href="./src/resources/beta/environments/environments.ts">BetaInvalidConfigTypeChangeErrorDetails</a></code>
- <code><a href="./src/resources/beta/environments/environments.ts">BetaInvalidMetadataErrorDetails</a></code>
- <code><a href="./src/resources/beta/environments/environments.ts">BetaLimitedNetwork</a></code>
- <code><a href="./src/resources/beta/environments/environments.ts">BetaLimitedNetworkParams</a></code>
- <code><a href="./src/resources/beta/environments/environments.ts">BetaPackages</a></code>
- <code><a href="./src/resources/beta/environments/environments.ts">BetaPackagesParams</a></code>
- <code><a href="./src/resources/beta/environments/environments.ts">BetaSelfHostedConfig</a></code>
- <code><a href="./src/resources/beta/environments/environments.ts">BetaSelfHostedConfigParams</a></code>
- <code><a href="./src/resources/beta/environments/environments.ts">BetaUnrestrictedNetwork</a></code>
- <code><a href="./src/resources/beta/environments/environments.ts">BetaEnvironmentArchivedError</a></code>
- <code><a href="./src/resources/beta/environments/environments.ts">BetaInvalidConfigTypeChangeError</a></code>
- <code><a href="./src/resources/beta/environments/environments.ts">BetaInvalidMetadataError</a></code>
- <code><a href="./src/resources/beta/environments/environments.ts">BetaEnvironmentCreateDisabledError</a></code>
- <code><a href="./src/resources/beta/environments/environments.ts">BetaEnvironmentUpdateDisabledError</a></code>
- <code><a href="./src/resources/beta/environments/environments.ts">BetaEnvironmentNotFoundError</a></code>

Methods:

- <code title="post /v1/environments">client.beta.environments.<a href="./src/resources/beta/environments/environments.ts">create</a>({ ...params }) -> BetaEnvironment</code>
- <code title="get /v1/environments/{environment_id}">client.beta.environments.<a href="./src/resources/beta/environments/environments.ts">retrieve</a>(environmentID, { ...params }) -> BetaEnvironment</code>
- <code title="post /v1/environments/{environment_id}">client.beta.environments.<a href="./src/resources/beta/environments/environments.ts">update</a>(environmentID, { ...params }) -> BetaEnvironment</code>
- <code title="get /v1/environments">client.beta.environments.<a href="./src/resources/beta/environments/environments.ts">list</a>({ ...params }) -> BetaEnvironmentsPageCursor</code>
- <code title="delete /v1/environments/{environment_id}">client.beta.environments.<a href="./src/resources/beta/environments/environments.ts">delete</a>(environmentID, { ...params }) -> BetaEnvironmentDeleteResponse</code>
- <code title="post /v1/environments/{environment_id}/archive">client.beta.environments.<a href="./src/resources/beta/environments/environments.ts">archive</a>(environmentID, { ...params }) -> BetaEnvironment</code>
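
`archive` and `delete` return different types (`BetaEnvironment` and `BetaEnvironmentDeleteResponse`). A minimal sketch that exposes both behind one call and keeps the result types distinct with a discriminated union. `EnvironmentsLike`, `RetireResult`, and `retireEnvironment` are hypothetical names; the response shapes are left generic rather than assumed.

```typescript
// Hypothetical structural view of `client.beta.environments`.
// E stands in for BetaEnvironment, D for BetaEnvironmentDeleteResponse.
interface EnvironmentsLike<E, D> {
  archive(environmentID: string, params?: object): Promise<E>;
  delete(environmentID: string, params?: object): Promise<D>;
}

// The `mode` tag tells callers which payload is present.
type RetireResult<E, D> =
  | { mode: "archive"; environment: E }
  | { mode: "delete"; response: D };

// Hypothetical helper: calls exactly one of the two endpoints.
async function retireEnvironment<E, D>(
  environments: EnvironmentsLike<E, D>,
  environmentID: string,
  mode: "archive" | "delete",
): Promise<RetireResult<E, D>> {
  if (mode === "delete") {
    return { mode, response: await environments.delete(environmentID) };
  }
  return { mode, environment: await environments.archive(environmentID) };
}
```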

### Work

Types:

- <code><a href="./src/resources/beta/environments/work.ts">BetaHeartbeatPreconditionFailedErrorDetails</a></code>
- <code><a href="./src/resources/beta/environments/work.ts">BetaSelfHostedWork</a></code>
- <code><a href="./src/resources/beta/environments/work.ts">BetaSelfHostedWorkHeartbeatResponse</a></code>
- <code><a href="./src/resources/beta/environments/work.ts">BetaSelfHostedWorkListResponse</a></code>
- <code><a href="./src/resources/beta/environments/work.ts">BetaSelfHostedWorkQueueStats</a></code>
- <code><a href="./src/resources/beta/environments/work.ts">BetaSelfHostedWorkStopRequest</a></code>
- <code><a href="./src/resources/beta/environments/work.ts">BetaSelfHostedWorkUpdateRequest</a></code>
- <code><a href="./src/resources/beta/environments/work.ts">BetaSessionWorkData</a></code>
- <code><a href="./src/resources/beta/environments/work.ts">BetaWorkLeaseState</a></code>
- <code><a href="./src/resources/beta/environments/work.ts">BetaHeartbeatPreconditionFailedError</a></code>

Methods:

- <code title="get /v1/environments/{environment_id}/work/{work_id}">client.beta.environments.work.<a href="./src/resources/beta/environments/work.ts">retrieve</a>(workID, { ...params }) -> BetaSelfHostedWork</code>
- <code title="post /v1/environments/{environment_id}/work/{work_id}">client.beta.environments.work.<a href="./src/resources/beta/environments/work.ts">update</a>(workID, { ...params }) -> BetaSelfHostedWork</code>
- <code title="get /v1/environments/{environment_id}/work">client.beta.environments.work.<a href="./src/resources/beta/environments/work.ts">list</a>(environmentID, { ...params }) -> BetaSelfHostedWorksPageCursor</code>
- <code title="post /v1/environments/{environment_id}/work/{work_id}/ack">client.beta.environments.work.<a href="./src/resources/beta/environments/work.ts">ack</a>(workID, { ...params }) -> BetaSelfHostedWork</code>
- <code title="post /v1/environments/{environment_id}/work/{work_id}/heartbeat">client.beta.environments.work.<a href="./src/resources/beta/environments/work.ts">heartbeat</a>(workID, { ...params }) -> BetaSelfHostedWorkHeartbeatResponse</code>
- <code title="get /v1/environments/{environment_id}/work/poll">client.beta.environments.work.<a href="./src/resources/beta/environments/work.ts">poll</a>(environmentID, { ...params }) -> BetaSelfHostedWork | null</code>
- <code title="get /v1/environments/{environment_id}/work/stats">client.beta.environments.work.<a href="./src/resources/beta/environments/work.ts">stats</a>(environmentID, { ...params }) -> BetaSelfHostedWorkQueueStats</code>
- <code title="post /v1/environments/{environment_id}/work/{work_id}/stop">client.beta.environments.work.<a href="./src/resources/beta/environments/work.ts">stop</a>(workID, { ...params }) -> BetaSelfHostedWork</code>
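
`poll` may return `null`, and the methods keyed by `workID` still need the `environment_id` path segment. A minimal sketch of one worker iteration (poll, ack, heartbeat while handling), assuming `environment_id` is passed in the params object, work items have a string `id`, `null` means no work is available, and a failed heartbeat should cancel the handler. `WorkLike` and `processOnce` are hypothetical names, and the default interval is arbitrary.

```typescript
// Hypothetical structural view of `client.beta.environments.work`.
// Assumption: the parent path segment is passed as `environment_id`.
interface WorkScope {
  environment_id: string;
}

interface WorkLike<W extends { id: string }> {
  poll(environmentID: string, params?: object): Promise<W | null>;
  ack(workID: string, params: WorkScope): Promise<W>;
  heartbeat(workID: string, params: WorkScope): Promise<unknown>;
}

// Hypothetical helper: returns false when the poll yields nothing,
// true after the handler has finished with one item.
async function processOnce<W extends { id: string }>(
  work: WorkLike<W>,
  environmentID: string,
  handle: (item: W, signal: AbortSignal) => Promise<void>,
  heartbeatMs = 10_000, // arbitrary value, not from the API reference
): Promise<boolean> {
  const item = await work.poll(environmentID);
  if (item === null) return false;

  const scope: WorkScope = { environment_id: environmentID };
  await work.ack(item.id, scope);

  // Assumption: any heartbeat failure means the handler should stop.
  const lease = new AbortController();
  const timer = setInterval(() => {
    work.heartbeat(item.id, scope).catch(() => lease.abort());
  }, heartbeatMs);

  try {
    await handle(item, lease.signal);
  } finally {
    clearInterval(timer); // stop heartbeats even if the handler throws
  }
  return true;
}
```

The sketch does not call `stop`; when to call it is left to the caller.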

## Sessions

Types:

- <code><a href="./src/resources/beta/sessions/sessions.ts">BetaManagedAgentsAdvisorParams</a></code>
- <code><a href="./src/resources/beta/sessions/sessions.ts">BetaManagedAgentsAgentMessagePreview</a></code>
- <code><a href="./src/resources/beta/sessions/sessions.ts">BetaManagedAgentsAgentParams</a></code>
- <code><a href="./src/resources/beta/sessions/sessions.ts">BetaManagedAgentsAgentThinkingPreview</a></code>
- <code><a href="./src/resources/beta/sessions/sessions.ts">BetaManagedAgentsAgentWithOverridesParams</a></code>
- <code><a href="./src/resources/beta/sessions/sessions.ts">BetaManagedAgentsBranchCheckout</a></code>
- <code><a href="./src/resources/beta/sessions/sessions.ts">BetaManagedAgentsBudgetLimit</a></code>
- <code><a href="./src/resources/beta/sessions/sessions.ts">BetaManagedAgentsCacheCreationUsage</a></code>
- <code><a href="./src/resources/beta/sessions/sessions.ts">BetaManagedAgentsCommitCheckout</a></code>
- <code><a href="./src/resources/beta/sessions/sessions.ts">BetaManagedAgentsDeletedSession</a></code>
- <code><a href="./src/resources/beta/sessions/sessions.ts">BetaManagedAgentsDeltaContent</a></code>
- <code><a href="./src/resources/beta/sessions/sessions.ts">BetaManagedAgentsDeltaEvent</a></code>
- <code><a href="./src/resources/beta/sessions/sessions.ts">BetaManagedAgentsDeltaType</a></code>
- <code><a href="./src/resources/beta/sessions/sessions.ts">BetaManagedAgentsFileResourceParams</a></code>
- <code><a href="./src/resources/beta/sessions/sessions.ts">BetaManagedAgentsGitHubRepositoryResourceParams</a></code>
- <code><a href="./src/resources/beta/sessions/sessions.ts">BetaManagedAgentsMemoryStoreResourceParam</a></code>
- <code><a href="./src/resources/beta/sessions/sessions.ts">BetaManagedAgentsMultiagent</a></code>
- <code><a href="./src/resources/beta/sessions/sessions.ts">BetaManagedAgentsMultiagentParams</a></code>
- <code><a href="./src/resources/beta/sessions/sessions.ts">BetaManagedAgentsMultiagentRosterEntryParams</a></code>
- <code><a href="./src/resources/beta/sessions/sessions.ts">BetaManagedAgentsOutcomeEvaluationResource</a></code>
- <code><a href="./src/resources/beta/sessions/sessions.ts">BetaManagedAgentsServerToolUsage</a></code>
- <code><a href="./src/resources/beta/sessions/sessions.ts">BetaManagedAgentsSession</a></code>
- <code><a href="./src/resources/beta/sessions/sessions.ts">BetaManagedAgentsSessionAgent</a></code>
- <code><a href="./src/resources/beta/sessions/sessions.ts">BetaManagedAgentsSessionAgentUpdate</a></code>
- <code><a href="./src/resources/beta/sessions/sessions.ts">BetaManagedAgentsSessionAsyncTools</a></code>
- <code><a href="./src/resources/beta/sessions/sessions.ts">BetaManagedAgentsSessionAsyncToolsDisabled</a></code>
- <code><a href="./src/resources/beta/sessions/sessions.ts">BetaManagedAgentsSessionAsyncToolsDisabledParams</a></code>
- <code><a href="./src/resources/beta/sessions/sessions.ts">BetaManagedAgentsSessionAsyncToolsEnabled</a></code>
- <code><a href="./src/resources/beta/sessions/sessions.ts">BetaManagedAgentsSessionAsyncToolsEnabledParams</a></code>
- <code><a href="./src/resources/beta/sessions/sessions.ts">BetaManagedAgentsSessionAsyncToolsParams</a></code>
- <code><a href="./src/resources/beta/sessions/sessions.ts">BetaManagedAgentsSessionMultiagent</a></code>
- <code><a href="./src/resources/beta/sessions/sessions.ts">BetaManagedAgentsSessionMultiagentCoordinator</a></code>
- <code><a href="./src/resources/beta/sessions/sessions.ts">BetaManagedAgentsSessionMultiagentSubagents</a></code>
- <code><a href="./src/resources/beta/sessions/sessions.ts">BetaManagedAgentsSessionMultiagentSubagentsEnabled</a></code>
- <code><a href="./src/resources/beta/sessions/sessions.ts">BetaManagedAgentsSessionMultiagentWorkflows</a></code>
- <code><a href="./src/resources/beta/sessions/sessions.ts">BetaManagedAgentsSessionMultiagentWorkflowsEnabled</a></code>
- <code><a href="./src/resources/beta/sessions/sessions.ts">BetaManagedAgentsSessionMultiagent20261001</a></code>
- <code><a href="./src/resources/beta/sessions/sessions.ts">BetaManagedAgentsSessionStats</a></code>
- <code><a href="./src/resources/beta/sessions/sessions.ts">BetaManagedAgentsSessionUpdatedEvent</a></code>
- <code><a href="./src/resources/beta/sessions/sessions.ts">BetaManagedAgentsSessionUsage</a></code>
- <code><a href="./src/resources/beta/sessions/sessions.ts">BetaManagedAgentsSessionUsageEvent</a></code>
- <code><a href="./src/resources/beta/sessions/sessions.ts">BetaManagedAgentsStartEvent</a></code>
- <code><a href="./src/resources/beta/sessions/sessions.ts">BetaManagedAgentsStartEventPreview</a></code>
- <code><a href="./src/resources/beta/sessions/sessions.ts">BetaManagedAgentsSystemContentBlock</a></code>
- <code><a href="./src/resources/beta/sessions/sessions.ts">BetaManagedAgentsSystemMessageEvent</a></code>
- <code><a href="./src/resources/beta/sessions/sessions.ts">BetaManagedAgentsUserToolResultEvent</a></code>

Methods:

- <code title="post /v1/sessions">client.beta.sessions.<a href="./src/resources/beta/sessions/sessions.ts">create</a>({ ...params }) -> BetaManagedAgentsSession</code>
- <code title="get /v1/sessions/{session_id}">client.beta.sessions.<a href="./src/resources/beta/sessions/sessions.ts">retrieve</a>(sessionID, { ...params }) -> BetaManagedAgentsSession</code>
- <code title="post /v1/sessions/{session_id}">client.beta.sessions.<a href="./src/resources/beta/sessions/sessions.ts">update</a>(sessionID, { ...params }) -> BetaManagedAgentsSession</code>
- <code title="get /v1/sessions">client.beta.sessions.<a href="./src/resources/beta/sessions/sessions.ts">list</a>({ ...params }) -> BetaManagedAgentsSessionsBidirectionalPageCursor</code>
- <code title="delete /v1/sessions/{session_id}">client.beta.sessions.<a href="./src/resources/beta/sessions/sessions.ts">delete</a>(sessionID, { ...params }) -> BetaManagedAgentsDeletedSession</code>
- <code title="post /v1/sessions/{session_id}/archive">client.beta.sessions.<a href="./src/resources/beta/sessions/sessions.ts">archive</a>(sessionID, { ...params }) -> BetaManagedAgentsSession</code>
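
A minimal sketch of scoping a session to a callback with `create` and `delete`, so cleanup runs on both success and failure. It assumes sessions have a string `id` and leaves the creation params generic; `SessionsLike` and `withSession` are hypothetical names.

```typescript
// Hypothetical structural view of `client.beta.sessions`.
// Assumption: sessions carry a string `id`; P is the create params type.
interface SessionsLike<P, S extends { id: string }> {
  create(params: P): Promise<S>;
  delete(sessionID: string, params?: object): Promise<unknown>;
}

// Hypothetical helper: creates a session, runs `use`, then deletes it.
async function withSession<P, S extends { id: string }, R>(
  sessions: SessionsLike<P, S>,
  params: P,
  use: (session: S) => Promise<R>,
): Promise<R> {
  const session = await sessions.create(params);
  try {
    return await use(session);
  } finally {
    // Runs whether `use` resolves or rejects.
    await sessions.delete(session.id);
  }
}
```

The same shape works with `archive` in place of `delete`, which returns a `BetaManagedAgentsSession` instead of a `BetaManagedAgentsDeletedSession`.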

### Events

Types:

- <code><a href="./src/resources/beta/sessions/events.ts">BetaManagedAgentsAgentAutoEvaluatedPermission</a></code>
- <code><a href="./src/resources/beta/sessions/events.ts">BetaManagedAgentsAgentAutoEvaluatedPermissionAllow</a></code>
- <code><a href="./src/resources/beta/sessions/events.ts">BetaManagedAgentsAgentAutoEvaluatedPermissionAsk</a></code>
- <code><a href="./src/resources/beta/sessions/events.ts">BetaManagedAgentsAgentAutoEvaluatedPermissionDeny</a></code>
- <code><a href="./src/resources/beta/sessions/events.ts">BetaManagedAgentsAgentCustomToolUseEvent</a></code>
- <code><a href="./src/resources/beta/sessions/events.ts">BetaManagedAgentsAgentEvaluatedPermission</a></code>
- <code><a href="./src/resources/beta/sessions/events.ts">BetaManagedAgentsAgentMCPToolResultEvent</a></code>
- <code><a href="./src/resources/beta/sessions/events.ts">BetaManagedAgentsAgentMCPToolUseEvent</a></code>
- <code><a href="./src/resources/beta/sessions/events.ts">BetaManagedAgentsAgentMessageEvent</a></code>
- <code><a href="./src/resources/beta/sessions/events.ts">BetaManagedAgentsAgentThinkingEvent</a></code>
- <code><a href="./src/resources/beta/sessions/events.ts">BetaManagedAgentsAgentThreadContextCompactedEvent</a></code>
- <code><a href="./src/resources/beta/sessions/events.ts">BetaManagedAgentsAgentThreadMessageReceivedEvent</a></code>
- <code><a href="./src/resources/beta/sessions/events.ts">BetaManagedAgentsAgentThreadMessageSentEvent</a></code>
- <code><a href="./src/resources/beta/sessions/events.ts">BetaManagedAgentsAgentToolEvaluation</a></code>
- <code><a href="./src/resources/beta/sessions/events.ts">BetaManagedAgentsAgentToolEvaluationAlwaysAllow</a></code>
- <code><a href="./src/resources/beta/sessions/events.ts">BetaManagedAgentsAgentToolEvaluationAlwaysAsk</a></code>
- <code><a href="./src/resources/beta/sessions/events.ts">BetaManagedAgentsAgentToolEvaluationAuto</a></code>
- <code><a href="./src/resources/beta/sessions/events.ts">BetaManagedAgentsAgentToolResultEvent</a></code>
- <code><a href="./src/resources/beta/sessions/events.ts">BetaManagedAgentsAgentToolUseEvent</a></code>
- <code><a href="./src/resources/beta/sessions/events.ts">BetaManagedAgentsBase64DocumentSource</a></code>
- <code><a href="./src/resources/beta/sessions/events.ts">BetaManagedAgentsBase64ImageSource</a></code>
- <code><a href="./src/resources/beta/sessions/events.ts">BetaManagedAgentsBillingErrorObject</a></code>
- <code><a href="./src/resources/beta/sessions/events.ts">BetaManagedAgentsCompactionLimitReachedErrorObject</a></code>
- <code><a href="./src/resources/beta/sessions/events.ts">BetaManagedAgentsCredentialHostUnreachableErrorObject</a></code>
- <code><a href="./src/resources/beta/sessions/events.ts">BetaManagedAgentsDocumentBlock</a></code>
- <code><a href="./src/resources/beta/sessions/events.ts">BetaManagedAgentsEventParams</a></code>
- <code><a href="./src/resources/beta/sessions/events.ts">BetaManagedAgentsFileDocumentSource</a></code>
- <code><a href="./src/resources/beta/sessions/events.ts">BetaManagedAgentsFileImageSource</a></code>
- <code><a href="./src/resources/beta/sessions/events.ts">BetaManagedAgentsFileNotFoundErrorObject</a></code>
- <code><a href="./src/resources/beta/sessions/events.ts">BetaManagedAgentsFileRubric</a></code>
- <code><a href="./src/resources/beta/sessions/events.ts">BetaManagedAgentsFileRubricParams</a></code>
- <code><a href="./src/resources/beta/sessions/events.ts">BetaManagedAgentsImageBlock</a></code>
- <code><a href="./src/resources/beta/sessions/events.ts">BetaManagedAgentsImageDimensionsTooLargeErrorObject</a></code>
- <code><a href="./src/resources/beta/sessions/events.ts">BetaManagedAgentsMaxWorkflowRunsWorkflowRunErrorObject</a></code>
- <code><a href="./src/resources/beta/sessions/events.ts">BetaManagedAgentsMCPAuthenticationFailedErrorObject</a></code>
- <code><a href="./src/resources/beta/sessions/events.ts">BetaManagedAgentsMCPConnectionFailedErrorObject</a></code>
- <code><a href="./src/resources/beta/sessions/events.ts">BetaManagedAgentsMediaDownloadFailedErrorObject</a></code>
- <code><a href="./src/resources/beta/sessions/events.ts">BetaManagedAgentsMediaProcessingFailedErrorObject</a></code>
- <code><a href="./src/resources/beta/sessions/events.ts">BetaManagedAgentsMediaRejectedErrorObject</a></code>
- <code><a href="./src/resources/beta/sessions/events.ts">BetaManagedAgentsModelOverloadedErrorObject</a></code>
- <code><a href="./src/resources/beta/sessions/events.ts">BetaManagedAgentsModelRateLimitedErrorObject</a></code>
- <code><a href="./src/resources/beta/sessions/events.ts">BetaManagedAgentsModelRequestFailedErrorObject</a></code>
- <code><a href="./src/resources/beta/sessions/events.ts">BetaManagedAgentsPlainTextDocumentSource</a></code>
- <code><a href="./src/resources/beta/sessions/events.ts">BetaManagedAgentsProgramWorkflowRunErrorObject</a></code>
- <code><a href="./src/resources/beta/sessions/events.ts">BetaManagedAgentsRedactedBlock</a></code>
- <code><a href="./src/resources/beta/sessions/events.ts">BetaManagedAgentsRepositoryAuthenticationErrorObject</a></code>
- <code><a href="./src/resources/beta/sessions/events.ts">BetaManagedAgentsRepositoryCheckoutErrorObject</a></code>
- <code><a href="./src/resources/beta/sessions/events.ts">BetaManagedAgentsRepositoryCloneErrorObject</a></code>
- <code><a href="./src/resources/beta/sessions/events.ts">BetaManagedAgentsRepositoryForbiddenErrorObject</a></code>
- <code><a href="./src/resources/beta/sessions/events.ts">BetaManagedAgentsRepositoryNotFoundErrorObject</a></code>
- <code><a href="./src/resources/beta/sessions/events.ts">BetaManagedAgentsRetryStatusExhausted</a></code>
- <code><a href="./src/resources/beta/sessions/events.ts">BetaManagedAgentsRetryStatusRetrying</a></code>
- <code><a href="./src/resources/beta/sessions/events.ts">BetaManagedAgentsRetryStatusTerminal</a></code>
- <code><a href="./src/resources/beta/sessions/events.ts">BetaManagedAgentsSearchResultBlock</a></code>
- <code><a href="./src/resources/beta/sessions/events.ts">BetaManagedAgentsSearchResultCitations</a></code>
- <code><a href="./src/resources/beta/sessions/events.ts">BetaManagedAgentsSearchResultContent</a></code>
- <code><a href="./src/resources/beta/sessions/events.ts">BetaManagedAgentsSendSessionEvents</a></code>
- <code><a href="./src/resources/beta/sessions/events.ts">BetaManagedAgentsSessionBudgetReached</a></code>
- <code><a href="./src/resources/beta/sessions/events.ts">BetaManagedAgentsSessionDeletedEvent</a></code>
- <code><a href="./src/resources/beta/sessions/events.ts">BetaManagedAgentsSessionEndTurn</a></code>
- <code><a href="./src/resources/beta/sessions/events.ts">BetaManagedAgentsSessionErrorEvent</a></code>
- <code><a href="./src/resources/beta/sessions/events.ts">BetaManagedAgentsSessionEvent</a></code>
- <code><a href="./src/resources/beta/sessions/events.ts">BetaManagedAgentsSessionEventType</a></code>
- <code><a href="./src/resources/beta/sessions/events.ts">BetaManagedAgentsSessionRefusal</a></code>
- <code><a href="./src/resources/beta/sessions/events.ts">BetaManagedAgentsSessionRefusalStopDetails</a></code>
- <code><a href="./src/resources/beta/sessions/events.ts">BetaManagedAgentsSessionRequiresAction</a></code>
- <code><a href="./src/resources/beta/sessions/events.ts">BetaManagedAgentsSessionRetriesExhausted</a></code>
- <code><a href="./src/resources/beta/sessions/events.ts">BetaManagedAgentsSessionStatusIdleEvent</a></code>
- <code><a href="./src/resources/beta/sessions/events.ts">BetaManagedAgentsSessionStatusRescheduledEvent</a></code>
- <code><a href="./src/resources/beta/sessions/events.ts">BetaManagedAgentsSessionStatusRunningEvent</a></code>
- <code><a href="./src/resources/beta/sessions/events.ts">BetaManagedAgentsSessionStatusTerminatedEvent</a></code>
- <code><a href="./src/resources/beta/sessions/events.ts">BetaManagedAgentsSessionThreadCreatedEvent</a></code>
- <code><a href="./src/resources/beta/sessions/events.ts">BetaManagedAgentsSessionThreadStatusIdleEvent</a></code>
- <code><a href="./src/resources/beta/sessions/events.ts">BetaManagedAgentsSessionThreadStatusRescheduledEvent</a></code>
- <code><a href="./src/resources/beta/sessions/events.ts">BetaManagedAgentsSessionThreadStatusRunningEvent</a></code>
- <code><a href="./src/resources/beta/sessions/events.ts">BetaManagedAgentsSessionThreadStatusTerminatedEvent</a></code>
- <code><a href="./src/resources/beta/sessions/events.ts">BetaManagedAgentsSessionUsageSnapshot</a></code>
- <code><a href="./src/resources/beta/sessions/events.ts">BetaManagedAgentsSpanModelRequestEndEvent</a></code>
- <code><a href="./src/resources/beta/sessions/events.ts">BetaManagedAgentsSpanModelRequestStartEvent</a></code>
- <code><a href="./src/resources/beta/sessions/events.ts">BetaManagedAgentsSpanModelUsage</a></code>
- <code><a href="./src/resources/beta/sessions/events.ts">BetaManagedAgentsSpanOutcomeEvaluationEndEvent</a></code>
- <code><a href="./src/resources/beta/sessions/events.ts">BetaManagedAgentsSpanOutcomeEvaluationOngoingEvent</a></code>
- <code><a href="./src/resources/beta/sessions/events.ts">BetaManagedAgentsSpanOutcomeEvaluationStartEvent</a></code>
- <code><a href="./src/resources/beta/sessions/events.ts">BetaManagedAgentsStreamSessionEvents</a></code>
- <code><a href="./src/resources/beta/sessions/events.ts">BetaManagedAgentsSystemMessageEventParams</a></code>
- <code><a href="./src/resources/beta/sessions/events.ts">BetaManagedAgentsTextBlock</a></code>
- <code><a href="./src/resources/beta/sessions/events.ts">BetaManagedAgentsTextRubric</a></code>
- <code><a href="./src/resources/beta/sessions/events.ts">BetaManagedAgentsTextRubricParams</a></code>
- <code><a href="./src/resources/beta/sessions/events.ts">BetaManagedAgentsThreadLimitWorkflowRunErrorObject</a></code>
- <code><a href="./src/resources/beta/sessions/events.ts">BetaManagedAgentsTimeoutWorkflowRunErrorObject</a></code>
- <code><a href="./src/resources/beta/sessions/events.ts">BetaManagedAgentsToolUseLimitReachedErrorObject</a></code>
- <code><a href="./src/resources/beta/sessions/events.ts">BetaManagedAgentsUnknownErrorObject</a></code>
- <code><a href="./src/resources/beta/sessions/events.ts">BetaManagedAgentsUnknownWorkflowRunErrorObject</a></code>
- <code><a href="./src/resources/beta/sessions/events.ts">BetaManagedAgentsURLDocumentSource</a></code>
- <code><a href="./src/resources/beta/sessions/events.ts">BetaManagedAgentsURLImageSource</a></code>
- <code><a href="./src/resources/beta/sessions/events.ts">BetaManagedAgentsUserCustomToolResultEvent</a></code>
- <code><a href="./src/resources/beta/sessions/events.ts">BetaManagedAgentsUserCustomToolResultEventParams</a></code>
- <code><a href="./src/resources/beta/sessions/events.ts">BetaManagedAgentsUserDefineOutcomeEvent</a></code>
- <code><a href="./src/resources/beta/sessions/events.ts">BetaManagedAgentsUserDefineOutcomeEventParams</a></code>
- <code><a href="./src/resources/beta/sessions/events.ts">BetaManagedAgentsUserInterruptEvent</a></code>
- <code><a href="./src/resources/beta/sessions/events.ts">BetaManagedAgentsUserInterruptEventParams</a></code>
- <code><a href="./src/resources/beta/sessions/events.ts">BetaManagedAgentsUserMessageEvent</a></code>
- <code><a href="./src/resources/beta/sessions/events.ts">BetaManagedAgentsUserMessageEventParams</a></code>
- <code><a href="./src/resources/beta/sessions/events.ts">BetaManagedAgentsUserToolConfirmationEvent</a></code>
- <code><a href="./src/resources/beta/sessions/events.ts">BetaManagedAgentsUserToolConfirmationEventParams</a></code>
- <code><a href="./src/resources/beta/sessions/events.ts">BetaManagedAgentsUserToolResultEventParams</a></code>
- <code><a href="./src/resources/beta/sessions/events.ts">BetaManagedAgentsWorkflowRunCreatedEvent</a></code>
- <code><a href="./src/resources/beta/sessions/events.ts">BetaManagedAgentsWorkflowRunErrorEvent</a></code>
- <code><a href="./src/resources/beta/sessions/events.ts">BetaManagedAgentsWorkflowRunErrorObject</a></code>
- <code><a href="./src/resources/beta/sessions/events.ts">BetaManagedAgentsWorkflowRunPhase</a></code>
- <code><a href="./src/resources/beta/sessions/events.ts">BetaManagedAgentsWorkflowRunPhaseEndedEvent</a></code>
- <code><a href="./src/resources/beta/sessions/events.ts">BetaManagedAgentsWorkflowRunPhaseStartedEvent</a></code>
- <code><a href="./src/resources/beta/sessions/events.ts">BetaManagedAgentsWorkflowRunResult</a></code>
- <code><a href="./src/resources/beta/sessions/events.ts">BetaManagedAgentsWorkflowRunResultCompleted</a></code>
- <code><a href="./src/resources/beta/sessions/events.ts">BetaManagedAgentsWorkflowRunResultErrorObject</a></code>
- <code><a href="./src/resources/beta/sessions/events.ts">BetaManagedAgentsWorkflowRunResultStopped</a></code>
- <code><a href="./src/resources/beta/sessions/events.ts">BetaManagedAgentsWorkflowRunStatusEndedEvent</a></code>
- <code><a href="./src/resources/beta/sessions/events.ts">BetaManagedAgentsWorkflowRunStatusIdleEvent</a></code>
- <code><a href="./src/resources/beta/sessions/events.ts">BetaManagedAgentsWorkflowRunStatusRunningEvent</a></code>
- <code><a href="./src/resources/beta/sessions/events.ts">BetaManagedAgentsUnknownError</a></code>
- <code><a href="./src/resources/beta/sessions/events.ts">BetaManagedAgentsModelOverloadedError</a></code>
- <code><a href="./src/resources/beta/sessions/events.ts">BetaManagedAgentsModelRateLimitedError</a></code>
- <code><a href="./src/resources/beta/sessions/events.ts">BetaManagedAgentsModelRequestFailedError</a></code>
- <code><a href="./src/resources/beta/sessions/events.ts">BetaManagedAgentsMCPConnectionFailedError</a></code>
- <code><a href="./src/resources/beta/sessions/events.ts">BetaManagedAgentsMCPAuthenticationFailedError</a></code>
- <code><a href="./src/resources/beta/sessions/events.ts">BetaManagedAgentsBillingError</a></code>
- <code><a href="./src/resources/beta/sessions/events.ts">BetaManagedAgentsToolUseLimitReachedError</a></code>
- <code><a href="./src/resources/beta/sessions/events.ts">BetaManagedAgentsCompactionLimitReachedError</a></code>
- <code><a href="./src/resources/beta/sessions/events.ts">BetaManagedAgentsCredentialHostUnreachableError</a></code>
- <code><a href="./src/resources/beta/sessions/events.ts">BetaManagedAgentsRepositoryAuthenticationError</a></code>
- <code><a href="./src/resources/beta/sessions/events.ts">BetaManagedAgentsRepositoryForbiddenError</a></code>
- <code><a href="./src/resources/beta/sessions/events.ts">BetaManagedAgentsRepositoryNotFoundError</a></code>
- <code><a href="./src/resources/beta/sessions/events.ts">BetaManagedAgentsRepositoryCheckoutError</a></code>
- <code><a href="./src/resources/beta/sessions/events.ts">BetaManagedAgentsRepositoryCloneError</a></code>
- <code><a href="./src/resources/beta/sessions/events.ts">BetaManagedAgentsWorkflowRunResultError</a></code>
- <code><a href="./src/resources/beta/sessions/events.ts">BetaManagedAgentsWorkflowRunError</a></code>
- <code><a href="./src/resources/beta/sessions/events.ts">BetaManagedAgentsTimeoutWorkflowRunError</a></code>
- <code><a href="./src/resources/beta/sessions/events.ts">BetaManagedAgentsProgramWorkflowRunError</a></code>
- <code><a href="./src/resources/beta/sessions/events.ts">BetaManagedAgentsUnknownWorkflowRunError</a></code>
- <code><a href="./src/resources/beta/sessions/events.ts">BetaManagedAgentsThreadLimitWorkflowRunError</a></code>
- <code><a href="./src/resources/beta/sessions/events.ts">BetaManagedAgentsMaxWorkflowRunsWorkflowRunError</a></code>

Methods:

- <code title="get /v1/sessions/{session_id}/events">client.beta.sessions.events.<a href="./src/resources/beta/sessions/events.ts">list</a>(sessionID, { ...params }) -> BetaManagedAgentsSessionEventsPageCursor</code>
- <code title="post /v1/sessions/{session_id}/events">client.beta.sessions.events.<a href="./src/resources/beta/sessions/events.ts">send</a>(sessionID, { ...params }) -> BetaManagedAgentsSendSessionEvents</code>
- <code title="get /v1/sessions/{session_id}/events/stream">client.beta.sessions.events.<a href="./src/resources/beta/sessions/events.ts">stream</a>(sessionID, { ...params }) -> BetaManagedAgentsStreamSessionEvents</code>
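
A minimal sketch of combining `list` and `stream` to replay a session's history and then follow it live. `SessionEventsLike` is a hypothetical stand-in for `client.beta.sessions.events`. The `id` field and the async-iterable return values are assumptions; check `events.ts` for the real shapes.

```typescript
// Hypothetical minimal shapes; the real types live in sessions/events.ts.
interface SessionEventLike {
  id: string; // assumed field
}

interface SessionEventsLike {
  // Assumed: the page cursor can be iterated across all pages.
  list(sessionID: string): AsyncIterable<SessionEventLike>;
  // Assumed: the stream resolves to an async iterable of events.
  stream(sessionID: string): Promise<AsyncIterable<SessionEventLike>>;
}

// Hypothetical helper: yields past events, then live events not already seen.
async function* replayThenFollow(
  events: SessionEventsLike,
  sessionID: string,
): AsyncGenerator<SessionEventLike> {
  // Open the stream before listing to narrow the window for missed events.
  const live = await events.stream(sessionID);
  const seen = new Set<string>();
  for await (const past of events.list(sessionID)) {
    seen.add(past.id);
    yield past;
  }
  for await (const next of live) {
    if (seen.has(next.id)) continue; // already delivered
    seen.add(next.id);
    yield next;
  }
}
```

Deduplicating by ID covers events that show up in both the listing and the stream.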

### Resources

Types:

- <code><a href="./src/resources/beta/sessions/resources.ts">BetaManagedAgentsDeleteSessionResource</a></code>
- <code><a href="./src/resources/beta/sessions/resources.ts">BetaManagedAgentsFileResource</a></code>
- <code><a href="./src/resources/beta/sessions/resources.ts">BetaManagedAgentsGitHubRepositoryResource</a></code>
- <code><a href="./src/resources/beta/sessions/resources.ts">BetaManagedAgentsMemoryStoreResource</a></code>
- <code><a href="./src/resources/beta/sessions/resources.ts">BetaManagedAgentsSessionResource</a></code>
- <code><a href="./src/resources/beta/sessions/resources.ts">ResourceRetrieveResponse</a></code>
- <code><a href="./src/resources/beta/sessions/resources.ts">ResourceUpdateResponse</a></code>

Methods:

- <code title="get /v1/sessions/{session_id}/resources/{resource_id}">client.beta.sessions.resources.<a href="./src/resources/beta/sessions/resources.ts">retrieve</a>(resourceID, { ...params }) -> ResourceRetrieveResponse</code>
- <code title="post /v1/sessions/{session_id}/resources/{resource_id}">client.beta.sessions.resources.<a href="./src/resources/beta/sessions/resources.ts">update</a>(resourceID, { ...params }) -> ResourceUpdateResponse</code>
- <code title="get /v1/sessions/{session_id}/resources">client.beta.sessions.resources.<a href="./src/resources/beta/sessions/resources.ts">list</a>(sessionID, { ...params }) -> BetaManagedAgentsSessionResourcesPageCursor</code>
- <code title="delete /v1/sessions/{session_id}/resources/{resource_id}">client.beta.sessions.resources.<a href="./src/resources/beta/sessions/resources.ts">delete</a>(resourceID, { ...params }) -> BetaManagedAgentsDeleteSessionResource</code>
- <code title="post /v1/sessions/{session_id}/resources">client.beta.sessions.resources.<a href="./src/resources/beta/sessions/resources.ts">add</a>(sessionID, { ...params }) -> BetaManagedAgentsFileResource</code>
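
`retrieve`, `update`, and `delete` take only `resourceID` positionally, although their paths also contain `{session_id}`. The sketch below assumes the parent ID travels in the params object as `session_id`. `SessionResourcesLike` is a hypothetical stand-in for `client.beta.sessions.resources`, and the `id` and `type` fields are assumptions.

```typescript
// Hypothetical minimal shapes; the real types live in sessions/resources.ts.
interface SessionResourceLike {
  id?: string; // assumed field, possibly absent on some variants
  type: string; // assumed discriminator
}

interface SessionResourcesLike {
  list(sessionID: string): AsyncIterable<SessionResourceLike>;
  // Assumed: the parent ID is passed as `session_id`.
  delete(resourceID: string, params: { session_id: string }): Promise<unknown>;
}

// Hypothetical helper: deletes resources of one type and returns their IDs.
async function removeResourcesOfType(
  resources: SessionResourcesLike,
  sessionID: string,
  type: string,
): Promise<string[]> {
  // Collect first so deletions do not happen while paginating.
  const ids: string[] = [];
  for await (const resource of resources.list(sessionID)) {
    if (resource.type === type && resource.id !== undefined) ids.push(resource.id);
  }
  for (const id of ids) {
    await resources.delete(id, { session_id: sessionID });
  }
  return ids;
}
```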

### Threads

Types:

- <code><a href="./src/resources/beta/sessions/threads/threads.ts">BetaManagedAgentsInlineAgent</a></code>
- <code><a href="./src/resources/beta/sessions/threads/threads.ts">BetaManagedAgentsSessionThread</a></code>
- <code><a href="./src/resources/beta/sessions/threads/threads.ts">BetaManagedAgentsSessionThreadStats</a></code>
- <code><a href="./src/resources/beta/sessions/threads/threads.ts">BetaManagedAgentsSessionThreadStatus</a></code>
- <code><a href="./src/resources/beta/sessions/threads/threads.ts">BetaManagedAgentsSessionThreadUsage</a></code>
- <code><a href="./src/resources/beta/sessions/threads/threads.ts">BetaManagedAgentsStreamSessionThreadEvents</a></code>

Methods:

- <code title="get /v1/sessions/{session_id}/threads/{thread_id}">client.beta.sessions.threads.<a href="./src/resources/beta/sessions/threads/threads.ts">retrieve</a>(threadID, { ...params }) -> BetaManagedAgentsSessionThread</code>
- <code title="get /v1/sessions/{session_id}/threads">client.beta.sessions.threads.<a href="./src/resources/beta/sessions/threads/threads.ts">list</a>(sessionID, { ...params }) -> BetaManagedAgentsSessionThreadsPageCursor</code>
- <code title="post /v1/sessions/{session_id}/threads/{thread_id}/archive">client.beta.sessions.threads.<a href="./src/resources/beta/sessions/threads/threads.ts">archive</a>(threadID, { ...params }) -> BetaManagedAgentsSessionThread</code>
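
One way to pair `list` with `archive`, sketched against a hypothetical `SessionThreadsLike` stand-in for `client.beta.sessions.threads`. The `id` and `status` fields and the `session_id` param name are assumptions; valid status values are defined by `BetaManagedAgentsSessionThreadStatus`, so the caller supplies one.

```typescript
// Hypothetical minimal shapes; the real types live in threads/threads.ts.
interface SessionThreadLike {
  id: string; // assumed field
  status: string; // assumed field
}

interface SessionThreadsLike {
  list(sessionID: string): AsyncIterable<SessionThreadLike>;
  // Assumed: the parent ID is passed as `session_id`.
  archive(threadID: string, params: { session_id: string }): Promise<SessionThreadLike>;
}

// Hypothetical helper: archives every thread whose status matches.
async function archiveThreadsWithStatus(
  threads: SessionThreadsLike,
  sessionID: string,
  status: string,
): Promise<SessionThreadLike[]> {
  const matching: SessionThreadLike[] = [];
  for await (const thread of threads.list(sessionID)) {
    if (thread.status === status) matching.push(thread);
  }
  const archived: SessionThreadLike[] = [];
  for (const thread of matching) {
    // `archive` returns the thread, so keep the returned copy.
    archived.push(await threads.archive(thread.id, { session_id: sessionID }));
  }
  return archived;
}
```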

#### Events

Methods:

- <code title="get /v1/sessions/{session_id}/threads/{thread_id}/events">client.beta.sessions.threads.events.<a href="./src/resources/beta/sessions/threads/events.ts">list</a>(threadID, { ...params }) -> BetaManagedAgentsSessionEventsPageCursor</code>
- <code title="get /v1/sessions/{session_id}/threads/{thread_id}/stream">client.beta.sessions.threads.events.<a href="./src/resources/beta/sessions/threads/events.ts">stream</a>(threadID, { ...params }) -> BetaManagedAgentsStreamSessionThreadEvents</code>
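
A sketch of reading a thread's `stream` until an event of interest arrives. `ThreadEventsLike` is a hypothetical stand-in for `client.beta.sessions.threads.events`; the `type` field, the `session_id` param name, and the async-iterable stream are assumptions.

```typescript
// Hypothetical minimal shapes; the real types live in threads/events.ts.
interface ThreadEventLike {
  type: string; // assumed discriminator
}

interface ThreadEventsLike {
  // Assumed: `session_id` param and an async-iterable result.
  stream(
    threadID: string,
    params: { session_id: string },
  ): Promise<AsyncIterable<ThreadEventLike>>;
}

// Hypothetical helper: resolves with the first matching event,
// or undefined if the stream ends without one.
async function waitForThreadEvent(
  events: ThreadEventsLike,
  sessionID: string,
  threadID: string,
  matches: (candidate: ThreadEventLike) => boolean,
): Promise<ThreadEventLike | undefined> {
  const stream = await events.stream(threadID, { session_id: sessionID });
  for await (const candidate of stream) {
    // Returning from `for await` calls the iterator's `return` method.
    if (matches(candidate)) return candidate;
  }
  return undefined;
}
```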

## Deployments

Types:

- <code><a href="./src/resources/beta/deployments.ts">BetaManagedAgentsAgentArchivedDeploymentPausedReasonErrorObject</a></code>
- <code><a href="./src/resources/beta/deployments.ts">BetaManagedAgentsCronSchedule</a></code>
- <code><a href="./src/resources/beta/deployments.ts">BetaManagedAgentsCronScheduleParams</a></code>
- <code><a href="./src/resources/beta/deployments.ts">BetaManagedAgentsDeployment</a></code>
- <code><a href="./src/resources/beta/deployments.ts">BetaManagedAgentsDeploymentInitialEvent</a></code>
- <code><a href="./src/resources/beta/deployments.ts">BetaManagedAgentsDeploymentInitialEventParams</a></code>
- <code><a href="./src/resources/beta/deployments.ts">BetaManagedAgentsDeploymentPausedReason</a></code>
- <code><a href="./src/resources/beta/deployments.ts">BetaManagedAgentsDeploymentPausedReasonErrorObject</a></code>
- <code><a href="./src/resources/beta/deployments.ts">BetaManagedAgentsDeploymentStatus</a></code>
- <code><a href="./src/resources/beta/deployments.ts">BetaManagedAgentsDeploymentSystemMessageEvent</a></code>
- <code><a href="./src/resources/beta/deployments.ts">BetaManagedAgentsDeploymentUserDefineOutcomeEvent</a></code>
- <code><a href="./src/resources/beta/deployments.ts">BetaManagedAgentsDeploymentUserMessageEvent</a></code>
- <code><a href="./src/resources/beta/deployments.ts">BetaManagedAgentsEnvironmentArchivedDeploymentPausedReasonErrorObject</a></code>
- <code><a href="./src/resources/beta/deployments.ts">BetaManagedAgentsEnvironmentNotFoundDeploymentPausedReasonErrorObject</a></code>
- <code><a href="./src/resources/beta/deployments.ts">BetaManagedAgentsErrorDeploymentPausedReason</a></code>
- <code><a href="./src/resources/beta/deployments.ts">BetaManagedAgentsFileNotFoundDeploymentPausedReasonErrorObject</a></code>
- <code><a href="./src/resources/beta/deployments.ts">BetaManagedAgentsFileResourceConfig</a></code>
- <code><a href="./src/resources/beta/deployments.ts">BetaManagedAgentsGitHubRepositoryResourceConfig</a></code>
- <code><a href="./src/resources/beta/deployments.ts">BetaManagedAgentsManualDeploymentPausedReason</a></code>
- <code><a href="./src/resources/beta/deployments.ts">BetaManagedAgentsMCPEgressBlockedDeploymentPausedReasonErrorObject</a></code>
- <code><a href="./src/resources/beta/deployments.ts">BetaManagedAgentsMemoryStoreArchivedDeploymentPausedReasonErrorObject</a></code>
- <code><a href="./src/resources/beta/deployments.ts">BetaManagedAgentsMemoryStoreResourceConfig</a></code>
- <code><a href="./src/resources/beta/deployments.ts">BetaManagedAgentsOrganizationDisabledDeploymentPausedReasonErrorObject</a></code>
- <code><a href="./src/resources/beta/deployments.ts">BetaManagedAgentsSchedule</a></code>
- <code><a href="./src/resources/beta/deployments.ts">BetaManagedAgentsScheduleParams</a></code>
- <code><a href="./src/resources/beta/deployments.ts">BetaManagedAgentsSelfHostedResourcesUnsupportedDeploymentPausedReasonErrorObject</a></code>
- <code><a href="./src/resources/beta/deployments.ts">BetaManagedAgentsSessionResourceConfig</a></code>
- <code><a href="./src/resources/beta/deployments.ts">BetaManagedAgentsSessionResourceNotFoundDeploymentPausedReasonErrorObject</a></code>
- <code><a href="./src/resources/beta/deployments.ts">BetaManagedAgentsSkillNotFoundDeploymentPausedReasonErrorObject</a></code>
- <code><a href="./src/resources/beta/deployments.ts">BetaManagedAgentsUnknownDeploymentPausedReasonErrorObject</a></code>
- <code><a href="./src/resources/beta/deployments.ts">BetaManagedAgentsVaultArchivedDeploymentPausedReasonErrorObject</a></code>
- <code><a href="./src/resources/beta/deployments.ts">BetaManagedAgentsVaultNotFoundDeploymentPausedReasonErrorObject</a></code>
- <code><a href="./src/resources/beta/deployments.ts">BetaManagedAgentsWorkspaceArchivedDeploymentPausedReasonErrorObject</a></code>
- <code><a href="./src/resources/beta/deployments.ts">BetaManagedAgentsEnvironmentArchivedDeploymentPausedReasonError</a></code>
- <code><a href="./src/resources/beta/deployments.ts">BetaManagedAgentsAgentArchivedDeploymentPausedReasonError</a></code>
- <code><a href="./src/resources/beta/deployments.ts">BetaManagedAgentsEnvironmentNotFoundDeploymentPausedReasonError</a></code>
- <code><a href="./src/resources/beta/deployments.ts">BetaManagedAgentsSelfHostedResourcesUnsupportedDeploymentPausedReasonError</a></code>
- <code><a href="./src/resources/beta/deployments.ts">BetaManagedAgentsMCPEgressBlockedDeploymentPausedReasonError</a></code>
- <code><a href="./src/resources/beta/deployments.ts">BetaManagedAgentsVaultNotFoundDeploymentPausedReasonError</a></code>
- <code><a href="./src/resources/beta/deployments.ts">BetaManagedAgentsFileNotFoundDeploymentPausedReasonError</a></code>
- <code><a href="./src/resources/beta/deployments.ts">BetaManagedAgentsSessionResourceNotFoundDeploymentPausedReasonError</a></code>
- <code><a href="./src/resources/beta/deployments.ts">BetaManagedAgentsWorkspaceArchivedDeploymentPausedReasonError</a></code>
- <code><a href="./src/resources/beta/deployments.ts">BetaManagedAgentsOrganizationDisabledDeploymentPausedReasonError</a></code>
- <code><a href="./src/resources/beta/deployments.ts">BetaManagedAgentsMemoryStoreArchivedDeploymentPausedReasonError</a></code>
- <code><a href="./src/resources/beta/deployments.ts">BetaManagedAgentsSkillNotFoundDeploymentPausedReasonError</a></code>
- <code><a href="./src/resources/beta/deployments.ts">BetaManagedAgentsVaultArchivedDeploymentPausedReasonError</a></code>
- <code><a href="./src/resources/beta/deployments.ts">BetaManagedAgentsUnknownDeploymentPausedReasonError</a></code>
- <code><a href="./src/resources/beta/deployments.ts">BetaManagedAgentsDeploymentPausedReasonError</a></code>

Methods:

- <code title="post /v1/deployments">client.beta.deployments.<a href="./src/resources/beta/deployments.ts">create</a>({ ...params }) -> BetaManagedAgentsDeployment</code>
- <code title="get /v1/deployments/{deployment_id}">client.beta.deployments.<a href="./src/resources/beta/deployments.ts">retrieve</a>(deploymentID, { ...params }) -> BetaManagedAgentsDeployment</code>
- <code title="post /v1/deployments/{deployment_id}">client.beta.deployments.<a href="./src/resources/beta/deployments.ts">update</a>(deploymentID, { ...params }) -> BetaManagedAgentsDeployment</code>
- <code title="get /v1/deployments">client.beta.deployments.<a href="./src/resources/beta/deployments.ts">list</a>({ ...params }) -> BetaManagedAgentsDeploymentsPageCursor</code>
- <code title="post /v1/deployments/{deployment_id}/archive">client.beta.deployments.<a href="./src/resources/beta/deployments.ts">archive</a>(deploymentID, { ...params }) -> BetaManagedAgentsDeployment</code>
- <code title="post /v1/deployments/{deployment_id}/pause">client.beta.deployments.<a href="./src/resources/beta/deployments.ts">pause</a>(deploymentID, { ...params }) -> BetaManagedAgentsDeployment</code>
- <code title="post /v1/deployments/{deployment_id}/run">client.beta.deployments.<a href="./src/resources/beta/deployments.ts">run</a>(deploymentID, { ...params }) -> BetaManagedAgentsDeploymentRun</code>
- <code title="post /v1/deployments/{deployment_id}/unpause">client.beta.deployments.<a href="./src/resources/beta/deployments.ts">unpause</a>(deploymentID, { ...params }) -> BetaManagedAgentsDeployment</code>
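
`pause` and `unpause` form a natural pair. The sketch below wraps arbitrary work between them, using a hypothetical `DeploymentsLike` stand-in for `client.beta.deployments` and assuming both calls accept omitted params.

```typescript
// Hypothetical minimal shape; the real class lives in deployments.ts.
interface DeploymentsLike {
  // Assumed: the params object is optional for these calls.
  pause(deploymentID: string): Promise<unknown>;
  unpause(deploymentID: string): Promise<unknown>;
}

// Hypothetical helper: pauses, runs `work`, then unpauses even if `work` throws.
async function withPausedDeployment<T>(
  deployments: DeploymentsLike,
  deploymentID: string,
  work: () => Promise<T>,
): Promise<T> {
  await deployments.pause(deploymentID);
  try {
    return await work();
  } finally {
    await deployments.unpause(deploymentID);
  }
}
```

The helper unpauses unconditionally, so a caller that may start from an already paused deployment should check its state with `retrieve` first.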

## DeploymentRuns

Types:

- <code><a href="./src/resources/beta/deployment-runs.ts">BetaManagedAgentsAgentArchivedRunErrorObject</a></code>
- <code><a href="./src/resources/beta/deployment-runs.ts">BetaManagedAgentsDeploymentRun</a></code>
- <code><a href="./src/resources/beta/deployment-runs.ts">BetaManagedAgentsEnvironmentArchivedRunErrorObject</a></code>
- <code><a href="./src/resources/beta/deployment-runs.ts">BetaManagedAgentsEnvironmentNotFoundRunErrorObject</a></code>
- <code><a href="./src/resources/beta/deployment-runs.ts">BetaManagedAgentsFileNotFoundRunErrorObject</a></code>
- <code><a href="./src/resources/beta/deployment-runs.ts">BetaManagedAgentsManualTriggerContext</a></code>
- <code><a href="./src/resources/beta/deployment-runs.ts">BetaManagedAgentsMCPEgressBlockedRunErrorObject</a></code>
- <code><a href="./src/resources/beta/deployment-runs.ts">BetaManagedAgentsMemoryStoreArchivedRunErrorObject</a></code>
- <code><a href="./src/resources/beta/deployment-runs.ts">BetaManagedAgentsOrganizationDisabledRunErrorObject</a></code>
- <code><a href="./src/resources/beta/deployment-runs.ts">BetaManagedAgentsScheduleTriggerContext</a></code>
- <code><a href="./src/resources/beta/deployment-runs.ts">BetaManagedAgentsSelfHostedResourcesUnsupportedRunErrorObject</a></code>
- <code><a href="./src/resources/beta/deployment-runs.ts">BetaManagedAgentsSessionCreationRejectedRunErrorObject</a></code>
- <code><a href="./src/resources/beta/deployment-runs.ts">BetaManagedAgentsSessionRateLimitedRunErrorObject</a></code>
- <code><a href="./src/resources/beta/deployment-runs.ts">BetaManagedAgentsSessionResourceNotFoundRunErrorObject</a></code>
- <code><a href="./src/resources/beta/deployment-runs.ts">BetaManagedAgentsSkillNotFoundRunErrorObject</a></code>
- <code><a href="./src/resources/beta/deployment-runs.ts">BetaManagedAgentsTriggerContext</a></code>
- <code><a href="./src/resources/beta/deployment-runs.ts">BetaManagedAgentsTriggerType</a></code>
- <code><a href="./src/resources/beta/deployment-runs.ts">BetaManagedAgentsUnknownRunErrorObject</a></code>
- <code><a href="./src/resources/beta/deployment-runs.ts">BetaManagedAgentsVaultArchivedRunErrorObject</a></code>
- <code><a href="./src/resources/beta/deployment-runs.ts">BetaManagedAgentsVaultNotFoundRunErrorObject</a></code>
- <code><a href="./src/resources/beta/deployment-runs.ts">BetaManagedAgentsWorkspaceArchivedRunErrorObject</a></code>
- <code><a href="./src/resources/beta/deployment-runs.ts">BetaManagedAgentsEnvironmentArchivedRunError</a></code>
- <code><a href="./src/resources/beta/deployment-runs.ts">BetaManagedAgentsAgentArchivedRunError</a></code>
- <code><a href="./src/resources/beta/deployment-runs.ts">BetaManagedAgentsEnvironmentNotFoundRunError</a></code>
- <code><a href="./src/resources/beta/deployment-runs.ts">BetaManagedAgentsVaultNotFoundRunError</a></code>
- <code><a href="./src/resources/beta/deployment-runs.ts">BetaManagedAgentsVaultArchivedRunError</a></code>
- <code><a href="./src/resources/beta/deployment-runs.ts">BetaManagedAgentsFileNotFoundRunError</a></code>
- <code><a href="./src/resources/beta/deployment-runs.ts">BetaManagedAgentsMemoryStoreArchivedRunError</a></code>
- <code><a href="./src/resources/beta/deployment-runs.ts">BetaManagedAgentsSkillNotFoundRunError</a></code>
- <code><a href="./src/resources/beta/deployment-runs.ts">BetaManagedAgentsSessionResourceNotFoundRunError</a></code>
- <code><a href="./src/resources/beta/deployment-runs.ts">BetaManagedAgentsWorkspaceArchivedRunError</a></code>
- <code><a href="./src/resources/beta/deployment-runs.ts">BetaManagedAgentsOrganizationDisabledRunError</a></code>
- <code><a href="./src/resources/beta/deployment-runs.ts">BetaManagedAgentsSessionRateLimitedRunError</a></code>
- <code><a href="./src/resources/beta/deployment-runs.ts">BetaManagedAgentsSessionCreationRejectedRunError</a></code>
- <code><a href="./src/resources/beta/deployment-runs.ts">BetaManagedAgentsUnknownRunError</a></code>
- <code><a href="./src/resources/beta/deployment-runs.ts">BetaManagedAgentsSelfHostedResourcesUnsupportedRunError</a></code>
- <code><a href="./src/resources/beta/deployment-runs.ts">BetaManagedAgentsMCPEgressBlockedRunError</a></code>

Methods:

- <code title="get /v1/deployment_runs/{deployment_run_id}">client.beta.deploymentRuns.<a href="./src/resources/beta/deployment-runs.ts">retrieve</a>(deploymentRunID, { ...params }) -> BetaManagedAgentsDeploymentRun</code>
- <code title="get /v1/deployment_runs">client.beta.deploymentRuns.<a href="./src/resources/beta/deployment-runs.ts">list</a>({ ...params }) -> BetaManagedAgentsDeploymentRunsPageCursor</code>
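
Given the number of run error types, a tally over `list` can show which failures dominate. This sketch uses a hypothetical `DeploymentRunsLike` stand-in for `client.beta.deploymentRuns` and assumes each run has a nullable `error` object with a `type` discriminator.

```typescript
// Hypothetical minimal shapes; the real types live in deployment-runs.ts.
interface DeploymentRunLike {
  error?: { type: string } | null; // assumed field and discriminator
}

interface DeploymentRunsLike {
  list(): AsyncIterable<DeploymentRunLike>; // assumed: params are optional
}

// Hypothetical helper: counts runs per error type, ignoring runs without an error.
async function tallyRunErrors(runs: DeploymentRunsLike): Promise<Map<string, number>> {
  const counts = new Map<string, number>();
  for await (const run of runs.list()) {
    if (!run.error) continue;
    counts.set(run.error.type, (counts.get(run.error.type) ?? 0) + 1);
  }
  return counts;
}
```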

## Vaults

Types:

- <code><a href="./src/resources/beta/vaults/vaults.ts">BetaManagedAgentsDeletedVault</a></code>
- <code><a href="./src/resources/beta/vaults/vaults.ts">BetaManagedAgentsVault</a></code>

Methods:

- <code title="post /v1/vaults">client.beta.vaults.<a href="./src/resources/beta/vaults/vaults.ts">create</a>({ ...params }) -> BetaManagedAgentsVault</code>
- <code title="get /v1/vaults/{vault_id}">client.beta.vaults.<a href="./src/resources/beta/vaults/vaults.ts">retrieve</a>(vaultID, { ...params }) -> BetaManagedAgentsVault</code>
- <code title="post /v1/vaults/{vault_id}">client.beta.vaults.<a href="./src/resources/beta/vaults/vaults.ts">update</a>(vaultID, { ...params }) -> BetaManagedAgentsVault</code>
- <code title="get /v1/vaults">client.beta.vaults.<a href="./src/resources/beta/vaults/vaults.ts">list</a>({ ...params }) -> BetaManagedAgentsVaultsPageCursor</code>
- <code title="delete /v1/vaults/{vault_id}">client.beta.vaults.<a href="./src/resources/beta/vaults/vaults.ts">delete</a>(vaultID, { ...params }) -> BetaManagedAgentsDeletedVault</code>
- <code title="post /v1/vaults/{vault_id}/archive">client.beta.vaults.<a href="./src/resources/beta/vaults/vaults.ts">archive</a>(vaultID, { ...params }) -> BetaManagedAgentsVault</code>
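
`archive` returns the vault while `delete` returns a deletion record. A small sketch that makes the choice explicit at the call site, using a hypothetical `VaultsLike` stand-in for `client.beta.vaults` and assuming both responses carry an `id`.

```typescript
// Hypothetical minimal shape; the real class lives in vaults/vaults.ts.
interface VaultsLike {
  archive(vaultID: string): Promise<{ id: string }>; // assumed `id` field
  delete(vaultID: string): Promise<{ id: string }>; // assumed `id` field
}

// Hypothetical helper: archives by default and deletes only when asked to.
async function retireVault(
  vaults: VaultsLike,
  vaultID: string,
  mode: 'archive' | 'delete' = 'archive',
): Promise<string> {
  const result =
    mode === 'delete' ? await vaults.delete(vaultID) : await vaults.archive(vaultID);
  return result.id;
}
```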

### Credentials

Types:

- <code><a href="./src/resources/beta/vaults/credentials.ts">BetaManagedAgentsCredential</a></code>
- <code><a href="./src/resources/beta/vaults/credentials.ts">BetaManagedAgentsCredentialNetworkingParams</a></code>
- <code><a href="./src/resources/beta/vaults/credentials.ts">BetaManagedAgentsCredentialValidation</a></code>
- <code><a href="./src/resources/beta/vaults/credentials.ts">BetaManagedAgentsCredentialValidationStatus</a></code>
- <code><a href="./src/resources/beta/vaults/credentials.ts">BetaManagedAgentsDeletedCredential</a></code>
- <code><a href="./src/resources/beta/vaults/credentials.ts">BetaManagedAgentsEnvironmentVariableAuthResponse</a></code>
- <code><a href="./src/resources/beta/vaults/credentials.ts">BetaManagedAgentsEnvironmentVariableCreateParams</a></code>
- <code><a href="./src/resources/beta/vaults/credentials.ts">BetaManagedAgentsEnvironmentVariableUpdateParams</a></code>
- <code><a href="./src/resources/beta/vaults/credentials.ts">BetaManagedAgentsInjectionLocationParams</a></code>
- <code><a href="./src/resources/beta/vaults/credentials.ts">BetaManagedAgentsInjectionLocationResponse</a></code>
- <code><a href="./src/resources/beta/vaults/credentials.ts">BetaManagedAgentsInjectionLocationUpdateParams</a></code>
- <code><a href="./src/resources/beta/vaults/credentials.ts">BetaManagedAgentsLimitedCredentialNetworkingParams</a></code>
- <code><a href="./src/resources/beta/vaults/credentials.ts">BetaManagedAgentsLimitedCredentialNetworkingResponse</a></code>
- <code><a href="./src/resources/beta/vaults/credentials.ts">BetaManagedAgentsMCPOAuthAuthResponse</a></code>
- <code><a href="./src/resources/beta/vaults/credentials.ts">BetaManagedAgentsMCPOAuthCreateParams</a></code>
- <code><a href="./src/resources/beta/vaults/credentials.ts">BetaManagedAgentsMCPOAuthRefreshParams</a></code>
- <code><a href="./src/resources/beta/vaults/credentials.ts">BetaManagedAgentsMCPOAuthRefreshResponse</a></code>
- <code><a href="./src/resources/beta/vaults/credentials.ts">BetaManagedAgentsMCPOAuthRefreshUpdateParams</a></code>
- <code><a href="./src/resources/beta/vaults/credentials.ts">BetaManagedAgentsMCPOAuthUpdateParams</a></code>
- <code><a href="./src/resources/beta/vaults/credentials.ts">BetaManagedAgentsMCPProbe</a></code>
- <code><a href="./src/resources/beta/vaults/credentials.ts">BetaManagedAgentsRefreshHTTPResponse</a></code>
- <code><a href="./src/resources/beta/vaults/credentials.ts">BetaManagedAgentsRefreshObject</a></code>
- <code><a href="./src/resources/beta/vaults/credentials.ts">BetaManagedAgentsStaticBearerAuthResponse</a></code>
- <code><a href="./src/resources/beta/vaults/credentials.ts">BetaManagedAgentsStaticBearerCreateParams</a></code>
- <code><a href="./src/resources/beta/vaults/credentials.ts">BetaManagedAgentsStaticBearerUpdateParams</a></code>
- <code><a href="./src/resources/beta/vaults/credentials.ts">BetaManagedAgentsTokenEndpointAuthBasicParam</a></code>
- <code><a href="./src/resources/beta/vaults/credentials.ts">BetaManagedAgentsTokenEndpointAuthBasicResponse</a></code>
- <code><a href="./src/resources/beta/vaults/credentials.ts">BetaManagedAgentsTokenEndpointAuthBasicUpdateParam</a></code>
- <code><a href="./src/resources/beta/vaults/credentials.ts">BetaManagedAgentsTokenEndpointAuthNoneParam</a></code>
- <code><a href="./src/resources/beta/vaults/credentials.ts">BetaManagedAgentsTokenEndpointAuthNoneResponse</a></code>
- <code><a href="./src/resources/beta/vaults/credentials.ts">BetaManagedAgentsTokenEndpointAuthPostParam</a></code>
- <code><a href="./src/resources/beta/vaults/credentials.ts">BetaManagedAgentsTokenEndpointAuthPostResponse</a></code>
- <code><a href="./src/resources/beta/vaults/credentials.ts">BetaManagedAgentsTokenEndpointAuthPostUpdateParam</a></code>
- <code><a href="./src/resources/beta/vaults/credentials.ts">BetaManagedAgentsUnrestrictedCredentialNetworkingParams</a></code>
- <code><a href="./src/resources/beta/vaults/credentials.ts">BetaManagedAgentsUnrestrictedCredentialNetworkingResponse</a></code>

Methods:

- <code title="post /v1/vaults/{vault_id}/credentials">client.beta.vaults.credentials.<a href="./src/resources/beta/vaults/credentials.ts">create</a>(vaultID, { ...params }) -> BetaManagedAgentsCredential</code>
- <code title="get /v1/vaults/{vault_id}/credentials/{credential_id}">client.beta.vaults.credentials.<a href="./src/resources/beta/vaults/credentials.ts">retrieve</a>(credentialID, { ...params }) -> BetaManagedAgentsCredential</code>
- <code title="post /v1/vaults/{vault_id}/credentials/{credential_id}">client.beta.vaults.credentials.<a href="./src/resources/beta/vaults/credentials.ts">update</a>(credentialID, { ...params }) -> BetaManagedAgentsCredential</code>
- <code title="get /v1/vaults/{vault_id}/credentials">client.beta.vaults.credentials.<a href="./src/resources/beta/vaults/credentials.ts">list</a>(vaultID, { ...params }) -> BetaManagedAgentsCredentialsPageCursor</code>
- <code title="delete /v1/vaults/{vault_id}/credentials/{credential_id}">client.beta.vaults.credentials.<a href="./src/resources/beta/vaults/credentials.ts">delete</a>(credentialID, { ...params }) -> BetaManagedAgentsDeletedCredential</code>
- <code title="post /v1/vaults/{vault_id}/credentials/{credential_id}/archive">client.beta.vaults.credentials.<a href="./src/resources/beta/vaults/credentials.ts">archive</a>(credentialID, { ...params }) -> BetaManagedAgentsCredential</code>
- <code title="post /v1/vaults/{vault_id}/credentials/{credential_id}/mcp_oauth_validate">client.beta.vaults.credentials.<a href="./src/resources/beta/vaults/credentials.ts">mcpOAuthValidate</a>(credentialID, { ...params }) -> BetaManagedAgentsCredentialValidation</code>
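
A sketch of running `mcpOAuthValidate` over a vault's OAuth credentials. `VaultCredentialsLike` is a hypothetical stand-in for `client.beta.vaults.credentials`. The `vault_id` param name, the `auth.type` value `'mcp_oauth'`, and the `status` field on the validation result are assumptions.

```typescript
// Hypothetical minimal shapes; the real types live in vaults/credentials.ts.
interface VaultCredentialLike {
  id: string; // assumed field
  auth: { type: string }; // assumed field and discriminator
}

interface VaultCredentialsLike {
  list(vaultID: string): AsyncIterable<VaultCredentialLike>;
  // Assumed: `vault_id` param and a `status` field on the result.
  mcpOAuthValidate(
    credentialID: string,
    params: { vault_id: string },
  ): Promise<{ status: string }>;
}

// Hypothetical helper: maps each OAuth credential ID to its validation status.
async function validateOAuthCredentials(
  credentials: VaultCredentialsLike,
  vaultID: string,
): Promise<Map<string, string>> {
  const statuses = new Map<string, string>();
  for await (const credential of credentials.list(vaultID)) {
    if (credential.auth.type !== 'mcp_oauth') continue; // assumed value
    const result = await credentials.mcpOAuthValidate(credential.id, { vault_id: vaultID });
    statuses.set(credential.id, result.status);
  }
  return statuses;
}
```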

## MemoryStores

Types:

- <code><a href="./src/resources/beta/memory-stores/memory-stores.ts">BetaManagedAgentsDeletedMemoryStore</a></code>
- <code><a href="./src/resources/beta/memory-stores/memory-stores.ts">BetaManagedAgentsMemoryStore</a></code>

Methods:

- <code title="post /v1/memory_stores">client.beta.memoryStores.<a href="./src/resources/beta/memory-stores/memory-stores.ts">create</a>({ ...params }) -> BetaManagedAgentsMemoryStore</code>
- <code title="get /v1/memory_stores/{memory_store_id}">client.beta.memoryStores.<a href="./src/resources/beta/memory-stores/memory-stores.ts">retrieve</a>(memoryStoreID, { ...params }) -> BetaManagedAgentsMemoryStore</code>
- <code title="post /v1/memory_stores/{memory_store_id}">client.beta.memoryStores.<a href="./src/resources/beta/memory-stores/memory-stores.ts">update</a>(memoryStoreID, { ...params }) -> BetaManagedAgentsMemoryStore</code>
- <code title="get /v1/memory_stores">client.beta.memoryStores.<a href="./src/resources/beta/memory-stores/memory-stores.ts">list</a>({ ...params }) -> BetaManagedAgentsMemoryStoresPageCursor</code>
- <code title="delete /v1/memory_stores/{memory_store_id}">client.beta.memoryStores.<a href="./src/resources/beta/memory-stores/memory-stores.ts">delete</a>(memoryStoreID, { ...params }) -> BetaManagedAgentsDeletedMemoryStore</code>
- <code title="post /v1/memory_stores/{memory_store_id}/archive">client.beta.memoryStores.<a href="./src/resources/beta/memory-stores/memory-stores.ts">archive</a>(memoryStoreID, { ...params }) -> BetaManagedAgentsMemoryStore</code>
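
A get-or-create pattern built from `list` and `create`, sketched against a hypothetical `MemoryStoresLike` stand-in for `client.beta.memoryStores`. The `name` field and create param are assumptions.

```typescript
// Hypothetical minimal shapes; the real types live in memory-stores.ts.
interface MemoryStoreLike {
  id: string; // assumed field
  name: string; // assumed field
}

interface MemoryStoresLike {
  list(): AsyncIterable<MemoryStoreLike>; // assumed: params are optional
  create(params: { name: string }): Promise<MemoryStoreLike>; // assumed param
}

// Hypothetical helper: returns the first store with this name, or creates one.
async function getOrCreateMemoryStore(
  stores: MemoryStoresLike,
  storeName: string,
): Promise<MemoryStoreLike> {
  for await (const store of stores.list()) {
    if (store.name === storeName) return store;
  }
  return stores.create({ name: storeName });
}
```

The lookup and the create are separate requests, so two concurrent callers could both reach `create`.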

### Memories

Types:

- <code><a href="./src/resources/beta/memory-stores/memories.ts">BetaManagedAgentsConflictErrorObject</a></code>
- <code><a href="./src/resources/beta/memory-stores/memories.ts">BetaManagedAgentsContentSha256Precondition</a></code>
- <code><a href="./src/resources/beta/memory-stores/memories.ts">BetaManagedAgentsDeletedMemory</a></code>
- <code><a href="./src/resources/beta/memory-stores/memories.ts">BetaManagedAgentsErrorObject</a></code>
- <code><a href="./src/resources/beta/memory-stores/memories.ts">BetaManagedAgentsMemory</a></code>
- <code><a href="./src/resources/beta/memory-stores/memories.ts">BetaManagedAgentsMemoryListItem</a></code>
- <code><a href="./src/resources/beta/memory-stores/memories.ts">BetaManagedAgentsMemoryPathConflictErrorObject</a></code>
- <code><a href="./src/resources/beta/memory-stores/memories.ts">BetaManagedAgentsMemoryPreconditionFailedErrorObject</a></code>
- <code><a href="./src/resources/beta/memory-stores/memories.ts">BetaManagedAgentsMemoryPrefix</a></code>
- <code><a href="./src/resources/beta/memory-stores/memories.ts">BetaManagedAgentsMemoryView</a></code>
- <code><a href="./src/resources/beta/memory-stores/memories.ts">BetaManagedAgentsPrecondition</a></code>
- <code><a href="./src/resources/beta/memory-stores/memories.ts">BetaManagedAgentsMemoryPathConflictError</a></code>
- <code><a href="./src/resources/beta/memory-stores/memories.ts">BetaManagedAgentsMemoryPreconditionFailedError</a></code>
- <code><a href="./src/resources/beta/memory-stores/memories.ts">BetaManagedAgentsConflictError</a></code>
- <code><a href="./src/resources/beta/memory-stores/memories.ts">BetaManagedAgentsError</a></code>

Methods:

- <code title="post /v1/memory_stores/{memory_store_id}/memories">client.beta.memoryStores.memories.<a href="./src/resources/beta/memory-stores/memories.ts">create</a>(memoryStoreID, { ...params }) -> BetaManagedAgentsMemory</code>
- <code title="get /v1/memory_stores/{memory_store_id}/memories/{memory_id}">client.beta.memoryStores.memories.<a href="./src/resources/beta/memory-stores/memories.ts">retrieve</a>(memoryID, { ...params }) -> BetaManagedAgentsMemory</code>
- <code title="post /v1/memory_stores/{memory_store_id}/memories/{memory_id}">client.beta.memoryStores.memories.<a href="./src/resources/beta/memory-stores/memories.ts">update</a>(memoryID, { ...params }) -> BetaManagedAgentsMemory</code>
- <code title="get /v1/memory_stores/{memory_store_id}/memories">client.beta.memoryStores.memories.<a href="./src/resources/beta/memory-stores/memories.ts">list</a>(memoryStoreID, { ...params }) -> BetaManagedAgentsMemoryListItemsPageCursor</code>
- <code title="delete /v1/memory_stores/{memory_store_id}/memories/{memory_id}">client.beta.memoryStores.memories.<a href="./src/resources/beta/memory-stores/memories.ts">delete</a>(memoryID, { ...params }) -> BetaManagedAgentsDeletedMemory</code>
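
The `BetaManagedAgentsContentSha256Precondition` and precondition-failed error types suggest optimistic concurrency on `update`. A read-modify-write sketch under that reading follows. `MemoriesLike` is a hypothetical stand-in for `client.beta.memoryStores.memories`; the field names, the precondition shape, and HTTP 409 on a failed precondition are all assumptions.

```typescript
// Hypothetical minimal shapes; the real types live in memory-stores/memories.ts.
interface MemoryLike {
  content: string; // assumed field
  content_sha256: string; // assumed field
}

interface MemoriesLike {
  retrieve(memoryID: string, params: { memory_store_id: string }): Promise<MemoryLike>;
  update(
    memoryID: string,
    params: {
      memory_store_id: string; // assumed param name
      content: string;
      precondition: { type: 'content_sha256'; content_sha256: string }; // assumed shape
    },
  ): Promise<MemoryLike>;
}

// Hypothetical helper: re-reads and retries when another writer got there first.
async function editMemory(
  memories: MemoriesLike,
  storeID: string,
  memoryID: string,
  edit: (content: string) => string,
  maxAttempts = 3,
): Promise<MemoryLike> {
  for (let attempt = 1; ; attempt++) {
    const current = await memories.retrieve(memoryID, { memory_store_id: storeID });
    try {
      return await memories.update(memoryID, {
        memory_store_id: storeID,
        content: edit(current.content),
        precondition: { type: 'content_sha256', content_sha256: current.content_sha256 },
      });
    } catch (err) {
      // Assumed: a failed precondition surfaces as status 409.
      const status = (err as { status?: number }).status;
      if (status !== 409 || attempt >= maxAttempts) throw err;
    }
  }
}
```

Because `edit` is reapplied to fresh content on each attempt, it should be free of side effects.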

### MemoryVersions

Types:

- <code><a href="./src/resources/beta/memory-stores/memory-versions.ts">BetaManagedAgentsActor</a></code>
- <code><a href="./src/resources/beta/memory-stores/memory-versions.ts">BetaManagedAgentsAPIActor</a></code>
- <code><a href="./src/resources/beta/memory-stores/memory-versions.ts">BetaManagedAgentsMemoryVersion</a></code>
- <code><a href="./src/resources/beta/memory-stores/memory-versions.ts">BetaManagedAgentsMemoryVersionOperation</a></code>
- <code><a href="./src/resources/beta/memory-stores/memory-versions.ts">BetaManagedAgentsServiceAccountActor</a></code>
- <code><a href="./src/resources/beta/memory-stores/memory-versions.ts">BetaManagedAgentsSessionActor</a></code>
- <code><a href="./src/resources/beta/memory-stores/memory-versions.ts">BetaManagedAgentsUserActor</a></code>

Methods:

- <code title="get /v1/memory_stores/{memory_store_id}/memory_versions/{memory_version_id}">client.beta.memoryStores.memoryVersions.<a href="./src/resources/beta/memory-stores/memory-versions.ts">retrieve</a>(memoryVersionID, { ...params }) -> BetaManagedAgentsMemoryVersion</code>
- <code title="get /v1/memory_stores/{memory_store_id}/memory_versions">client.beta.memoryStores.memoryVersions.<a href="./src/resources/beta/memory-stores/memory-versions.ts">list</a>(memoryStoreID, { ...params }) -> BetaManagedAgentsMemoryVersionsPageCursor</code>
- <code title="post /v1/memory_stores/{memory_store_id}/memory_versions/{memory_version_id}/redact">client.beta.memoryStores.memoryVersions.<a href="./src/resources/beta/memory-stores/memory-versions.ts">redact</a>(memoryVersionID, { ...params }) -> BetaManagedAgentsMemoryVersion</code>
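
A sketch of redacting the past versions that belong to one memory, leaving the newest one as it is. `MemoryVersionsLike` is a hypothetical stand-in for `client.beta.memoryStores.memoryVersions`. Filtering happens client side here, though `list` also accepts a `memory_id` filter param.

```typescript
// Hypothetical minimal shapes; the real types live in memory-versions.ts.
interface MemoryVersionLike {
  id: string;
  memory_id: string;
}

interface MemoryVersionsLike {
  list(memoryStoreID: string): AsyncIterable<MemoryVersionLike>;
  // The parent ID is passed as `memory_store_id`.
  redact(memoryVersionID: string, params: { memory_store_id: string }): Promise<unknown>;
}

// Hypothetical helper: redacts matching past versions and returns how many it touched.
async function redactMemoryHistory(
  versions: MemoryVersionsLike,
  storeID: string,
  memoryID: string,
): Promise<number> {
  const ids: string[] = [];
  for await (const version of versions.list(storeID)) {
    if (version.memory_id === memoryID) ids.push(version.id);
  }
  // `list` returns versions newest first, so skip the first match.
  const pastIDs = ids.slice(1);
  for (const id of pastIDs) {
    await versions.redact(id, { memory_store_id: storeID });
  }
  return pastIDs.length;
}
```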

## Files

Types:

- <code><a href="./src/resources/beta/files.ts">BetaDeletedFile</a></code>
- <code><a href="./src/resources/beta/files.ts">BetaFileMetadata</a></code>
- <code><a href="./src/resources/beta/files.ts">BetaFileScope</a></code>

Methods:

- <code title="get /v1/files">client.beta.files.<a href="./src/resources/beta/files.ts">list</a>({ ...params }) -> BetaFileMetadataPageCursor</code>
- <code title="delete /v1/files/{file_id}">client.beta.files.<a href="./src/resources/beta/files.ts">delete</a>(fileID, { ...params }) -> BetaDeletedFile</code>
- <code title="get /v1/files/{file_id}/content">client.beta.files.<a href="./src/resources/beta/files.ts">download</a>(fileID, { ...params }) -> Response</code>
- <code title="get /v1/files/{file_id}">client.beta.files.<a href="./src/resources/beta/files.ts">retrieveMetadata</a>(fileID, { ...params }) -> BetaFileMetadata</code>
- <code title="post /v1/files">client.beta.files.<a href="./src/resources/beta/files.ts">upload</a>({ ...params }) -> BetaFileMetadata</code>
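
Unlike the other methods, `download` returns a raw `Response`, so the caller reads the body. This sketch pairs it with `retrieveMetadata` to check the byte count. `BetaFilesLike` is a hypothetical stand-in for `client.beta.files`, and the `filename` and `size_bytes` fields are assumptions.

```typescript
// Hypothetical minimal shape; the real class lives in beta/files.ts.
interface BetaFilesLike {
  // Assumed metadata fields.
  retrieveMetadata(fileID: string): Promise<{ filename: string; size_bytes: number }>;
  // Only the part of `Response` used here.
  download(fileID: string): Promise<{ arrayBuffer(): Promise<ArrayBuffer> }>;
}

// Hypothetical helper: downloads a file and rejects on a size mismatch.
async function downloadChecked(
  files: BetaFilesLike,
  fileID: string,
): Promise<{ filename: string; bytes: Uint8Array }> {
  const [metadata, response] = await Promise.all([
    files.retrieveMetadata(fileID),
    files.download(fileID),
  ]);
  const bytes = new Uint8Array(await response.arrayBuffer());
  if (bytes.byteLength !== metadata.size_bytes) {
    throw new Error(`expected ${metadata.size_bytes} bytes, got ${bytes.byteLength}`);
  }
  return { filename: metadata.filename, bytes };
}
```

`arrayBuffer()` buffers the whole body in memory; large files may be better served by reading the response body as a stream.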

## Skills

Types:

- <code><a href="./src/resources/beta/skills/skills.ts">BetaDeletedSkill</a></code>
- <code><a href="./src/resources/beta/skills/skills.ts">BetaSkill</a></code>
- <code><a href="./src/resources/beta/skills/skills.ts">BetaSkillSource</a></code>

Methods:

- <code title="post /v1/skills">client.beta.skills.<a href="./src/resources/beta/skills/skills.ts">create</a>({ ...params }) -> BetaSkill</code>
- <code title="get /v1/skills/{skill_id}">client.beta.skills.<a href="./src/resources/beta/skills/skills.ts">retrieve</a>(skillID, { ...params }) -> BetaSkill</code>
- <code title="get /v1/skills">client.beta.skills.<a href="./src/resources/beta/skills/skills.ts">list</a>({ ...params }) -> BetaSkillsPageCursor</code>
- <code title="delete /v1/skills/{skill_id}">client.beta.skills.<a href="./src/resources/beta/skills/skills.ts">delete</a>(skillID, { ...params }) -> BetaDeletedSkill</code>

### Versions

Types:

- <code><a href="./src/resources/beta/skills/versions.ts">BetaDeletedSkillVersion</a></code>
- <code><a href="./src/resources/beta/skills/versions.ts">BetaSkillVersion</a></code>

Methods:

- <code title="post /v1/skills/{skill_id}/versions">client.beta.skills.versions.<a href="./src/resources/beta/skills/versions.ts">create</a>(skillID, { ...params }) -> BetaSkillVersion</code>
- <code title="get /v1/skills/{skill_id}/versions/{version}">client.beta.skills.versions.<a href="./src/resources/beta/skills/versions.ts">retrieve</a>(version, { ...params }) -> BetaSkillVersion</code>
- <code title="get /v1/skills/{skill_id}/versions">client.beta.skills.versions.<a href="./src/resources/beta/skills/versions.ts">list</a>(skillID, { ...params }) -> BetaSkillVersionsPageCursor</code>
- <code title="delete /v1/skills/{skill_id}/versions/{version}">client.beta.skills.versions.<a href="./src/resources/beta/skills/versions.ts">delete</a>(version, { ...params }) -> BetaDeletedSkillVersion</code>
- <code title="get /v1/skills/{skill_id}/versions/{version}/content">client.beta.skills.versions.<a href="./src/resources/beta/skills/versions.ts">download</a>(version, { ...params }) -> Response</code>
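
A sketch of removing a skill together with its versions, which shows how the nested `versions` methods address their parent. The skill ID goes in `params` as `skill_id`. `client.beta.skills.delete()` deletes a skill together with all of its versions. The `Skills` interface and `deleteSkillFully` helper are hypothetical.

```typescript
// Hypothetical narrow view of client.beta.skills.
interface Skills {
  delete(skillID: string): Promise<unknown>;
  versions: {
    list(skillID: string): AsyncIterable<{ id: string }>;
    // The parent ID is passed as `skill_id`.
    delete(version: string, params: { skill_id: string }): Promise<unknown>;
  };
}

// Hypothetical helper: lists the versions, then deletes the skill with all of them; returns the version count.
async function deleteSkillFully(skills: Skills, skillID: string): Promise<number> {
  const versions: string[] = [];
  for await (const item of skills.versions.list(skillID)) {
    versions.push(item.id);
  }
  await skills.delete(skillID);
  return versions.length;
}
```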

## Webhooks

Types:

- <code><a href="./src/resources/beta/webhooks.ts">BetaWebhookAgentArchivedEventData</a></code>
- <code><a href="./src/resources/beta/webhooks.ts">BetaWebhookAgentCreatedEventData</a></code>
- <code><a href="./src/resources/beta/webhooks.ts">BetaWebhookAgentDeletedEventData</a></code>
- <code><a href="./src/resources/beta/webhooks.ts">BetaWebhookAgentUpdatedEventData</a></code>
- <code><a href="./src/resources/beta/webhooks.ts">BetaWebhookDeploymentArchivedEventData</a></code>
- <code><a href="./src/resources/beta/webhooks.ts">BetaWebhookDeploymentCreatedEventData</a></code>
- <code><a href="./src/resources/beta/webhooks.ts">BetaWebhookDeploymentDeletedEventData</a></code>
- <code><a href="./src/resources/beta/webhooks.ts">BetaWebhookDeploymentPausedEventData</a></code>
- <code><a href="./src/resources/beta/webhooks.ts">BetaWebhookDeploymentRunFailedEventData</a></code>
- <code><a href="./src/resources/beta/webhooks.ts">BetaWebhookDeploymentRunStartedEventData</a></code>
- <code><a href="./src/resources/beta/webhooks.ts">BetaWebhookDeploymentRunSucceededEventData</a></code>
- <code><a href="./src/resources/beta/webhooks.ts">BetaWebhookDeploymentUnpausedEventData</a></code>
- <code><a href="./src/resources/beta/webhooks.ts">BetaWebhookDeploymentUpdatedEventData</a></code>
- <code><a href="./src/resources/beta/webhooks.ts">BetaWebhookEnvironmentArchivedEventData</a></code>
- <code><a href="./src/resources/beta/webhooks.ts">BetaWebhookEnvironmentCreatedEventData</a></code>
- <code><a href="./src/resources/beta/webhooks.ts">BetaWebhookEnvironmentDeletedEventData</a></code>
- <code><a href="./src/resources/beta/webhooks.ts">BetaWebhookEnvironmentUpdatedEventData</a></code>
- <code><a href="./src/resources/beta/webhooks.ts">BetaWebhookEvent</a></code>
- <code><a href="./src/resources/beta/webhooks.ts">BetaWebhookEventData</a></code>
- <code><a href="./src/resources/beta/webhooks.ts">BetaWebhookExternalKeyFailedEventData</a></code>
- <code><a href="./src/resources/beta/webhooks.ts">BetaWebhookExternalKeyRecoveredEventData</a></code>
- <code><a href="./src/resources/beta/webhooks.ts">BetaWebhookExternalStorageFailedEventData</a></code>
- <code><a href="./src/resources/beta/webhooks.ts">BetaWebhookExternalStorageRecoveredEventData</a></code>
- <code><a href="./src/resources/beta/webhooks.ts">BetaWebhookMemoryStoreArchivedEventData</a></code>
- <code><a href="./src/resources/beta/webhooks.ts">BetaWebhookMemoryStoreCreatedEventData</a></code>
- <code><a href="./src/resources/beta/webhooks.ts">BetaWebhookMemoryStoreDeletedEventData</a></code>
- <code><a href="./src/resources/beta/webhooks.ts">BetaWebhookSessionArchivedEventData</a></code>
- <code><a href="./src/resources/beta/webhooks.ts">BetaWebhookSessionBudgetReachedEventData</a></code>
- <code><a href="./src/resources/beta/webhooks.ts">BetaWebhookSessionCreatedEventData</a></code>
- <code><a href="./src/resources/beta/webhooks.ts">BetaWebhookSessionDeletedEventData</a></code>
- <code><a href="./src/resources/beta/webhooks.ts">BetaWebhookSessionIdledEventData</a></code>
- <code><a href="./src/resources/beta/webhooks.ts">BetaWebhookSessionOutcomeEvaluationEndedEventData</a></code>
- <code><a href="./src/resources/beta/webhooks.ts">BetaWebhookSessionPendingEventData</a></code>
- <code><a href="./src/resources/beta/webhooks.ts">BetaWebhookSessionRequiresActionEventData</a></code>
- <code><a href="./src/resources/beta/webhooks.ts">BetaWebhookSessionRunningEventData</a></code>
- <code><a href="./src/resources/beta/webhooks.ts">BetaWebhookSessionStatusIdledEventData</a></code>
- <code><a href="./src/resources/beta/webhooks.ts">BetaWebhookSessionStatusRescheduledEventData</a></code>
- <code><a href="./src/resources/beta/webhooks.ts">BetaWebhookSessionStatusRunStartedEventData</a></code>
- <code><a href="./src/resources/beta/webhooks.ts">BetaWebhookSessionStatusTerminatedEventData</a></code>
- <code><a href="./src/resources/beta/webhooks.ts">BetaWebhookSessionThreadCreatedEventData</a></code>
- <code><a href="./src/resources/beta/webhooks.ts">BetaWebhookSessionThreadIdledEventData</a></code>
- <code><a href="./src/resources/beta/webhooks.ts">BetaWebhookSessionThreadTerminatedEventData</a></code>
- <code><a href="./src/resources/beta/webhooks.ts">BetaWebhookSessionUpdatedEventData</a></code>
- <code><a href="./src/resources/beta/webhooks.ts">BetaWebhookUserProfileEnforcementActionOpenedEventData</a></code>
- <code><a href="./src/resources/beta/webhooks.ts">BetaWebhookUserProfileEnforcementActionResolvedEventData</a></code>
- <code><a href="./src/resources/beta/webhooks.ts">BetaWebhookUserProfileProgramStatusUpdatedEventData</a></code>
- <code><a href="./src/resources/beta/webhooks.ts">BetaWebhookVaultArchivedEventData</a></code>
- <code><a href="./src/resources/beta/webhooks.ts">BetaWebhookVaultCreatedEventData</a></code>
- <code><a href="./src/resources/beta/webhooks.ts">BetaWebhookVaultCredentialArchivedEventData</a></code>
- <code><a href="./src/resources/beta/webhooks.ts">BetaWebhookVaultCredentialCreatedEventData</a></code>
- <code><a href="./src/resources/beta/webhooks.ts">BetaWebhookVaultCredentialDeletedEventData</a></code>
- <code><a href="./src/resources/beta/webhooks.ts">BetaWebhookVaultCredentialRefreshFailedEventData</a></code>
- <code><a href="./src/resources/beta/webhooks.ts">BetaWebhookVaultDeletedEventData</a></code>
- <code><a href="./src/resources/beta/webhooks.ts">UnwrapWebhookEvent</a></code>

Methods:

- <code>client.beta.webhooks.<a href="./src/resources/beta/webhooks.ts">parseUnverified</a>(body) -> void</code>
- <code>client.beta.webhooks.<a href="./src/resources/beta/webhooks.ts">unwrap</a>(body) -> void</code>

## UserProfiles

Types:

- <code><a href="./src/resources/beta/user-profiles/user-profiles.ts">BetaDeletedUserProfile</a></code>
- <code><a href="./src/resources/beta/user-profiles/user-profiles.ts">BetaUserProfile</a></code>
- <code><a href="./src/resources/beta/user-profiles/user-profiles.ts">BetaUserProfileCyberProgram</a></code>
- <code><a href="./src/resources/beta/user-profiles/user-profiles.ts">BetaUserProfileCyberRequirements</a></code>
- <code><a href="./src/resources/beta/user-profiles/user-profiles.ts">BetaUserProfileCyberTier</a></code>
- <code><a href="./src/resources/beta/user-profiles/user-profiles.ts">BetaUserProfileEfsFeature</a></code>
- <code><a href="./src/resources/beta/user-profiles/user-profiles.ts">BetaUserProfileEfsProgram</a></code>
- <code><a href="./src/resources/beta/user-profiles/user-profiles.ts">BetaUserProfileEnforcementAction</a></code>
- <code><a href="./src/resources/beta/user-profiles/user-profiles.ts">BetaUserProfileEnforcementActionBan</a></code>
- <code><a href="./src/resources/beta/user-profiles/user-profiles.ts">BetaUserProfileEnforcementActionNextStep</a></code>
- <code><a href="./src/resources/beta/user-profiles/user-profiles.ts">BetaUserProfileEnforcementActionReason</a></code>
- <code><a href="./src/resources/beta/user-profiles/user-profiles.ts">BetaUserProfileEnforcementActionRestriction</a></code>
- <code><a href="./src/resources/beta/user-profiles/user-profiles.ts">BetaUserProfileEnforcementStatus</a></code>
- <code><a href="./src/resources/beta/user-profiles/user-profiles.ts">BetaUserProfileEnrollmentURL</a></code>
- <code><a href="./src/resources/beta/user-profiles/user-profiles.ts">BetaUserProfileExternalUserDetails</a></code>
- <code><a href="./src/resources/beta/user-profiles/user-profiles.ts">BetaUserProfileExternalUserDetailsParams</a></code>
- <code><a href="./src/resources/beta/user-profiles/user-profiles.ts">BetaUserProfilePolicyAttestation</a></code>
- <code><a href="./src/resources/beta/user-profiles/user-profiles.ts">BetaUserProfilePolicyAttestationDefinition</a></code>
- <code><a href="./src/resources/beta/user-profiles/user-profiles.ts">BetaUserProfilePolicyAttestationListMatch</a></code>
- <code><a href="./src/resources/beta/user-profiles/user-profiles.ts">BetaUserProfilePolicyAttestationParams</a></code>
- <code><a href="./src/resources/beta/user-profiles/user-profiles.ts">BetaUserProfilePolicyAttestationUnspecified</a></code>
- <code><a href="./src/resources/beta/user-profiles/user-profiles.ts">BetaUserProfileProgramStatus</a></code>
- <code><a href="./src/resources/beta/user-profiles/user-profiles.ts">BetaUserProfilePrograms</a></code>

Methods:

- <code title="post /v1/user_profiles">client.beta.userProfiles.<a href="./src/resources/beta/user-profiles/user-profiles.ts">create</a>({ ...params }) -> BetaUserProfile</code>
- <code title="get /v1/user_profiles/{user_profile_id}">client.beta.userProfiles.<a href="./src/resources/beta/user-profiles/user-profiles.ts">retrieve</a>(userProfileID, { ...params }) -> BetaUserProfile</code>
- <code title="post /v1/user_profiles/{user_profile_id}">client.beta.userProfiles.<a href="./src/resources/beta/user-profiles/user-profiles.ts">update</a>(userProfileID, { ...params }) -> BetaUserProfile</code>
- <code title="get /v1/user_profiles">client.beta.userProfiles.<a href="./src/resources/beta/user-profiles/user-profiles.ts">list</a>({ ...params }) -> BetaUserProfilesPageCursor</code>
- <code title="delete /v1/user_profiles/{user_profile_id}">client.beta.userProfiles.<a href="./src/resources/beta/user-profiles/user-profiles.ts">delete</a>(userProfileID, { ...params }) -> BetaDeletedUserProfile</code>
- <code title="post /v1/user_profiles/{user_profile_id}/enrollment_url">client.beta.userProfiles.<a href="./src/resources/beta/user-profiles/user-profiles.ts">createEnrollmentURL</a>(userProfileID, { ...params }) -> BetaUserProfileEnrollmentURL</code>
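
A minimal sketch of creating a profile and requesting its enrollment URL, assuming `BetaUserProfile` has an `id` and that `createEnrollmentURL` can be called without extra params. The create params and the enrollment result stay generic because their fields are not listed here. The `UserProfiles` interface and `enrollNewProfile` helper are hypothetical.

```typescript
// Hypothetical narrow view of client.beta.userProfiles.
interface UserProfiles<Params, Enrollment> {
  create(params: Params): Promise<{ id: string }>; // `id` is an assumed field
  createEnrollmentURL(userProfileID: string): Promise<Enrollment>;
  delete(userProfileID: string): Promise<unknown>;
}

// Hypothetical helper: removes the new profile if the enrollment request fails.
async function enrollNewProfile<Params, Enrollment>(
  profiles: UserProfiles<Params, Enrollment>,
  params: Params,
): Promise<{ id: string; enrollment: Enrollment }> {
  const { id } = await profiles.create(params);
  try {
    return { id, enrollment: await profiles.createEnrollmentURL(id) };
  } catch (error) {
    await profiles.delete(id);
    throw error;
  }
}
```

The rollback is a design choice of this sketch; a caller could instead keep the profile and retry the enrollment request later.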

### ActionURLs

Types:

- <code><a href="./src/resources/beta/user-profiles/action-urls.ts">BetaUserProfileActionURL</a></code>
- <code><a href="./src/resources/beta/user-profiles/action-urls.ts">BetaUserProfileEnrollEndUserAction</a></code>

Methods:

- <code title="post /v1/user_profiles/{user_profile_id}/action_urls">client.beta.userProfiles.actionURLs.<a href="./src/resources/beta/user-profiles/action-urls.ts">create</a>(userProfileID, { ...params }) -> BetaUserProfileActionURL</code>

### EligibilityLists

Types:

- <code><a href="./src/resources/beta/user-profiles/eligibility-lists.ts">BetaEligibilityList</a></code>
- <code><a href="./src/resources/beta/user-profiles/eligibility-lists.ts">BetaEligibilityListFile</a></code>
- <code><a href="./src/resources/beta/user-profiles/eligibility-lists.ts">BetaEligibilityListFileRetiredErrorDetails</a></code>
- <code><a href="./src/resources/beta/user-profiles/eligibility-lists.ts">BetaEligibilityListNotFoundErrorDetails</a></code>
- <code><a href="./src/resources/beta/user-profiles/eligibility-lists.ts">BetaEligibilityListFileRetiredError</a></code>
- <code><a href="./src/resources/beta/user-profiles/eligibility-lists.ts">BetaEligibilityListNotFoundError</a></code>

Methods:

- <code title="get /v1/user_profiles/eligibility_lists/{eligibility_list_id}">client.beta.userProfiles.eligibilityLists.<a href="./src/resources/beta/user-profiles/eligibility-lists.ts">retrieve</a>(eligibilityListID, { ...params }) -> BetaEligibilityList</code>
- <code title="get /v1/user_profiles/eligibility_lists">client.beta.userProfiles.eligibilityLists.<a href="./src/resources/beta/user-profiles/eligibility-lists.ts">list</a>({ ...params }) -> BetaEligibilityListsPageCursor</code>
- <code title="get /v1/user_profiles/eligibility_lists/{eligibility_list_id}/content">client.beta.userProfiles.eligibilityLists.<a href="./src/resources/beta/user-profiles/eligibility-lists.ts">download</a>(eligibilityListID, { ...params }) -> Response</code>
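
A sketch of fetching the content of every eligibility list, assuming each `BetaEligibilityList` has an `id` and that the result of `list` can be iterated with `for await`. The content format is not specified here, so the bodies are kept as raw bytes. The `EligibilityLists` interface and `downloadAllLists` helper are hypothetical.

```typescript
// Hypothetical narrow view of client.beta.userProfiles.eligibilityLists.
interface EligibilityLists {
  list(): AsyncIterable<{ id: string }>; // `id` is an assumed field
  download(eligibilityListID: string): Promise<Response>;
}

// Hypothetical helper: maps each list ID to its downloaded bytes.
async function downloadAllLists(lists: EligibilityLists): Promise<Map<string, Uint8Array>> {
  const contents = new Map<string, Uint8Array>();
  for await (const { id } of lists.list()) {
    const response = await lists.download(id);
    contents.set(id, new Uint8Array(await response.arrayBuffer()));
  }
  return contents;
}
```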

### Providers

#### Google

##### DataControls

Types:

- <code><a href="./src/resources/beta/user-profiles/providers/google/data-controls.ts">BetaGoogleManagedBucketReference</a></code>
- <code><a href="./src/resources/beta/user-profiles/providers/google/data-controls.ts">BetaGoogleManagedCMEKControl</a></code>
- <code><a href="./src/resources/beta/user-profiles/providers/google/data-controls.ts">BetaGoogleManagedCMEKControlParams</a></code>
- <code><a href="./src/resources/beta/user-profiles/providers/google/data-controls.ts">BetaGoogleManagedCMEKDisabled</a></code>
- <code><a href="./src/resources/beta/user-profiles/providers/google/data-controls.ts">BetaGoogleManagedCMEKDisabledParams</a></code>
- <code><a href="./src/resources/beta/user-profiles/providers/google/data-controls.ts">BetaGoogleManagedCMEKEnabled</a></code>
- <code><a href="./src/resources/beta/user-profiles/providers/google/data-controls.ts">BetaGoogleManagedCMEKEnabledParams</a></code>
- <code><a href="./src/resources/beta/user-profiles/providers/google/data-controls.ts">BetaGoogleManagedCMEKRegionActive</a></code>
- <code><a href="./src/resources/beta/user-profiles/providers/google/data-controls.ts">BetaGoogleManagedCMEKRegionFailed</a></code>
- <code><a href="./src/resources/beta/user-profiles/providers/google/data-controls.ts">BetaGoogleManagedCMEKRegionNotConfigured</a></code>
- <code><a href="./src/resources/beta/user-profiles/providers/google/data-controls.ts">BetaGoogleManagedCMEKRegionPending</a></code>
- <code><a href="./src/resources/beta/user-profiles/providers/google/data-controls.ts">BetaGoogleManagedCMEKRegionStatus</a></code>
- <code><a href="./src/resources/beta/user-profiles/providers/google/data-controls.ts">BetaGoogleManagedCMEKRegionSuspended</a></code>
- <code><a href="./src/resources/beta/user-profiles/providers/google/data-controls.ts">BetaGoogleManagedDataControls</a></code>
- <code><a href="./src/resources/beta/user-profiles/providers/google/data-controls.ts">BetaGoogleManagedRetiredBucket</a></code>
- <code><a href="./src/resources/beta/user-profiles/providers/google/data-controls.ts">BetaGoogleManagedRetiredKey</a></code>
- <code><a href="./src/resources/beta/user-profiles/providers/google/data-controls.ts">BetaGoogleManagedStorageBucket</a></code>
- <code><a href="./src/resources/beta/user-profiles/providers/google/data-controls.ts">BetaGoogleManagedStorageControl</a></code>
- <code><a href="./src/resources/beta/user-profiles/providers/google/data-controls.ts">BetaGoogleManagedStorageControlParams</a></code>
- <code><a href="./src/resources/beta/user-profiles/providers/google/data-controls.ts">BetaGoogleManagedStorageDisabled</a></code>
- <code><a href="./src/resources/beta/user-profiles/providers/google/data-controls.ts">BetaGoogleManagedStorageDisabledParams</a></code>
- <code><a href="./src/resources/beta/user-profiles/providers/google/data-controls.ts">BetaGoogleManagedStorageEnabled</a></code>
- <code><a href="./src/resources/beta/user-profiles/providers/google/data-controls.ts">BetaGoogleManagedStorageEnabledParams</a></code>
- <code><a href="./src/resources/beta/user-profiles/providers/google/data-controls.ts">BetaGoogleManagedStorageFailedCheck</a></code>
- <code><a href="./src/resources/beta/user-profiles/providers/google/data-controls.ts">BetaGoogleManagedStorageRegionActive</a></code>
- <code><a href="./src/resources/beta/user-profiles/providers/google/data-controls.ts">BetaGoogleManagedStorageRegionFailed</a></code>
- <code><a href="./src/resources/beta/user-profiles/providers/google/data-controls.ts">BetaGoogleManagedStorageRegionNotConfigured</a></code>
- <code><a href="./src/resources/beta/user-profiles/providers/google/data-controls.ts">BetaGoogleManagedStorageRegionPending</a></code>
- <code><a href="./src/resources/beta/user-profiles/providers/google/data-controls.ts">BetaGoogleManagedStorageRegionStatus</a></code>
- <code><a href="./src/resources/beta/user-profiles/providers/google/data-controls.ts">BetaGoogleManagedStorageRegionSuspended</a></code>

Methods:

- <code title="get /v1/user_profiles/{user_profile_id}/providers/google/data_controls">client.beta.userProfiles.providers.google.dataControls.<a href="./src/resources/beta/user-profiles/providers/google/data-controls.ts">retrieve</a>(userProfileID, { ...params }) -> BetaGoogleManagedDataControls</code>
- <code title="post /v1/user_profiles/{user_profile_id}/providers/google/data_controls">client.beta.userProfiles.providers.google.dataControls.<a href="./src/resources/beta/user-profiles/providers/google/data-controls.ts">update</a>(userProfileID, { ...params }) -> BetaGoogleManagedDataControls</code>

## Dreams

Types:

- <code><a href="./src/resources/beta/dreams.ts">BetaDream</a></code>
- <code><a href="./src/resources/beta/dreams.ts">BetaDreamErrorObject</a></code>
- <code><a href="./src/resources/beta/dreams.ts">BetaDreamInput</a></code>
- <code><a href="./src/resources/beta/dreams.ts">BetaDreamMemoryStoreInput</a></code>
- <code><a href="./src/resources/beta/dreams.ts">BetaDreamMemoryStoreOutput</a></code>
- <code><a href="./src/resources/beta/dreams.ts">BetaDreamModelConfig</a></code>
- <code><a href="./src/resources/beta/dreams.ts">BetaDreamModelConfigParam</a></code>
- <code><a href="./src/resources/beta/dreams.ts">BetaDreamOutput</a></code>
- <code><a href="./src/resources/beta/dreams.ts">BetaDreamSessionsInput</a></code>
- <code><a href="./src/resources/beta/dreams.ts">BetaDreamStatus</a></code>
- <code><a href="./src/resources/beta/dreams.ts">BetaDreamUsage</a></code>
- <code><a href="./src/resources/beta/dreams.ts">BetaDreamingErrorObject</a></code>
- <code><a href="./src/resources/beta/dreams.ts">BetaOutputBehavior</a></code>
- <code><a href="./src/resources/beta/dreams.ts">BetaOutputBehaviorCreateNew</a></code>
- <code><a href="./src/resources/beta/dreams.ts">BetaOutputBehaviorUpdateExisting</a></code>
- <code><a href="./src/resources/beta/dreams.ts">BetaTargetStoreHeldErrorObject</a></code>
- <code><a href="./src/resources/beta/dreams.ts">BetaDreamError</a></code>
- <code><a href="./src/resources/beta/dreams.ts">BetaTargetStoreHeldError</a></code>
- <code><a href="./src/resources/beta/dreams.ts">BetaDreamingError</a></code>

Methods:

- <code title="post /v1/dreams">client.beta.dreams.<a href="./src/resources/beta/dreams.ts">create</a>({ ...params }) -> BetaDream</code>
- <code title="get /v1/dreams/{dream_id}">client.beta.dreams.<a href="./src/resources/beta/dreams.ts">retrieve</a>(dreamID, { ...params }) -> BetaDream</code>
- <code title="get /v1/dreams">client.beta.dreams.<a href="./src/resources/beta/dreams.ts">list</a>({ ...params }) -> BetaDreamsPageCursor</code>
- <code title="post /v1/dreams/{dream_id}/archive">client.beta.dreams.<a href="./src/resources/beta/dreams.ts">archive</a>(dreamID, { ...params }) -> BetaDream</code>
- <code title="post /v1/dreams/{dream_id}/cancel">client.beta.dreams.<a href="./src/resources/beta/dreams.ts">cancel</a>(dreamID, { ...params }) -> BetaDream</code>
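
The `BetaDreamStatus` type and the `cancel` method suggest that a dream runs asynchronously after `create`. Under that assumption, a simple fixed-interval polling loop might look like the sketch below. The terminal status values are not listed here, so the caller supplies the check. The `Dreams` interface, the `waitForDream` helper, and its default timings are hypothetical.

```typescript
// Hypothetical narrow view of client.beta.dreams.
interface Dreams<D> {
  retrieve(dreamID: string): Promise<D>;
  cancel(dreamID: string): Promise<D>;
}

// Hypothetical helper: polls until `isFinished` holds, and cancels after `maxAttempts` polls.
async function waitForDream<D>(
  dreams: Dreams<D>,
  dreamID: string,
  isFinished: (dream: D) => boolean,
  { intervalMs = 5000, maxAttempts = 60 } = {}, // illustrative defaults
): Promise<D> {
  for (let attempt = 0; attempt < maxAttempts; attempt++) {
    const dream = await dreams.retrieve(dreamID);
    if (isFinished(dream)) return dream;
    await new Promise((resolve) => setTimeout(resolve, intervalMs));
  }
  return dreams.cancel(dreamID);
}
```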

## Tunnels

Types:

- <code><a href="./src/resources/beta/tunnels/tunnels.ts">BetaTunnel</a></code>
- <code><a href="./src/resources/beta/tunnels/tunnels.ts">BetaTunnelToken</a></code>

Methods:

- <code title="post /v1/tunnels">client.beta.tunnels.<a href="./src/resources/beta/tunnels/tunnels.ts">create</a>({ ...params }) -> BetaTunnel</code>
- <code title="get /v1/tunnels/{tunnel_id}">client.beta.tunnels.<a href="./src/resources/beta/tunnels/tunnels.ts">retrieve</a>(tunnelID, { ...params }) -> BetaTunnel</code>
- <code title="get /v1/tunnels">client.beta.tunnels.<a href="./src/resources/beta/tunnels/tunnels.ts">list</a>({ ...params }) -> BetaTunnelsPageCursor</code>
- <code title="post /v1/tunnels/{tunnel_id}/archive">client.beta.tunnels.<a href="./src/resources/beta/tunnels/tunnels.ts">archive</a>(tunnelID, { ...params }) -> BetaTunnel</code>
- <code title="post /v1/tunnels/{tunnel_id}/reveal_token">client.beta.tunnels.<a href="./src/resources/beta/tunnels/tunnels.ts">revealToken</a>(tunnelID, { ...params }) -> BetaTunnelToken</code>
- <code title="post /v1/tunnels/{tunnel_id}/rotate_token">client.beta.tunnels.<a href="./src/resources/beta/tunnels/tunnels.ts">rotateToken</a>(tunnelID, { ...params }) -> BetaTunnelToken</code>
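
`rotateToken` returns a `BetaTunnelToken` directly, so a separate `revealToken` call should not be needed after rotation. A sketch of rotating every tunnel's token, assuming each `BetaTunnel` has an `id` and that `rotateToken` can be called without extra params. The `Tunnels` interface, the `rotateAllTokens` helper, and the `saveToken` callback are hypothetical.

```typescript
// Hypothetical narrow view of client.beta.tunnels.
interface Tunnels<Token> {
  list(): AsyncIterable<{ id: string }>; // `id` is an assumed field
  rotateToken(tunnelID: string): Promise<Token>;
}

// Hypothetical helper: hands each new token to `saveToken` and returns only the tunnel IDs.
async function rotateAllTokens<Token>(
  tunnels: Tunnels<Token>,
  saveToken: (tunnelID: string, token: Token) => Promise<void>,
): Promise<string[]> {
  const rotated: string[] = [];
  for await (const { id } of tunnels.list()) {
    // Save before moving on, so a later failure does not discard this token.
    await saveToken(id, await tunnels.rotateToken(id));
    rotated.push(id);
  }
  return rotated;
}
```

Returning IDs rather than tokens keeps the secrets out of any value the caller might log.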

### Certificates

Types:

- <code><a href="./src/resources/beta/tunnels/certificates.ts">BetaTunnelCertificate</a></code>

Methods:

- <code title="post /v1/tunnels/{tunnel_id}/certificates">client.beta.tunnels.certificates.<a href="./src/resources/beta/tunnels/certificates.ts">create</a>(tunnelID, { ...params }) -> BetaTunnelCertificate</code>
- <code title="get /v1/tunnels/{tunnel_id}/certificates/{certificate_id}">client.beta.tunnels.certificates.<a href="./src/resources/beta/tunnels/certificates.ts">retrieve</a>(certificateID, { ...params }) -> BetaTunnelCertificate</code>
- <code title="get /v1/tunnels/{tunnel_id}/certificates">client.beta.tunnels.certificates.<a href="./src/resources/beta/tunnels/certificates.ts">list</a>(tunnelID, { ...params }) -> BetaTunnelCertificatesPageCursor</code>
- <code title="post /v1/tunnels/{tunnel_id}/certificates/{certificate_id}/archive">client.beta.tunnels.certificates.<a href="./src/resources/beta/tunnels/certificates.ts">archive</a>(certificateID, { ...params }) -> BetaTunnelCertificate</code>
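
A sketch of replacing a tunnel's certificates: add the new one first, then archive the ones that existed before. It assumes `archive` takes the tunnel ID in `params` as `tunnel_id`, that certificates have an `id`, and that `list` returns certificates that can still be archived. The `Certificates` interface and `replaceCertificate` helper are hypothetical.

```typescript
// Hypothetical narrow view of client.beta.tunnels.certificates.
interface Certificates<Params> {
  list(tunnelID: string): AsyncIterable<{ id: string }>; // `id` is an assumed field
  create(tunnelID: string, params: Params): Promise<{ id: string }>;
  // Assumption: the parent ID is passed as `tunnel_id`.
  archive(certificateID: string, params: { tunnel_id: string }): Promise<unknown>;
}

// Hypothetical helper: returns the ID of the new certificate.
async function replaceCertificate<Params>(
  certificates: Certificates<Params>,
  tunnelID: string,
  params: Params,
): Promise<string> {
  // Record existing IDs before creating, so the new certificate is never archived.
  const previous: string[] = [];
  for await (const { id } of certificates.list(tunnelID)) previous.push(id);

  const created = await certificates.create(tunnelID, params);
  for (const id of previous) {
    await certificates.archive(id, { tunnel_id: tunnelID });
  }
  return created.id;
}
```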

## Compliance

### Review

Types:

- <code><a href="./src/resources/beta/compliance/review/review.ts">BetaComplianceReviewOrder</a></code>

#### Cases

Types:

- <code><a href="./src/resources/beta/compliance/review/cases.ts">BetaComplianceReviewCase</a></code>
- <code><a href="./src/resources/beta/compliance/review/cases.ts">BetaComplianceReviewCaseCloseReason</a></code>
- <code><a href="./src/resources/beta/compliance/review/cases.ts">BetaComplianceReviewCaseClosed</a></code>
- <code><a href="./src/resources/beta/compliance/review/cases.ts">BetaComplianceReviewCaseOpen</a></code>
- <code><a href="./src/resources/beta/compliance/review/cases.ts">BetaComplianceReviewCaseOrderBy</a></code>
- <code><a href="./src/resources/beta/compliance/review/cases.ts">BetaComplianceReviewCaseStatus</a></code>
- <code><a href="./src/resources/beta/compliance/review/cases.ts">BetaComplianceReviewCaseStatusFilter</a></code>
- <code><a href="./src/resources/beta/compliance/review/cases.ts">BetaComplianceReviewDetermination</a></code>
- <code><a href="./src/resources/beta/compliance/review/cases.ts">BetaComplianceReviewPolicyCategory</a></code>
- <code><a href="./src/resources/beta/compliance/review/cases.ts">BetaComplianceReviewRefusalAction</a></code>
- <code><a href="./src/resources/beta/compliance/review/cases.ts">BetaComplianceReviewTranscript</a></code>
- <code><a href="./src/resources/beta/compliance/review/cases.ts">BetaComplianceReviewVerdictParam</a></code>
- <code><a href="./src/resources/beta/compliance/review/cases.ts">BetaComplianceReviewViolatedPolicyCategory</a></code>

Methods:

- <code title="get /v1/compliance/review/cases/{case_id}">client.beta.compliance.review.cases.<a href="./src/resources/beta/compliance/review/cases.ts">retrieve</a>(caseID, { ...params }) -> BetaComplianceReviewCase</code>
- <code title="get /v1/compliance/review/cases">client.beta.compliance.review.cases.<a href="./src/resources/beta/compliance/review/cases.ts">list</a>({ ...params }) -> BetaComplianceReviewCasesPageCursor</code>
- <code title="post /v1/compliance/review/cases/{case_id}/respond">client.beta.compliance.review.cases.<a href="./src/resources/beta/compliance/review/cases.ts">respond</a>(caseID, { ...params }) -> BetaComplianceReviewCase</code>
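
A sketch of working through review cases with `list` and `respond`, assuming each case has an `id`. The response params are not listed here, so the caller's `decide` callback builds them, or returns `null` to leave a case alone. The `Cases` interface and `respondToCases` helper are hypothetical.

```typescript
// Hypothetical narrow view of client.beta.compliance.review.cases.
interface Cases<C, Params> {
  list(): AsyncIterable<C>;
  respond(caseID: string, params: Params): Promise<C>;
}

// Hypothetical helper; assumes each case exposes an `id`. Returns the updated cases.
async function respondToCases<C extends { id: string }, Params>(
  cases: Cases<C, Params>,
  decide: (reviewCase: C) => Params | null,
): Promise<C[]> {
  // Collect first, since responding may change what the listing returns.
  const pending: C[] = [];
  for await (const reviewCase of cases.list()) pending.push(reviewCase);

  const updated: C[] = [];
  for (const reviewCase of pending) {
    const params = decide(reviewCase);
    if (params !== null) updated.push(await cases.respond(reviewCase.id, params));
  }
  return updated;
}
```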

#### Notices

Types:

- <code><a href="./src/resources/beta/compliance/review/notices.ts">BetaComplianceReviewNotice</a></code>
- <code><a href="./src/resources/beta/compliance/review/notices.ts">BetaComplianceReviewNoticeKind</a></code>

Methods:

- <code title="get /v1/compliance/review/notices">client.beta.compliance.review.notices.<a href="./src/resources/beta/compliance/review/notices.ts">list</a>({ ...params }) -> BetaComplianceReviewNoticesPageCursor</code>

#### Items

Types:

- <code><a href="./src/resources/beta/compliance/review/items.ts">BetaComplianceReviewActor</a></code>
- <code><a href="./src/resources/beta/compliance/review/items.ts">BetaComplianceReviewAPIActor</a></code>
- <code><a href="./src/resources/beta/compliance/review/items.ts">BetaComplianceReviewContentNotCaptured</a></code>
- <code><a href="./src/resources/beta/compliance/review/items.ts">BetaComplianceReviewContentUnavailableReason</a></code>
- <code><a href="./src/resources/beta/compliance/review/items.ts">BetaComplianceReviewCreateMessageContent</a></code>
- <code><a href="./src/resources/beta/compliance/review/items.ts">BetaComplianceReviewItem</a></code>
- <code><a href="./src/resources/beta/compliance/review/items.ts">BetaComplianceReviewMessageDetails</a></code>
- <code><a href="./src/resources/beta/compliance/review/items.ts">BetaComplianceReviewSafeguardsReason</a></code>
- <code><a href="./src/resources/beta/compliance/review/items.ts">BetaComplianceReviewServiceAccountActor</a></code>
- <code><a href="./src/resources/beta/compliance/review/items.ts">BetaComplianceReviewStoredCopyUnavailable</a></code>
- <code><a href="./src/resources/beta/compliance/review/items.ts">BetaComplianceReviewUserActor</a></code>

Methods:

- <code title="get /v1/compliance/review/items/{item_id}">client.beta.compliance.review.items.<a href="./src/resources/beta/compliance/review/items.ts">retrieve</a>(itemID, { ...params }) -> BetaComplianceReviewItem</code>

## Organization

Types:

- <code><a href="./src/resources/beta/organization/organization.ts">BetaApprovalRequiredErrorDetails</a></code>
- <code><a href="./src/resources/beta/organization/organization.ts">BetaAuthorizationCheckUnavailableErrorDetails</a></code>
- <code><a href="./src/resources/beta/organization/organization.ts">BetaHumanReviewNotAvailableErrorDetails</a></code>
- <code><a href="./src/resources/beta/organization/organization.ts">BetaInvalidTagValueErrorDetails</a></code>
- <code><a href="./src/resources/beta/organization/organization.ts">BetaLegalAttestationRequiredErrorDetails</a></code>
- <code><a href="./src/resources/beta/organization/organization.ts">BetaOrganization</a></code>
- <code><a href="./src/resources/beta/organization/organization.ts">BetaOrganizationNotEligibleErrorDetails</a></code>
- <code><a href="./src/resources/beta/organization/organization.ts">BetaOrganizationRole</a></code>
- <code><a href="./src/resources/beta/organization/organization.ts">BetaReportPageTooLargeErrorDetails</a></code>
- <code><a href="./src/resources/beta/organization/organization.ts">BetaTooManyReportGroupsErrorDetails</a></code>
- <code><a href="./src/resources/beta/organization/organization.ts">BetaApprovalRequiredError</a></code>
- <code><a href="./src/resources/beta/organization/organization.ts">BetaHumanReviewNotAvailableError</a></code>
- <code><a href="./src/resources/beta/organization/organization.ts">BetaInvalidTagValueError</a></code>
- <code><a href="./src/resources/beta/organization/organization.ts">BetaLegalAttestationRequiredError</a></code>
- <code><a href="./src/resources/beta/organization/organization.ts">BetaOrganizationNotEligibleError</a></code>
- <code><a href="./src/resources/beta/organization/organization.ts">BetaReportPageTooLargeError</a></code>
- <code><a href="./src/resources/beta/organization/organization.ts">BetaTooManyReportGroupsError</a></code>
- <code><a href="./src/resources/beta/organization/organization.ts">BetaAuthorizationCheckUnavailableError</a></code>

Methods:

- <code title="get /v1/organizations/me">client.beta.organization.<a href="./src/resources/beta/organization/organization.ts">retrieve</a>() -> BetaOrganization</code>

### APIKeys

Types:

- <code><a href="./src/resources/beta/organization/api-keys.ts">BetaAPIKey</a></code>
- <code><a href="./src/resources/beta/organization/api-keys.ts">BetaAPIKeyCreatedBy</a></code>
- <code><a href="./src/resources/beta/organization/api-keys.ts">BetaAPIKeyOrganizationScope</a></code>
- <code><a href="./src/resources/beta/organization/api-keys.ts">BetaAPIKeyServiceAccountActor</a></code>
- <code><a href="./src/resources/beta/organization/api-keys.ts">BetaAPIKeyType</a></code>
- <code><a href="./src/resources/beta/organization/api-keys.ts">BetaAPIKeyUserActor</a></code>
- <code><a href="./src/resources/beta/organization/api-keys.ts">BetaAPIKeyWorkspaceScope</a></code>

Methods:

- <code title="get /v1/organizations/api_keys/{api_key_id}">client.beta.organization.apiKeys.<a href="./src/resources/beta/organization/api-keys.ts">retrieve</a>(apiKeyID) -> BetaAPIKey</code>
- <code title="post /v1/organizations/api_keys/{api_key_id}">client.beta.organization.apiKeys.<a href="./src/resources/beta/organization/api-keys.ts">update</a>(apiKeyID, { ...params }) -> BetaAPIKey</code>
- <code title="get /v1/organizations/api_keys">client.beta.organization.apiKeys.<a href="./src/resources/beta/organization/api-keys.ts">list</a>({ ...params }) -> BetaAPIKeysPage</code>
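
This resource has no `delete` method, so retiring a key would go through `update`. A sketch of deactivating the active keys in one workspace, assuming `list` accepts `status` and `workspace_id` filters and `update` accepts `status: 'inactive'`. The `APIKeys` interface and `deactivateWorkspaceKeys` helper are hypothetical.

```typescript
// Hypothetical narrow view of client.beta.organization.apiKeys.
// The filter names, status values, and `id` field are assumptions.
interface APIKeys {
  list(params: { status: 'active'; workspace_id: string }): AsyncIterable<{ id: string }>;
  update(apiKeyID: string, params: { status: 'inactive' }): Promise<unknown>;
}

// Hypothetical helper: returns the IDs of the keys it deactivated.
async function deactivateWorkspaceKeys(keys: APIKeys, workspaceID: string): Promise<string[]> {
  // Collect first: each update removes a key from the `active` result set being paged.
  const ids: string[] = [];
  for await (const key of keys.list({ status: 'active', workspace_id: workspaceID })) {
    ids.push(key.id);
  }
  for (const id of ids) {
    await keys.update(id, { status: 'inactive' });
  }
  return ids;
}
```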

### ExternalKeys

Types:

- <code><a href="./src/resources/beta/organization/external-keys.ts">BetaAWSExternalKeyConfig</a></code>
- <code><a href="./src/resources/beta/organization/external-keys.ts">BetaAzureExternalKeyConfig</a></code>
- <code><a href="./src/resources/beta/organization/external-keys.ts">BetaAzureExternalKeyConfigParam</a></code>
- <code><a href="./src/resources/beta/organization/external-keys.ts">BetaExternalKey</a></code>
- <code><a href="./src/resources/beta/organization/external-keys.ts">BetaExternalKeyAttachedAttachment</a></code>
- <code><a href="./src/resources/beta/organization/external-keys.ts">BetaExternalKeyUnattachedAttachment</a></code>
- <code><a href="./src/resources/beta/organization/external-keys.ts">BetaGCPExternalKeyConfig</a></code>
- <code><a href="./src/resources/beta/organization/external-keys.ts">ExternalKeyDeleteResponse</a></code>
- <code><a href="./src/resources/beta/organization/external-keys.ts">ExternalKeyValidateResponse</a></code>

Methods:

- <code title="post /v1/organizations/external_keys">client.beta.organization.externalKeys.<a href="./src/resources/beta/organization/external-keys.ts">create</a>({ ...params }) -> BetaExternalKey</code>
- <code title="get /v1/organizations/external_keys/{external_key_id}">client.beta.organization.externalKeys.<a href="./src/resources/beta/organization/external-keys.ts">retrieve</a>(externalKeyID) -> BetaExternalKey</code>
- <code title="post /v1/organizations/external_keys/{external_key_id}">client.beta.organization.externalKeys.<a href="./src/resources/beta/organization/external-keys.ts">update</a>(externalKeyID, { ...params }) -> BetaExternalKey</code>
- <code title="get /v1/organizations/external_keys">client.beta.organization.externalKeys.<a href="./src/resources/beta/organization/external-keys.ts">list</a>({ ...params }) -> BetaExternalKeysPageCursor</code>
- <code title="delete /v1/organizations/external_keys/{external_key_id}">client.beta.organization.externalKeys.<a href="./src/resources/beta/organization/external-keys.ts">delete</a>(externalKeyID) -> ExternalKeyDeleteResponse</code>
- <code title="post /v1/organizations/external_keys/{external_key_id}/validate">client.beta.organization.externalKeys.<a href="./src/resources/beta/organization/external-keys.ts">validate</a>(externalKeyID) -> ExternalKeyValidateResponse</code>
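
One way `create` and `validate` could be combined, as a sketch. `ExternalKeysLike` and `createAndValidateKey` are hypothetical names, the `id` field on the created key is an assumption, and the parameter and response shapes are left generic because they are defined in the linked source file.

```typescript
// Hypothetical stand-in for `client.beta.organization.externalKeys`.
// Assumption: the created key exposes its identifier as `id`.
interface ExternalKeysLike<Params, Key extends { id: string }, Validation> {
  create(params: Params): Promise<Key>;
  validate(externalKeyID: string): Promise<Validation>;
}

// Hypothetical helper: registers a key, then validates it by ID.
async function createAndValidateKey<Params, Key extends { id: string }, Validation>(
  externalKeys: ExternalKeysLike<Params, Key, Validation>,
  params: Params,
): Promise<{ key: Key; validation: Validation }> {
  const key = await externalKeys.create(params);
  const validation = await externalKeys.validate(key.id);
  return { key, validation };
}
```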

### Federation

#### Issuers

Types:

- <code><a href="./src/resources/beta/organization/federation/issuers.ts">BetaFederationIssuer</a></code>
- <code><a href="./src/resources/beta/organization/federation/issuers.ts">BetaFederationIssuerPollStatus</a></code>
- <code><a href="./src/resources/beta/organization/federation/issuers.ts">BetaJWKSDiscovery</a></code>
- <code><a href="./src/resources/beta/organization/federation/issuers.ts">BetaJWKSExplicitURL</a></code>
- <code><a href="./src/resources/beta/organization/federation/issuers.ts">BetaJWKSInline</a></code>

Methods:

- <code title="post /v1/organizations/federation_issuers">client.beta.organization.federation.issuers.<a href="./src/resources/beta/organization/federation/issuers.ts">create</a>({ ...params }) -> BetaFederationIssuer</code>
- <code title="get /v1/organizations/federation_issuers/{federation_issuer_id}">client.beta.organization.federation.issuers.<a href="./src/resources/beta/organization/federation/issuers.ts">retrieve</a>(federationIssuerID, { ...params }) -> BetaFederationIssuer</code>
- <code title="post /v1/organizations/federation_issuers/{federation_issuer_id}">client.beta.organization.federation.issuers.<a href="./src/resources/beta/organization/federation/issuers.ts">update</a>(federationIssuerID, { ...params }) -> BetaFederationIssuer</code>
- <code title="get /v1/organizations/federation_issuers">client.beta.organization.federation.issuers.<a href="./src/resources/beta/organization/federation/issuers.ts">list</a>({ ...params }) -> BetaFederationIssuersPageCursor</code>
- <code title="post /v1/organizations/federation_issuers/{federation_issuer_id}/archive">client.beta.organization.federation.issuers.<a href="./src/resources/beta/organization/federation/issuers.ts">archive</a>(federationIssuerID, { ...params }) -> BetaFederationIssuer</code>

#### Rules

Types:

- <code><a href="./src/resources/beta/organization/federation/rules/rules.ts">BetaFederationRule</a></code>
- <code><a href="./src/resources/beta/organization/federation/rules/rules.ts">BetaFederationRuleMatch</a></code>
- <code><a href="./src/resources/beta/organization/federation/rules/rules.ts">BetaFederationRuleWorkspace</a></code>
- <code><a href="./src/resources/beta/organization/federation/rules/rules.ts">BetaServiceAccountTarget</a></code>

Methods:

- <code title="post /v1/organizations/federation_rules">client.beta.organization.federation.rules.<a href="./src/resources/beta/organization/federation/rules/rules.ts">create</a>({ ...params }) -> BetaFederationRule</code>
- <code title="get /v1/organizations/federation_rules/{federation_rule_id}">client.beta.organization.federation.rules.<a href="./src/resources/beta/organization/federation/rules/rules.ts">retrieve</a>(federationRuleID, { ...params }) -> BetaFederationRule</code>
- <code title="post /v1/organizations/federation_rules/{federation_rule_id}">client.beta.organization.federation.rules.<a href="./src/resources/beta/organization/federation/rules/rules.ts">update</a>(federationRuleID, { ...params }) -> BetaFederationRule</code>
- <code title="get /v1/organizations/federation_rules">client.beta.organization.federation.rules.<a href="./src/resources/beta/organization/federation/rules/rules.ts">list</a>({ ...params }) -> BetaFederationRulesPageCursor</code>
- <code title="post /v1/organizations/federation_rules/{federation_rule_id}/archive">client.beta.organization.federation.rules.<a href="./src/resources/beta/organization/federation/rules/rules.ts">archive</a>(federationRuleID, { ...params }) -> BetaFederationRule</code>

##### Workspaces

Types:

- <code><a href="./src/resources/beta/organization/federation/rules/workspaces.ts">WorkspaceRemoveResponse</a></code>

Methods:

- <code title="get /v1/organizations/federation_rules/{federation_rule_id}/workspaces">client.beta.organization.federation.rules.workspaces.<a href="./src/resources/beta/organization/federation/rules/workspaces.ts">list</a>(federationRuleID, { ...params }) -> BetaFederationRuleWorkspacesPageCursor</code>
- <code title="post /v1/organizations/federation_rules/{federation_rule_id}/workspaces">client.beta.organization.federation.rules.workspaces.<a href="./src/resources/beta/organization/federation/rules/workspaces.ts">add</a>(federationRuleID, { ...params }) -> BetaFederationRuleWorkspace</code>
- <code title="delete /v1/organizations/federation_rules/{federation_rule_id}/workspaces/{workspace_id}">client.beta.organization.federation.rules.workspaces.<a href="./src/resources/beta/organization/federation/rules/workspaces.ts">remove</a>(workspaceID, { ...params }) -> WorkspaceRemoveResponse</code>
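
The `remove` path has two IDs, but only the last one (`workspaceID`) is positional in the signature. A minimal sketch, assuming the parent ID travels in `params` under its path name, `federation_rule_id`. `RuleWorkspacesLike` and `detachWorkspaces` are hypothetical names.

```typescript
// Hypothetical stand-in for `client.beta.organization.federation.rules.workspaces`.
// Assumption: the parent path parameter is passed as `params.federation_rule_id`.
interface RuleWorkspacesLike {
  remove(workspaceID: string, params: { federation_rule_id: string }): Promise<unknown>;
}

// Hypothetical helper: removes each workspace from one rule, one request at a time.
async function detachWorkspaces(
  workspaces: RuleWorkspacesLike,
  federationRuleID: string,
  workspaceIDs: string[],
): Promise<void> {
  for (const workspaceID of workspaceIDs) {
    await workspaces.remove(workspaceID, { federation_rule_id: federationRuleID });
  }
}
```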

### Invites

Types:

- <code><a href="./src/resources/beta/organization/invites.ts">BetaOrganizationInvite</a></code>
- <code><a href="./src/resources/beta/organization/invites.ts">InviteDeleteResponse</a></code>

Methods:

- <code title="post /v1/organizations/invites">client.beta.organization.invites.<a href="./src/resources/beta/organization/invites.ts">create</a>({ ...params }) -> BetaOrganizationInvite</code>
- <code title="get /v1/organizations/invites/{invite_id}">client.beta.organization.invites.<a href="./src/resources/beta/organization/invites.ts">retrieve</a>(inviteID) -> BetaOrganizationInvite</code>
- <code title="get /v1/organizations/invites">client.beta.organization.invites.<a href="./src/resources/beta/organization/invites.ts">list</a>({ ...params }) -> BetaOrganizationInvitesPage</code>
- <code title="delete /v1/organizations/invites/{invite_id}">client.beta.organization.invites.<a href="./src/resources/beta/organization/invites.ts">delete</a>(inviteID) -> InviteDeleteResponse</code>

### ServiceAccounts

Types:

- <code><a href="./src/resources/beta/organization/service-accounts/service-accounts.ts">BetaServiceAccount</a></code>
- <code><a href="./src/resources/beta/organization/service-accounts/service-accounts.ts">BetaServiceAccountWorkspaceMember</a></code>

Methods:

- <code title="post /v1/organizations/service_accounts">client.beta.organization.serviceAccounts.<a href="./src/resources/beta/organization/service-accounts/service-accounts.ts">create</a>({ ...params }) -> BetaServiceAccount</code>
- <code title="get /v1/organizations/service_accounts/{service_account_id}">client.beta.organization.serviceAccounts.<a href="./src/resources/beta/organization/service-accounts/service-accounts.ts">retrieve</a>(serviceAccountID, { ...params }) -> BetaServiceAccount</code>
- <code title="post /v1/organizations/service_accounts/{service_account_id}">client.beta.organization.serviceAccounts.<a href="./src/resources/beta/organization/service-accounts/service-accounts.ts">update</a>(serviceAccountID, { ...params }) -> BetaServiceAccount</code>
- <code title="get /v1/organizations/service_accounts">client.beta.organization.serviceAccounts.<a href="./src/resources/beta/organization/service-accounts/service-accounts.ts">list</a>({ ...params }) -> BetaServiceAccountsPageCursor</code>
- <code title="post /v1/organizations/service_accounts/{service_account_id}/archive">client.beta.organization.serviceAccounts.<a href="./src/resources/beta/organization/service-accounts/service-accounts.ts">archive</a>(serviceAccountID, { ...params }) -> BetaServiceAccount</code>

#### Workspaces

Types:

- <code><a href="./src/resources/beta/organization/service-accounts/workspaces.ts">WorkspaceRemoveResponse</a></code>

Methods:

- <code title="get /v1/organizations/service_accounts/{service_account_id}/workspaces">client.beta.organization.serviceAccounts.workspaces.<a href="./src/resources/beta/organization/service-accounts/workspaces.ts">list</a>(serviceAccountID, { ...params }) -> BetaServiceAccountWorkspaceMembersPageCursor</code>
- <code title="post /v1/organizations/service_accounts/{service_account_id}/workspaces">client.beta.organization.serviceAccounts.workspaces.<a href="./src/resources/beta/organization/service-accounts/workspaces.ts">add</a>(serviceAccountID, { ...params }) -> BetaServiceAccountWorkspaceMember</code>
- <code title="delete /v1/organizations/service_accounts/{service_account_id}/workspaces/{workspace_id}">client.beta.organization.serviceAccounts.workspaces.<a href="./src/resources/beta/organization/service-accounts/workspaces.ts">remove</a>(workspaceID, { ...params }) -> WorkspaceRemoveResponse</code>

### ExternalStorage

Types:

- <code><a href="./src/resources/beta/organization/external-storage.ts">BetaActiveExternalStorageStatus</a></code>
- <code><a href="./src/resources/beta/organization/external-storage.ts">BetaAvailableExternalStorageStatus</a></code>
- <code><a href="./src/resources/beta/organization/external-storage.ts">BetaAWSExternalStorageConfig</a></code>
- <code><a href="./src/resources/beta/organization/external-storage.ts">BetaAWSExternalStorageConfigParam</a></code>
- <code><a href="./src/resources/beta/organization/external-storage.ts">BetaDeletedExternalStorage</a></code>
- <code><a href="./src/resources/beta/organization/external-storage.ts">BetaDrainingExternalStorageStatus</a></code>
- <code><a href="./src/resources/beta/organization/external-storage.ts">BetaExternalStorage</a></code>
- <code><a href="./src/resources/beta/organization/external-storage.ts">BetaExternalStorageFailedCheck</a></code>
- <code><a href="./src/resources/beta/organization/external-storage.ts">BetaExternalStorageInUseErrorDetails</a></code>
- <code><a href="./src/resources/beta/organization/external-storage.ts">BetaExternalStorageInWorkspacePolicyErrorDetails</a></code>
- <code><a href="./src/resources/beta/organization/external-storage.ts">BetaExternalStorageNotAvailableErrorDetails</a></code>
- <code><a href="./src/resources/beta/organization/external-storage.ts">BetaGCPExternalStorageConfig</a></code>
- <code><a href="./src/resources/beta/organization/external-storage.ts">BetaGCPExternalStorageConfigParam</a></code>
- <code><a href="./src/resources/beta/organization/external-storage.ts">BetaGrantRequiredErrorDetails</a></code>
- <code><a href="./src/resources/beta/organization/external-storage.ts">BetaInvalidStorageARNErrorDetails</a></code>
- <code><a href="./src/resources/beta/organization/external-storage.ts">BetaPendingConfigurationExternalStorageStatus</a></code>
- <code><a href="./src/resources/beta/organization/external-storage.ts">BetaProviderNotAllowedErrorDetails</a></code>
- <code><a href="./src/resources/beta/organization/external-storage.ts">BetaStorageAlreadyRegisteredErrorDetails</a></code>
- <code><a href="./src/resources/beta/organization/external-storage.ts">BetaStorageAttachLimitReachedErrorDetails</a></code>
- <code><a href="./src/resources/beta/organization/external-storage.ts">BetaStorageCapacityReachedErrorDetails</a></code>
- <code><a href="./src/resources/beta/organization/external-storage.ts">BetaStorageChangedConcurrentlyErrorDetails</a></code>
- <code><a href="./src/resources/beta/organization/external-storage.ts">BetaStorageNotAttachableErrorDetails</a></code>
- <code><a href="./src/resources/beta/organization/external-storage.ts">BetaStorageProfileStillRequiredErrorDetails</a></code>
- <code><a href="./src/resources/beta/organization/external-storage.ts">BetaStorageVerificationFailedErrorDetails</a></code>
- <code><a href="./src/resources/beta/organization/external-storage.ts">BetaUnsupportedRegionErrorDetails</a></code>
- <code><a href="./src/resources/beta/organization/external-storage.ts">BetaExternalStorageInUseError</a></code>
- <code><a href="./src/resources/beta/organization/external-storage.ts">BetaExternalStorageInWorkspacePolicyError</a></code>
- <code><a href="./src/resources/beta/organization/external-storage.ts">BetaExternalStorageNotAvailableError</a></code>
- <code><a href="./src/resources/beta/organization/external-storage.ts">BetaGrantRequiredError</a></code>
- <code><a href="./src/resources/beta/organization/external-storage.ts">BetaInvalidStorageARNError</a></code>
- <code><a href="./src/resources/beta/organization/external-storage.ts">BetaProviderNotAllowedError</a></code>
- <code><a href="./src/resources/beta/organization/external-storage.ts">BetaStorageAttachLimitReachedError</a></code>
- <code><a href="./src/resources/beta/organization/external-storage.ts">BetaStorageCapacityReachedError</a></code>
- <code><a href="./src/resources/beta/organization/external-storage.ts">BetaStorageNotAttachableError</a></code>
- <code><a href="./src/resources/beta/organization/external-storage.ts">BetaStorageProfileStillRequiredError</a></code>
- <code><a href="./src/resources/beta/organization/external-storage.ts">BetaStorageVerificationFailedError</a></code>
- <code><a href="./src/resources/beta/organization/external-storage.ts">BetaUnsupportedRegionError</a></code>
- <code><a href="./src/resources/beta/organization/external-storage.ts">BetaStorageAlreadyRegisteredError</a></code>
- <code><a href="./src/resources/beta/organization/external-storage.ts">BetaStorageChangedConcurrentlyError</a></code>

Methods:

- <code title="post /v1/organizations/external_storage">client.beta.organization.externalStorage.<a href="./src/resources/beta/organization/external-storage.ts">create</a>({ ...params }) -> BetaExternalStorage</code>
- <code title="get /v1/organizations/external_storage/{external_storage_id}">client.beta.organization.externalStorage.<a href="./src/resources/beta/organization/external-storage.ts">retrieve</a>(externalStorageID, { ...params }) -> BetaExternalStorage</code>
- <code title="post /v1/organizations/external_storage/{external_storage_id}">client.beta.organization.externalStorage.<a href="./src/resources/beta/organization/external-storage.ts">update</a>(externalStorageID, { ...params }) -> BetaExternalStorage</code>
- <code title="get /v1/organizations/external_storage">client.beta.organization.externalStorage.<a href="./src/resources/beta/organization/external-storage.ts">list</a>({ ...params }) -> BetaExternalStoragesPageCursor</code>
- <code title="delete /v1/organizations/external_storage/{external_storage_id}">client.beta.organization.externalStorage.<a href="./src/resources/beta/organization/external-storage.ts">delete</a>(externalStorageID, { ...params }) -> BetaDeletedExternalStorage</code>
- <code title="post /v1/organizations/external_storage/{external_storage_id}/activate">client.beta.organization.externalStorage.<a href="./src/resources/beta/organization/external-storage.ts">activate</a>(externalStorageID, { ...params }) -> BetaExternalStorage</code>
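
The status type names (pending configuration, available, active, draining) suggest that `activate` is a separate step from `create`. A sketch of checking before activating, assuming `params` is optional on both calls. `ExternalStorageLike`, `activateIfReady`, and the caller-supplied `isReady` predicate are hypothetical; the predicate avoids guessing the status field's shape.

```typescript
// Hypothetical stand-in for `client.beta.organization.externalStorage`.
// Assumption: `params` may be omitted on both methods.
interface ExternalStorageLike<Storage> {
  retrieve(externalStorageID: string): Promise<Storage>;
  activate(externalStorageID: string): Promise<Storage>;
}

// Hypothetical helper: activates only when the caller's predicate accepts the
// current record; otherwise returns the retrieved record unchanged.
async function activateIfReady<Storage>(
  externalStorage: ExternalStorageLike<Storage>,
  externalStorageID: string,
  isReady: (storage: Storage) => boolean,
): Promise<Storage> {
  const current = await externalStorage.retrieve(externalStorageID);
  return isReady(current) ? externalStorage.activate(externalStorageID) : current;
}
```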

### Providers

#### Google

##### Projects

###### DataControls

Types:

- <code><a href="./src/resources/beta/organization/providers/google/projects/data-controls.ts">BetaGoogleManagedProjectBucketReference</a></code>
- <code><a href="./src/resources/beta/organization/providers/google/projects/data-controls.ts">BetaGoogleManagedProjectCMEKControl</a></code>
- <code><a href="./src/resources/beta/organization/providers/google/projects/data-controls.ts">BetaGoogleManagedProjectCMEKControlParams</a></code>
- <code><a href="./src/resources/beta/organization/providers/google/projects/data-controls.ts">BetaGoogleManagedProjectCMEKDisabled</a></code>
- <code><a href="./src/resources/beta/organization/providers/google/projects/data-controls.ts">BetaGoogleManagedProjectCMEKDisabledParams</a></code>
- <code><a href="./src/resources/beta/organization/providers/google/projects/data-controls.ts">BetaGoogleManagedProjectCMEKEnabled</a></code>
- <code><a href="./src/resources/beta/organization/providers/google/projects/data-controls.ts">BetaGoogleManagedProjectCMEKEnabledParams</a></code>
- <code><a href="./src/resources/beta/organization/providers/google/projects/data-controls.ts">BetaGoogleManagedProjectCMEKRegionActive</a></code>
- <code><a href="./src/resources/beta/organization/providers/google/projects/data-controls.ts">BetaGoogleManagedProjectCMEKRegionFailed</a></code>
- <code><a href="./src/resources/beta/organization/providers/google/projects/data-controls.ts">BetaGoogleManagedProjectCMEKRegionNotConfigured</a></code>
- <code><a href="./src/resources/beta/organization/providers/google/projects/data-controls.ts">BetaGoogleManagedProjectCMEKRegionPending</a></code>
- <code><a href="./src/resources/beta/organization/providers/google/projects/data-controls.ts">BetaGoogleManagedProjectCMEKRegionStatus</a></code>
- <code><a href="./src/resources/beta/organization/providers/google/projects/data-controls.ts">BetaGoogleManagedProjectCMEKRegionSuspended</a></code>
- <code><a href="./src/resources/beta/organization/providers/google/projects/data-controls.ts">BetaGoogleManagedProjectDataControls</a></code>
- <code><a href="./src/resources/beta/organization/providers/google/projects/data-controls.ts">BetaGoogleManagedProjectEffectiveBucket</a></code>
- <code><a href="./src/resources/beta/organization/providers/google/projects/data-controls.ts">BetaGoogleManagedProjectRetiredBucket</a></code>
- <code><a href="./src/resources/beta/organization/providers/google/projects/data-controls.ts">BetaGoogleManagedProjectRetiredKey</a></code>
- <code><a href="./src/resources/beta/organization/providers/google/projects/data-controls.ts">BetaGoogleManagedProjectStorageBucket</a></code>
- <code><a href="./src/resources/beta/organization/providers/google/projects/data-controls.ts">BetaGoogleManagedProjectStorageControl</a></code>
- <code><a href="./src/resources/beta/organization/providers/google/projects/data-controls.ts">BetaGoogleManagedProjectStorageControlParams</a></code>
- <code><a href="./src/resources/beta/organization/providers/google/projects/data-controls.ts">BetaGoogleManagedProjectStorageDisabled</a></code>
- <code><a href="./src/resources/beta/organization/providers/google/projects/data-controls.ts">BetaGoogleManagedProjectStorageDisabledParams</a></code>
- <code><a href="./src/resources/beta/organization/providers/google/projects/data-controls.ts">BetaGoogleManagedProjectStorageEnabled</a></code>
- <code><a href="./src/resources/beta/organization/providers/google/projects/data-controls.ts">BetaGoogleManagedProjectStorageEnabledParams</a></code>
- <code><a href="./src/resources/beta/organization/providers/google/projects/data-controls.ts">BetaGoogleManagedProjectStorageFailedCheck</a></code>
- <code><a href="./src/resources/beta/organization/providers/google/projects/data-controls.ts">BetaGoogleManagedProjectStorageRegionActive</a></code>
- <code><a href="./src/resources/beta/organization/providers/google/projects/data-controls.ts">BetaGoogleManagedProjectStorageRegionFailed</a></code>
- <code><a href="./src/resources/beta/organization/providers/google/projects/data-controls.ts">BetaGoogleManagedProjectStorageRegionNotConfigured</a></code>
- <code><a href="./src/resources/beta/organization/providers/google/projects/data-controls.ts">BetaGoogleManagedProjectStorageRegionPending</a></code>
- <code><a href="./src/resources/beta/organization/providers/google/projects/data-controls.ts">BetaGoogleManagedProjectStorageRegionStatus</a></code>
- <code><a href="./src/resources/beta/organization/providers/google/projects/data-controls.ts">BetaGoogleManagedProjectStorageRegionSuspended</a></code>

Methods:

- <code title="get /v1/organizations/providers/google/projects/{project_number}/data_controls">client.beta.organization.providers.google.projects.dataControls.<a href="./src/resources/beta/organization/providers/google/projects/data-controls.ts">retrieve</a>(projectNumber, { ...params }) -> BetaGoogleManagedProjectDataControls</code>
- <code title="post /v1/organizations/providers/google/projects/{project_number}/data_controls">client.beta.organization.providers.google.projects.dataControls.<a href="./src/resources/beta/organization/providers/google/projects/data-controls.ts">update</a>(projectNumber, { ...params }) -> BetaGoogleManagedProjectDataControls</code>

### Users

Types:

- <code><a href="./src/resources/beta/organization/users.ts">BetaCannotSignOutManagedMemberErrorDetails</a></code>
- <code><a href="./src/resources/beta/organization/users.ts">BetaCannotSignOutMembershipAdminErrorDetails</a></code>
- <code><a href="./src/resources/beta/organization/users.ts">BetaCannotSignOutOwnerErrorDetails</a></code>
- <code><a href="./src/resources/beta/organization/users.ts">BetaCannotSignOutPrimaryOwnerErrorDetails</a></code>
- <code><a href="./src/resources/beta/organization/users.ts">BetaCannotSignOutPrivilegedMemberErrorDetails</a></code>
- <code><a href="./src/resources/beta/organization/users.ts">BetaCannotSignOutSelfErrorDetails</a></code>
- <code><a href="./src/resources/beta/organization/users.ts">BetaOrganizationUser</a></code>
- <code><a href="./src/resources/beta/organization/users.ts">UserRemoveResponse</a></code>
- <code><a href="./src/resources/beta/organization/users.ts">BetaCannotSignOutPrimaryOwnerError</a></code>
- <code><a href="./src/resources/beta/organization/users.ts">BetaCannotSignOutSelfError</a></code>
- <code><a href="./src/resources/beta/organization/users.ts">BetaCannotSignOutManagedMemberError</a></code>
- <code><a href="./src/resources/beta/organization/users.ts">BetaCannotSignOutMembershipAdminError</a></code>
- <code><a href="./src/resources/beta/organization/users.ts">BetaCannotSignOutOwnerError</a></code>
- <code><a href="./src/resources/beta/organization/users.ts">BetaCannotSignOutPrivilegedMemberError</a></code>

Methods:

- <code title="get /v1/organizations/users/{user_id}">client.beta.organization.users.<a href="./src/resources/beta/organization/users.ts">retrieve</a>(userID) -> BetaOrganizationUser</code>
- <code title="post /v1/organizations/users/{user_id}">client.beta.organization.users.<a href="./src/resources/beta/organization/users.ts">update</a>(userID, { ...params }) -> BetaOrganizationUser</code>
- <code title="get /v1/organizations/users">client.beta.organization.users.<a href="./src/resources/beta/organization/users.ts">list</a>({ ...params }) -> BetaOrganizationUsersPage</code>
- <code title="delete /v1/organizations/users/{user_id}">client.beta.organization.users.<a href="./src/resources/beta/organization/users.ts">remove</a>(userID) -> UserRemoveResponse</code>
- <code title="post /v1/organizations/users/{user_id}/sign_out">client.beta.organization.users.<a href="./src/resources/beta/organization/users.ts">signOut</a>(userID, { ...params }) -> BetaOrganizationUser</code>
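
The `BetaCannotSignOut*` types suggest that `signOut` can be refused for some users. A minimal sketch that keeps going and records each failure, assuming a refusal surfaces as a rejected promise and that `params` is optional. `UsersLike` and `signOutAll` are hypothetical names.

```typescript
// Hypothetical stand-in for `client.beta.organization.users`.
// Assumptions: `params` may be omitted, and a refused sign-out rejects.
interface UsersLike {
  signOut(userID: string): Promise<unknown>;
}

// Hypothetical helper: attempts every sign-out and reports both outcomes.
async function signOutAll(
  users: UsersLike,
  userIDs: string[],
): Promise<{ signedOut: string[]; failed: { userID: string; error: unknown }[] }> {
  const signedOut: string[] = [];
  const failed: { userID: string; error: unknown }[] = [];
  for (const userID of userIDs) {
    try {
      await users.signOut(userID);
      signedOut.push(userID);
    } catch (error) {
      // Keep the original error so the caller can inspect its details.
      failed.push({ userID, error });
    }
  }
  return { signedOut, failed };
}
```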

### Workspaces

Types:

- <code><a href="./src/resources/beta/organization/workspaces/workspaces.ts">BetaAllowedInferenceGeo</a></code>
- <code><a href="./src/resources/beta/organization/workspaces/workspaces.ts">BetaAnthropicHumanReview</a></code>
- <code><a href="./src/resources/beta/organization/workspaces/workspaces.ts">BetaAnthropicHumanReviewParam</a></code>
- <code><a href="./src/resources/beta/organization/workspaces/workspaces.ts">BetaDataResidency</a></code>
- <code><a href="./src/resources/beta/organization/workspaces/workspaces.ts">BetaDataResidencyCreateConfig</a></code>
- <code><a href="./src/resources/beta/organization/workspaces/workspaces.ts">BetaDataResidencyUpdateConfig</a></code>
- <code><a href="./src/resources/beta/organization/workspaces/workspaces.ts">BetaExternalStorageMember</a></code>
- <code><a href="./src/resources/beta/organization/workspaces/workspaces.ts">BetaExternalStorageMemberParam</a></code>
- <code><a href="./src/resources/beta/organization/workspaces/workspaces.ts">BetaHumanReviewOnWithExternalStorageErrorDetails</a></code>
- <code><a href="./src/resources/beta/organization/workspaces/workspaces.ts">BetaInferenceDataPrivacy</a></code>
- <code><a href="./src/resources/beta/organization/workspaces/workspaces.ts">BetaInferenceDataPrivacyCreateParam</a></code>
- <code><a href="./src/resources/beta/organization/workspaces/workspaces.ts">BetaInferenceDataPrivacyUpdateParam</a></code>
- <code><a href="./src/resources/beta/organization/workspaces/workspaces.ts">BetaInternalStorage</a></code>
- <code><a href="./src/resources/beta/organization/workspaces/workspaces.ts">BetaInternalStorageParam</a></code>
- <code><a href="./src/resources/beta/organization/workspaces/workspaces.ts">BetaNoBillingWorkspaceRole</a></code>
- <code><a href="./src/resources/beta/organization/workspaces/workspaces.ts">BetaNoStorage</a></code>
- <code><a href="./src/resources/beta/organization/workspaces/workspaces.ts">BetaNoStorageParam</a></code>
- <code><a href="./src/resources/beta/organization/workspaces/workspaces.ts">BetaStorageMember</a></code>
- <code><a href="./src/resources/beta/organization/workspaces/workspaces.ts">BetaStorageMemberParam</a></code>
- <code><a href="./src/resources/beta/organization/workspaces/workspaces.ts">BetaTranscriptsStorageRequiredErrorDetails</a></code>
- <code><a href="./src/resources/beta/organization/workspaces/workspaces.ts">BetaWorkspace</a></code>
- <code><a href="./src/resources/beta/organization/workspaces/workspaces.ts">BetaWorkspaceChangedConcurrentlyErrorDetails</a></code>
- <code><a href="./src/resources/beta/organization/workspaces/workspaces.ts">BetaWorkspaceChangedConcurrentlyField</a></code>
- <code><a href="./src/resources/beta/organization/workspaces/workspaces.ts">BetaWorkspaceMember</a></code>
- <code><a href="./src/resources/beta/organization/workspaces/workspaces.ts">BetaWorkspaceRole</a></code>
- <code><a href="./src/resources/beta/organization/workspaces/workspaces.ts">BetaHumanReviewOnWithExternalStorageError</a></code>
- <code><a href="./src/resources/beta/organization/workspaces/workspaces.ts">BetaTranscriptsStorageRequiredError</a></code>
- <code><a href="./src/resources/beta/organization/workspaces/workspaces.ts">BetaWorkspaceChangedConcurrentlyError</a></code>

Methods:

- <code title="post /v1/organizations/workspaces">client.beta.organization.workspaces.<a href="./src/resources/beta/organization/workspaces/workspaces.ts">create</a>({ ...params }) -> BetaWorkspace</code>
- <code title="get /v1/organizations/workspaces/{workspace_id}">client.beta.organization.workspaces.<a href="./src/resources/beta/organization/workspaces/workspaces.ts">retrieve</a>(workspaceID, { ...params }) -> BetaWorkspace</code>
- <code title="post /v1/organizations/workspaces/{workspace_id}">client.beta.organization.workspaces.<a href="./src/resources/beta/organization/workspaces/workspaces.ts">update</a>(workspaceID, { ...params }) -> BetaWorkspace</code>
- <code title="get /v1/organizations/workspaces">client.beta.organization.workspaces.<a href="./src/resources/beta/organization/workspaces/workspaces.ts">list</a>({ ...params }) -> BetaWorkspacesPage</code>
- <code title="post /v1/organizations/workspaces/{workspace_id}/archive">client.beta.organization.workspaces.<a href="./src/resources/beta/organization/workspaces/workspaces.ts">archive</a>(workspaceID, { ...params }) -> BetaWorkspace</code>

#### RateLimits

Types:

- <code><a href="./src/resources/beta/organization/workspaces/rate-limits.ts">BetaWorkspaceRateLimit</a></code>
- <code><a href="./src/resources/beta/organization/workspaces/rate-limits.ts">BetaWorkspaceRateLimitOrganizationSource</a></code>
- <code><a href="./src/resources/beta/organization/workspaces/rate-limits.ts">BetaWorkspaceRateLimitType</a></code>
- <code><a href="./src/resources/beta/organization/workspaces/rate-limits.ts">BetaWorkspaceRateLimitUpdateValue</a></code>
- <code><a href="./src/resources/beta/organization/workspaces/rate-limits.ts">BetaWorkspaceRateLimitValue</a></code>
- <code><a href="./src/resources/beta/organization/workspaces/rate-limits.ts">BetaWorkspaceRateLimitWorkspaceSource</a></code>

Methods:

- <code title="post /v1/organizations/workspaces/{workspace_id}/rate_limits/{rate_limit_id}">client.beta.organization.workspaces.rateLimits.<a href="./src/resources/beta/organization/workspaces/rate-limits.ts">update</a>(rateLimitID, { ...params }) -> BetaWorkspaceRateLimit</code>
- <code title="get /v1/organizations/workspaces/{workspace_id}/rate_limits">client.beta.organization.workspaces.rateLimits.<a href="./src/resources/beta/organization/workspaces/rate-limits.ts">list</a>(workspaceID, { ...params }) -> BetaWorkspaceRateLimitsPageCursor</code>

#### Members

Types:

- <code><a href="./src/resources/beta/organization/workspaces/members.ts">MemberRemoveResponse</a></code>

Methods:

- <code title="get /v1/organizations/workspaces/{workspace_id}/members/{user_id}">client.beta.organization.workspaces.members.<a href="./src/resources/beta/organization/workspaces/members.ts">retrieve</a>(userID, { ...params }) -> BetaWorkspaceMember</code>
- <code title="post /v1/organizations/workspaces/{workspace_id}/members/{user_id}">client.beta.organization.workspaces.members.<a href="./src/resources/beta/organization/workspaces/members.ts">update</a>(userID, { ...params }) -> BetaWorkspaceMember</code>
- <code title="get /v1/organizations/workspaces/{workspace_id}/members">client.beta.organization.workspaces.members.<a href="./src/resources/beta/organization/workspaces/members.ts">list</a>(workspaceID, { ...params }) -> BetaWorkspaceMembersPage</code>
- <code title="post /v1/organizations/workspaces/{workspace_id}/members">client.beta.organization.workspaces.members.<a href="./src/resources/beta/organization/workspaces/members.ts">add</a>(workspaceID, { ...params }) -> BetaWorkspaceMember</code>
- <code title="delete /v1/organizations/workspaces/{workspace_id}/members/{user_id}">client.beta.organization.workspaces.members.<a href="./src/resources/beta/organization/workspaces/members.ts">remove</a>(userID, { ...params }) -> MemberRemoveResponse</code>
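
`update` takes the user ID positionally while `add` takes the workspace ID. A sketch of an "update or add" flow, assuming the parameter names `workspace_id`, `user_id`, and `workspace_role`, and assuming a missing member rejects with an error whose `status` is 404. `MembersLike`, `isNotFound`, and `ensureMember` are hypothetical names.

```typescript
// Hypothetical stand-in for `client.beta.organization.workspaces.members`.
// Assumption: the parameter names below match the SDK's params types.
interface MembersLike<Role, Member> {
  update(userID: string, params: { workspace_id: string; workspace_role: Role }): Promise<Member>;
  add(workspaceID: string, params: { user_id: string; workspace_role: Role }): Promise<Member>;
}

// Assumption: HTTP errors carry a numeric `status` property.
function isNotFound(error: unknown): boolean {
  return typeof error === 'object' && error !== null && (error as { status?: unknown }).status === 404;
}

// Hypothetical helper: changes the role if the member exists, otherwise adds them.
async function ensureMember<Role, Member>(
  members: MembersLike<Role, Member>,
  workspaceID: string,
  userID: string,
  role: Role,
): Promise<Member> {
  try {
    return await members.update(userID, { workspace_id: workspaceID, workspace_role: role });
  } catch (error) {
    // Only a 404 falls back to `add`; any other error propagates.
    if (!isNotFound(error)) throw error;
    return members.add(workspaceID, { user_id: userID, workspace_role: role });
  }
}
```

A 404 could also mean the workspace itself does not exist, in which case the `add` call would be expected to fail as well.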

#### ServiceAccounts

Types:

- <code><a href="./src/resources/beta/organization/workspaces/service-accounts.ts">ServiceAccountRemoveResponse</a></code>

Methods:

- <code title="get /v1/organizations/workspaces/{workspace_id}/service_accounts/{service_account_id}">client.beta.organization.workspaces.serviceAccounts.<a href="./src/resources/beta/organization/workspaces/service-accounts.ts">retrieve</a>(serviceAccountID, { ...params }) -> BetaServiceAccountWorkspaceMember</code>
- <code title="post /v1/organizations/workspaces/{workspace_id}/service_accounts/{service_account_id}">client.beta.organization.workspaces.serviceAccounts.<a href="./src/resources/beta/organization/workspaces/service-accounts.ts">update</a>(serviceAccountID, { ...params }) -> BetaServiceAccountWorkspaceMember</code>
- <code title="get /v1/organizations/workspaces/{workspace_id}/service_accounts">client.beta.organization.workspaces.serviceAccounts.<a href="./src/resources/beta/organization/workspaces/service-accounts.ts">list</a>(workspaceID, { ...params }) -> BetaServiceAccountWorkspaceMembersPageCursor</code>
- <code title="post /v1/organizations/workspaces/{workspace_id}/service_accounts">client.beta.organization.workspaces.serviceAccounts.<a href="./src/resources/beta/organization/workspaces/service-accounts.ts">add</a>(workspaceID, { ...params }) -> BetaServiceAccountWorkspaceMember</code>
- <code title="delete /v1/organizations/workspaces/{workspace_id}/service_accounts/{service_account_id}">client.beta.organization.workspaces.serviceAccounts.<a href="./src/resources/beta/organization/workspaces/service-accounts.ts">remove</a>(serviceAccountID, { ...params }) -> ServiceAccountRemoveResponse</code>

### RateLimits

Types:

- <code><a href="./src/resources/beta/organization/rate-limits.ts">BetaOrganizationRateLimit</a></code>
- <code><a href="./src/resources/beta/organization/rate-limits.ts">BetaOrganizationRateLimitBatchGroup</a></code>
- <code><a href="./src/resources/beta/organization/rate-limits.ts">BetaOrganizationRateLimitFilesGroup</a></code>
- <code><a href="./src/resources/beta/organization/rate-limits.ts">BetaOrganizationRateLimitModelGroup</a></code>
- <code><a href="./src/resources/beta/organization/rate-limits.ts">BetaOrganizationRateLimitSkillsGroup</a></code>
- <code><a href="./src/resources/beta/organization/rate-limits.ts">BetaOrganizationRateLimitTokenCountGroup</a></code>
- <code><a href="./src/resources/beta/organization/rate-limits.ts">BetaOrganizationRateLimitValue</a></code>
- <code><a href="./src/resources/beta/organization/rate-limits.ts">BetaOrganizationRateLimitWebSearchGroup</a></code>

Methods:

- <code title="get /v1/organizations/rate_limits">client.beta.organization.rateLimits.<a href="./src/resources/beta/organization/rate-limits.ts">list</a>({ ...params }) -> BetaOrganizationRateLimitsPageCursor</code>
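
`list` returns a cursor page rather than an array. A minimal sketch for gathering items into memory follows, assuming the value returned by `list` is async-iterable and fetches further pages as iteration proceeds. `collect` is a hypothetical helper, not part of the SDK.

```typescript
// Hypothetical helper. Assumption: `items` yields entries across all pages.
async function collect<T>(items: AsyncIterable<T>, max = Infinity): Promise<T[]> {
  const out: T[] = [];
  if (max <= 0) return out;
  for await (const item of items) {
    out.push(item);
    // Stop iterating once the cap is reached so no further items are pulled.
    if (out.length >= max) break;
  }
  return out;
}
```

For example, `await collect(client.beta.organization.rateLimits.list(), 100)` would return at most 100 entries, assuming `params` is optional for this method.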

### ComplianceSettings

Types:

- <code><a href="./src/resources/beta/organization/compliance-settings.ts">BetaAccessTransparency</a></code>
- <code><a href="./src/resources/beta/organization/compliance-settings.ts">BetaComplianceSettings</a></code>
- <code><a href="./src/resources/beta/organization/compliance-settings.ts">BetaComplianceSettingsState</a></code>
- <code><a href="./src/resources/beta/organization/compliance-settings.ts">BetaComplianceSettingsStateDisabled</a></code>
- <code><a href="./src/resources/beta/organization/compliance-settings.ts">BetaComplianceSettingsStateDisabledParam</a></code>
- <code><a href="./src/resources/beta/organization/compliance-settings.ts">BetaComplianceSettingsStateEnabled</a></code>
- <code><a href="./src/resources/beta/organization/compliance-settings.ts">BetaComplianceSettingsStateEnabledParam</a></code>
- <code><a href="./src/resources/beta/organization/compliance-settings.ts">BetaComplianceSettingsStateParam</a></code>

Methods:

- <code title="get /v1/organizations/compliance_settings">client.beta.organization.complianceSettings.<a href="./src/resources/beta/organization/compliance-settings.ts">retrieve</a>({ ...params }) -> BetaComplianceSettings</code>
- <code title="post /v1/organizations/compliance_settings">client.beta.organization.complianceSettings.<a href="./src/resources/beta/organization/compliance-settings.ts">update</a>({ ...params }) -> BetaComplianceSettings</code>
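
Both methods return `BetaComplianceSettings`, so they can be combined into a check-then-write step. A minimal sketch follows, assuming `retrieve` can be called without params. The settings and params shapes are left generic because their fields are not listed here, and `SettingsApi` and `ensureSettings` are hypothetical names.

```typescript
// Hypothetical narrow view of `complianceSettings`.
// Assumption: `retrieve` accepts no required params.
interface SettingsApi<S, P> {
  retrieve(): Promise<S>;
  update(params: P): Promise<S>;
}

// Issues an update only when the current settings fail the caller's check.
async function ensureSettings<S, P>(
  api: SettingsApi<S, P>,
  isDesired: (current: S) => boolean,
  params: P,
): Promise<S> {
  const current = await api.retrieve();
  return isDesired(current) ? current : api.update(params);
}
```

Skipping the write when nothing needs to change keeps repeated runs from issuing redundant updates.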

### IPAllowlist

Types:

- <code><a href="./src/resources/beta/organization/ip-allowlist.ts">BetaIPAllowlist</a></code>
- <code><a href="./src/resources/beta/organization/ip-allowlist.ts">BetaIPAllowlistAdminAccess</a></code>
- <code><a href="./src/resources/beta/organization/ip-allowlist.ts">BetaIPAllowlistAdminAccessAnyAddress</a></code>
- <code><a href="./src/resources/beta/organization/ip-allowlist.ts">BetaIPAllowlistAdminAccessListedAddressesOnly</a></code>
- <code><a href="./src/resources/beta/organization/ip-allowlist.ts">BetaIPAllowlistBusyErrorDetails</a></code>
- <code><a href="./src/resources/beta/organization/ip-allowlist.ts">BetaIPAllowlistCannotRemoveLastRangeErrorDetails</a></code>
- <code><a href="./src/resources/beta/organization/ip-allowlist.ts">BetaIPAllowlistChangesDisabledErrorDetails</a></code>
- <code><a href="./src/resources/beta/organization/ip-allowlist.ts">BetaIPAllowlistDuplicateRangeErrorDetails</a></code>
- <code><a href="./src/resources/beta/organization/ip-allowlist.ts">BetaIPAllowlistEnforcement</a></code>
- <code><a href="./src/resources/beta/organization/ip-allowlist.ts">BetaIPAllowlistEnforcementDisabled</a></code>
- <code><a href="./src/resources/beta/organization/ip-allowlist.ts">BetaIPAllowlistEnforcementEnabled</a></code>
- <code><a href="./src/resources/beta/organization/ip-allowlist.ts">BetaIPAllowlistRangeTooBroadErrorDetails</a></code>
- <code><a href="./src/resources/beta/organization/ip-allowlist.ts">BetaIPAllowlistTooManyChangesErrorDetails</a></code>
- <code><a href="./src/resources/beta/organization/ip-allowlist.ts">BetaIPAllowlistTooManyRangesErrorDetails</a></code>
- <code><a href="./src/resources/beta/organization/ip-allowlist.ts">BetaIPAllowlistVersionMismatchErrorDetails</a></code>
- <code><a href="./src/resources/beta/organization/ip-allowlist.ts">BetaIPAllowlistWouldLockOutErrorDetails</a></code>
- <code><a href="./src/resources/beta/organization/ip-allowlist.ts">BetaIPAllowlistCannotRemoveLastRangeError</a></code>
- <code><a href="./src/resources/beta/organization/ip-allowlist.ts">BetaIPAllowlistDuplicateRangeError</a></code>
- <code><a href="./src/resources/beta/organization/ip-allowlist.ts">BetaIPAllowlistRangeTooBroadError</a></code>
- <code><a href="./src/resources/beta/organization/ip-allowlist.ts">BetaIPAllowlistTooManyChangesError</a></code>
- <code><a href="./src/resources/beta/organization/ip-allowlist.ts">BetaIPAllowlistTooManyRangesError</a></code>
- <code><a href="./src/resources/beta/organization/ip-allowlist.ts">BetaIPAllowlistWouldLockOutError</a></code>
- <code><a href="./src/resources/beta/organization/ip-allowlist.ts">BetaIPAllowlistChangesDisabledError</a></code>
- <code><a href="./src/resources/beta/organization/ip-allowlist.ts">BetaIPAllowlistBusyError</a></code>
- <code><a href="./src/resources/beta/organization/ip-allowlist.ts">BetaIPAllowlistVersionMismatchError</a></code>

Methods:

- <code title="get /v1/organizations/ip_allowlist">client.beta.organization.ipAllowlist.<a href="./src/resources/beta/organization/ip-allowlist.ts">retrieve</a>({ ...params }) -> BetaIPAllowlist</code>
- <code title="post /v1/organizations/ip_allowlist">client.beta.organization.ipAllowlist.<a href="./src/resources/beta/organization/ip-allowlist.ts">update</a>({ ...params }) -> BetaIPAllowlist</code>
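
The name `BetaIPAllowlistVersionMismatchError` suggests that `update` can be rejected when the allowlist has changed since it was last read. Assuming that reading is correct, a read-modify-write loop is one way to handle it. The sketch leaves both the params shape and the error check to the caller; `AllowlistApi` and `updateWithRetry` are hypothetical names.

```typescript
// Hypothetical narrow view of `ipAllowlist`.
// Assumption: `retrieve` accepts no required params.
interface AllowlistApi<A, P> {
  retrieve(): Promise<A>;
  update(params: P): Promise<A>;
}

// Re-reads the allowlist before every attempt so params are built from fresh state.
async function updateWithRetry<A, P>(
  api: AllowlistApi<A, P>,
  buildParams: (current: A) => P,
  isVersionMismatch: (err: unknown) => boolean,
  maxAttempts = 3,
): Promise<A> {
  for (let attempt = 1; ; attempt++) {
    const current = await api.retrieve();
    try {
      return await api.update(buildParams(current));
    } catch (err) {
      // Rethrow other errors, and give up after the final attempt.
      if (attempt >= maxAttempts || !isVersionMismatch(err)) throw err;
    }
  }
}
```

Only version mismatches are retried here, since errors such as `BetaIPAllowlistWouldLockOutError` would likely fail again with the same input.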

### Analytics

Types:

- <code><a href="./src/resources/beta/organization/analytics/analytics.ts">BetaAnalyticsActor</a></code>
- <code><a href="./src/resources/beta/organization/analytics/analytics.ts">BetaAnalyticsActorType</a></code>
- <code><a href="./src/resources/beta/organization/analytics/analytics.ts">BetaAnalyticsAPIActor</a></code>
- <code><a href="./src/resources/beta/organization/analytics/analytics.ts">BetaAnalyticsArtifactActivity</a></code>
- <code><a href="./src/resources/beta/organization/analytics/analytics.ts">BetaAnalyticsArtifactGroupBy</a></code>
- <code><a href="./src/resources/beta/organization/analytics/analytics.ts">BetaAnalyticsChatCoworkUnifiedChatMetrics</a></code>
- <code><a href="./src/resources/beta/organization/analytics/analytics.ts">BetaAnalyticsChatCoworkUnifiedMetrics</a></code>
- <code><a href="./src/resources/beta/organization/analytics/analytics.ts">BetaAnalyticsChatCoworkUnifiedSessionsMetrics</a></code>
- <code><a href="./src/resources/beta/organization/analytics/analytics.ts">BetaAnalyticsChatMetrics</a></code>
- <code><a href="./src/resources/beta/organization/analytics/analytics.ts">BetaAnalyticsClaudeCodeMetrics</a></code>
- <code><a href="./src/resources/beta/organization/analytics/analytics.ts">BetaAnalyticsClaudeTagCategory</a></code>
- <code><a href="./src/resources/beta/organization/analytics/analytics.ts">BetaAnalyticsClaudeTagMetrics</a></code>
- <code><a href="./src/resources/beta/organization/analytics/analytics.ts">BetaAnalyticsConnectorActivity</a></code>
- <code><a href="./src/resources/beta/organization/analytics/analytics.ts">BetaAnalyticsConnectorChatCoworkUnifiedChatMetrics</a></code>
- <code><a href="./src/resources/beta/organization/analytics/analytics.ts">BetaAnalyticsConnectorChatCoworkUnifiedMetrics</a></code>
- <code><a href="./src/resources/beta/organization/analytics/analytics.ts">BetaAnalyticsConnectorChatCoworkUnifiedSessionsMetrics</a></code>
- <code><a href="./src/resources/beta/organization/analytics/analytics.ts">BetaAnalyticsConnectorChatMetrics</a></code>
- <code><a href="./src/resources/beta/organization/analytics/analytics.ts">BetaAnalyticsConnectorClaudeCodeMetrics</a></code>
- <code><a href="./src/resources/beta/organization/analytics/analytics.ts">BetaAnalyticsConnectorCoworkMetrics</a></code>
- <code><a href="./src/resources/beta/organization/analytics/analytics.ts">BetaAnalyticsConnectorGroupBy</a></code>
- <code><a href="./src/resources/beta/organization/analytics/analytics.ts">BetaAnalyticsConnectorOfficeMetrics</a></code>
- <code><a href="./src/resources/beta/organization/analytics/analytics.ts">BetaAnalyticsConnectorOfficeProductMetrics</a></code>
- <code><a href="./src/resources/beta/organization/analytics/analytics.ts">BetaAnalyticsContextWindow</a></code>
- <code><a href="./src/resources/beta/organization/analytics/analytics.ts">BetaAnalyticsCoreCodeMetrics</a></code>
- <code><a href="./src/resources/beta/organization/analytics/analytics.ts">BetaAnalyticsCostBucketedResult</a></code>
- <code><a href="./src/resources/beta/organization/analytics/analytics.ts">BetaAnalyticsCostReportTimeBucket</a></code>
- <code><a href="./src/resources/beta/organization/analytics/analytics.ts">BetaAnalyticsCostType</a></code>
- <code><a href="./src/resources/beta/organization/analytics/analytics.ts">BetaAnalyticsCostUsersItem</a></code>
- <code><a href="./src/resources/beta/organization/analytics/analytics.ts">BetaAnalyticsCoworkMetrics</a></code>
- <code><a href="./src/resources/beta/organization/analytics/analytics.ts">BetaAnalyticsDesignMetrics</a></code>
- <code><a href="./src/resources/beta/organization/analytics/analytics.ts">BetaAnalyticsFederatedActor</a></code>
- <code><a href="./src/resources/beta/organization/analytics/analytics.ts">BetaAnalyticsFederatedActorAWSProvider</a></code>
- <code><a href="./src/resources/beta/organization/analytics/analytics.ts">BetaAnalyticsFederatedActorAzureProvider</a></code>
- <code><a href="./src/resources/beta/organization/analytics/analytics.ts">BetaAnalyticsFederatedActorGCPProvider</a></code>
- <code><a href="./src/resources/beta/organization/analytics/analytics.ts">BetaAnalyticsFederatedActorOIDCProvider</a></code>
- <code><a href="./src/resources/beta/organization/analytics/analytics.ts">BetaAnalyticsFederatedActorProvider</a></code>
- <code><a href="./src/resources/beta/organization/analytics/analytics.ts">BetaAnalyticsGroupedCostType</a></code>
- <code><a href="./src/resources/beta/organization/analytics/analytics.ts">BetaAnalyticsInferenceGeoFilter</a></code>
- <code><a href="./src/resources/beta/organization/analytics/analytics.ts">BetaAnalyticsLinesOfCode</a></code>
- <code><a href="./src/resources/beta/organization/analytics/analytics.ts">BetaAnalyticsOfficeMetrics</a></code>
- <code><a href="./src/resources/beta/organization/analytics/analytics.ts">BetaAnalyticsOfficeProductMetrics</a></code>
- <code><a href="./src/resources/beta/organization/analytics/analytics.ts">BetaAnalyticsOrder</a></code>
- <code><a href="./src/resources/beta/organization/analytics/analytics.ts">BetaAnalyticsPluginActivity</a></code>
- <code><a href="./src/resources/beta/organization/analytics/analytics.ts">BetaAnalyticsPluginChatCoworkUnifiedMetrics</a></code>
- <code><a href="./src/resources/beta/organization/analytics/analytics.ts">BetaAnalyticsPluginClaudeCodeMetrics</a></code>
- <code><a href="./src/resources/beta/organization/analytics/analytics.ts">BetaAnalyticsPluginCoworkMetrics</a></code>
- <code><a href="./src/resources/beta/organization/analytics/analytics.ts">BetaAnalyticsPluginGroupBy</a></code>
- <code><a href="./src/resources/beta/organization/analytics/analytics.ts">BetaAnalyticsProductFilter</a></code>
- <code><a href="./src/resources/beta/organization/analytics/analytics.ts">BetaAnalyticsProjectActivity</a></code>
- <code><a href="./src/resources/beta/organization/analytics/analytics.ts">BetaAnalyticsProjectCreatorActor</a></code>
- <code><a href="./src/resources/beta/organization/analytics/analytics.ts">BetaAnalyticsProjectGroupBy</a></code>
- <code><a href="./src/resources/beta/organization/analytics/analytics.ts">BetaAnalyticsReportUserActor</a></code>
- <code><a href="./src/resources/beta/organization/analytics/analytics.ts">BetaAnalyticsScienceMetrics</a></code>
- <code><a href="./src/resources/beta/organization/analytics/analytics.ts">BetaAnalyticsServerToolUse</a></code>
- <code><a href="./src/resources/beta/organization/analytics/analytics.ts">BetaAnalyticsServiceAccountActor</a></code>
- <code><a href="./src/resources/beta/organization/analytics/analytics.ts">BetaAnalyticsServiceTier</a></code>
- <code><a href="./src/resources/beta/organization/analytics/analytics.ts">BetaAnalyticsSessionProjectActivity</a></code>
- <code><a href="./src/resources/beta/organization/analytics/analytics.ts">BetaAnalyticsSessionProjectGroupBy</a></code>
- <code><a href="./src/resources/beta/organization/analytics/analytics.ts">BetaAnalyticsSessionProjectStatus</a></code>
- <code><a href="./src/resources/beta/organization/analytics/analytics.ts">BetaAnalyticsSingleDayActivitySummary</a></code>
- <code><a href="./src/resources/beta/organization/analytics/analytics.ts">BetaAnalyticsSkillActivity</a></code>
- <code><a href="./src/resources/beta/organization/analytics/analytics.ts">BetaAnalyticsSkillChatCoworkUnifiedChatMetrics</a></code>
- <code><a href="./src/resources/beta/organization/analytics/analytics.ts">BetaAnalyticsSkillChatCoworkUnifiedMetrics</a></code>
- <code><a href="./src/resources/beta/organization/analytics/analytics.ts">BetaAnalyticsSkillChatCoworkUnifiedSessionsMetrics</a></code>
- <code><a href="./src/resources/beta/organization/analytics/analytics.ts">BetaAnalyticsSkillChatMetrics</a></code>
- <code><a href="./src/resources/beta/organization/analytics/analytics.ts">BetaAnalyticsSkillClaudeCodeMetrics</a></code>
- <code><a href="./src/resources/beta/organization/analytics/analytics.ts">BetaAnalyticsSkillCoworkMetrics</a></code>
- <code><a href="./src/resources/beta/organization/analytics/analytics.ts">BetaAnalyticsSkillGroupBy</a></code>
- <code><a href="./src/resources/beta/organization/analytics/analytics.ts">BetaAnalyticsSkillOfficeMetrics</a></code>
- <code><a href="./src/resources/beta/organization/analytics/analytics.ts">BetaAnalyticsSkillOfficeProductMetrics</a></code>
- <code><a href="./src/resources/beta/organization/analytics/analytics.ts">BetaAnalyticsSpeed</a></code>
- <code><a href="./src/resources/beta/organization/analytics/analytics.ts">BetaAnalyticsTimeBucketWidth</a></code>
- <code><a href="./src/resources/beta/organization/analytics/analytics.ts">BetaAnalyticsTokenType</a></code>
- <code><a href="./src/resources/beta/organization/analytics/analytics.ts">BetaAnalyticsToolActionCounts</a></code>
- <code><a href="./src/resources/beta/organization/analytics/analytics.ts">BetaAnalyticsToolActions</a></code>
- <code><a href="./src/resources/beta/organization/analytics/analytics.ts">BetaAnalyticsUsageBucketedResult</a></code>
- <code><a href="./src/resources/beta/organization/analytics/analytics.ts">BetaAnalyticsUsageCostInferenceGeo</a></code>
- <code><a href="./src/resources/beta/organization/analytics/analytics.ts">BetaAnalyticsUsageCostProductFilter</a></code>
- <code><a href="./src/resources/beta/organization/analytics/analytics.ts">BetaAnalyticsUsageCostSortOrder</a></code>
- <code><a href="./src/resources/beta/organization/analytics/analytics.ts">BetaAnalyticsUsageReportTimeBucket</a></code>
- <code><a href="./src/resources/beta/organization/analytics/analytics.ts">BetaAnalyticsUsageUsersItem</a></code>
- <code><a href="./src/resources/beta/organization/analytics/analytics.ts">BetaAnalyticsUser</a></code>
- <code><a href="./src/resources/beta/organization/analytics/analytics.ts">BetaAnalyticsUserActivity</a></code>
- <code><a href="./src/resources/beta/organization/analytics/analytics.ts">BetaAnalyticsUserActor</a></code>
- <code><a href="./src/resources/beta/organization/analytics/analytics.ts">BetaAnalyticsUserGroupBy</a></code>

#### Summaries

Methods:

- <code title="get /v1/organizations/analytics/summaries">client.beta.organization.analytics.summaries.<a href="./src/resources/beta/organization/analytics/summaries.ts">list</a>({ ...params }) -> BetaAnalyticsSingleDayActivitySummariesPageCursor</code>

#### Users

Methods:

- <code title="get /v1/organizations/analytics/users">client.beta.organization.analytics.users.<a href="./src/resources/beta/organization/analytics/users.ts">list</a>({ ...params }) -> BetaAnalyticsUserActivitiesPageCursor</code>

#### Apps

##### Chat

###### Projects

Methods:

- <code title="get /v1/organizations/analytics/apps/chat/projects">client.beta.organization.analytics.apps.chat.projects.<a href="./src/resources/beta/organization/analytics/apps/chat/projects.ts">list</a>({ ...params }) -> BetaAnalyticsProjectActivitiesPageCursor</code>

#### Projects

Methods:

- <code title="get /v1/organizations/analytics/projects">client.beta.organization.analytics.projects.<a href="./src/resources/beta/organization/analytics/projects.ts">list</a>({ ...params }) -> BetaAnalyticsSessionProjectActivitiesPageCursor</code>

#### Connectors

Methods:

- <code title="get /v1/organizations/analytics/connectors">client.beta.organization.analytics.connectors.<a href="./src/resources/beta/organization/analytics/connectors.ts">list</a>({ ...params }) -> BetaAnalyticsConnectorActivitiesPageCursor</code>

#### Plugins

Methods:

- <code title="get /v1/organizations/analytics/plugins">client.beta.organization.analytics.plugins.<a href="./src/resources/beta/organization/analytics/plugins.ts">list</a>({ ...params }) -> BetaAnalyticsPluginActivitiesPageCursor</code>

#### Skills

Methods:

- <code title="get /v1/organizations/analytics/skills">client.beta.organization.analytics.skills.<a href="./src/resources/beta/organization/analytics/skills.ts">list</a>({ ...params }) -> BetaAnalyticsSkillActivitiesPageCursor</code>

#### Artifacts

Methods:

- <code title="get /v1/organizations/analytics/artifacts">client.beta.organization.analytics.artifacts.<a href="./src/resources/beta/organization/analytics/artifacts.ts">list</a>({ ...params }) -> BetaAnalyticsArtifactActivitiesPageCursor</code>

#### Usage

Types:

- <code><a href="./src/resources/beta/organization/analytics/usage.ts">BetaAnalyticsUsageGroup</a></code>
- <code><a href="./src/resources/beta/organization/analytics/usage.ts">BetaAnalyticsUsageGroupBy</a></code>
- <code><a href="./src/resources/beta/organization/analytics/usage.ts">BetaAnalyticsUsageItem</a></code>
- <code><a href="./src/resources/beta/organization/analytics/usage.ts">BetaAnalyticsUsageMetrics</a></code>
- <code><a href="./src/resources/beta/organization/analytics/usage.ts">BetaAnalyticsUsageOrderBy</a></code>

Methods:

- <code title="get /v1/organizations/analytics/usage">client.beta.organization.analytics.usage.<a href="./src/resources/beta/organization/analytics/usage.ts">list</a>({ ...params }) -> BetaAnalyticsUsageItemsReportPageCursor</code>

#### Cost

Types:

- <code><a href="./src/resources/beta/organization/analytics/cost.ts">BetaAnalyticsCostGroup</a></code>
- <code><a href="./src/resources/beta/organization/analytics/cost.ts">BetaAnalyticsCostGroupBy</a></code>
- <code><a href="./src/resources/beta/organization/analytics/cost.ts">BetaAnalyticsCostItem</a></code>
- <code><a href="./src/resources/beta/organization/analytics/cost.ts">BetaAnalyticsCostMetrics</a></code>
- <code><a href="./src/resources/beta/organization/analytics/cost.ts">BetaAnalyticsCostOrderBy</a></code>

Methods:

- <code title="get /v1/organizations/analytics/cost">client.beta.organization.analytics.cost.<a href="./src/resources/beta/organization/analytics/cost.ts">list</a>({ ...params }) -> BetaAnalyticsCostItemsReportPageCursor</code>

#### UsageReport

Methods:

- <code title="get /v1/organizations/analytics/usage_report">client.beta.organization.analytics.usageReport.<a href="./src/resources/beta/organization/analytics/usage-report.ts">list</a>({ ...params }) -> BetaAnalyticsUsageReportTimeBucketsReportPageCursor</code>

#### UserUsageReport

Methods:

- <code title="get /v1/organizations/analytics/user_usage_report">client.beta.organization.analytics.userUsageReport.<a href="./src/resources/beta/organization/analytics/user-usage-report.ts">list</a>({ ...params }) -> BetaAnalyticsUsageUsersItemsReportPageCursor</code>

#### CostReport

Methods:

- <code title="get /v1/organizations/analytics/cost_report">client.beta.organization.analytics.costReport.<a href="./src/resources/beta/organization/analytics/cost-report.ts">list</a>({ ...params }) -> BetaAnalyticsCostReportTimeBucketsReportPageCursor</code>

#### UserCostReport

Methods:

- <code title="get /v1/organizations/analytics/user_cost_report">client.beta.organization.analytics.userCostReport.<a href="./src/resources/beta/organization/analytics/user-cost-report.ts">list</a>({ ...params }) -> BetaAnalyticsCostUsersItemsReportPageCursor</code>
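
The analytics `list` methods return paged rows, which can be aggregated while streaming instead of being buffered first. A minimal sketch follows, assuming the returned page is async-iterable. Row fields are not listed here, so the caller supplies the key and the numeric value; `sumBy` is a hypothetical helper.

```typescript
// Hypothetical helper. Assumption: `rows` yields entries across all pages.
async function sumBy<T>(
  rows: AsyncIterable<T>,
  keyOf: (row: T) => string,
  valueOf: (row: T) => number,
): Promise<Map<string, number>> {
  const totals = new Map<string, number>();
  for await (const row of rows) {
    const key = keyOf(row);
    // Start unseen keys at zero, then add this row's value.
    totals.set(key, (totals.get(key) ?? 0) + valueOf(row));
  }
  return totals;
}
```

For monetary values, having `valueOf` return integer minor units avoids floating-point rounding drift in the totals.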

### SpendLimits

Types:

- <code><a href="./src/resources/beta/organization/spend-limits/spend-limits.ts">BetaSpendLimit</a></code>
- <code><a href="./src/resources/beta/organization/spend-limits/spend-limits.ts">BetaSpendLimitAutoRaise</a></code>
- <code><a href="./src/resources/beta/organization/spend-limits/spend-limits.ts">BetaSpendLimitAutoRaiseRevertsTo</a></code>
- <code><a href="./src/resources/beta/organization/spend-limits/spend-limits.ts">BetaSpendLimitAutoRaiseRevertsToAmount</a></code>
- <code><a href="./src/resources/beta/organization/spend-limits/spend-limits.ts">BetaSpendLimitAutoRaiseRevertsToInherited</a></code>
- <code><a href="./src/resources/beta/organization/spend-limits/spend-limits.ts">BetaSpendLimitOrganizationScope</a></code>
- <code><a href="./src/resources/beta/organization/spend-limits/spend-limits.ts">BetaSpendLimitOrganizationServiceScope</a></code>
- <code><a href="./src/resources/beta/organization/spend-limits/spend-limits.ts">BetaSpendLimitPeriod</a></code>
- <code><a href="./src/resources/beta/organization/spend-limits/spend-limits.ts">BetaSpendLimitRBACGroupScope</a></code>
- <code><a href="./src/resources/beta/organization/spend-limits/spend-limits.ts">BetaSpendLimitScopedAPIKeyActor</a></code>
- <code><a href="./src/resources/beta/organization/spend-limits/spend-limits.ts">BetaSpendLimitSeatTierScope</a></code>
- <code><a href="./src/resources/beta/organization/spend-limits/spend-limits.ts">BetaSpendLimitUsageTierScope</a></code>
- <code><a href="./src/resources/beta/organization/spend-limits/spend-limits.ts">BetaSpendLimitUserActor</a></code>
- <code><a href="./src/resources/beta/organization/spend-limits/spend-limits.ts">BetaSpendLimitUserScope</a></code>
- <code><a href="./src/resources/beta/organization/spend-limits/spend-limits.ts">BetaSpendLimitWorkspaceScope</a></code>
- <code><a href="./src/resources/beta/organization/spend-limits/spend-limits.ts">BetaSpendLimitsAdminAPIWritesNotEnabledErrorDetails</a></code>
- <code><a href="./src/resources/beta/organization/spend-limits/spend-limits.ts">BetaSpendSummary</a></code>
- <code><a href="./src/resources/beta/organization/spend-limits/spend-limits.ts">SpendLimitDeleteResponse</a></code>
- <code><a href="./src/resources/beta/organization/spend-limits/spend-limits.ts">BetaSpendLimitsAdminAPIWritesNotEnabledError</a></code>

Methods:

- <code title="get /v1/organizations/spend_limits/{spend_limit_id}">client.beta.organization.spendLimits.<a href="./src/resources/beta/organization/spend-limits/spend-limits.ts">retrieve</a>(spendLimitID) -> BetaSpendLimit</code>
- <code title="get /v1/organizations/spend_limits">client.beta.organization.spendLimits.<a href="./src/resources/beta/organization/spend-limits/spend-limits.ts">list</a>({ ...params }) -> BetaSpendLimitsPageCursor</code>
- <code title="delete /v1/organizations/spend_limits/{spend_limit_id}">client.beta.organization.spendLimits.<a href="./src/resources/beta/organization/spend-limits/spend-limits.ts">delete</a>(spendLimitID) -> SpendLimitDeleteResponse</code>
- <code title="post /v1/organizations/spend_limits">client.beta.organization.spendLimits.<a href="./src/resources/beta/organization/spend-limits/spend-limits.ts">set</a>({ ...params }) -> BetaSpendLimit</code>
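
`delete` takes a single `spendLimitID`, so removing several limits means listing them first. A minimal sketch follows, assuming each `BetaSpendLimit` exposes its ID as `id` and that `list` is async-iterable without required params. `SpendLimitsApi` and `deleteMatching` are hypothetical names.

```typescript
// Hypothetical narrow view of `spendLimits`.
// Assumption: each limit carries its identifier in an `id` field.
interface SpendLimitsApi<L extends { id: string }> {
  list(): AsyncIterable<L>;
  delete(spendLimitID: string): Promise<unknown>;
}

// Deletes every limit accepted by `matches` and returns the deleted IDs.
async function deleteMatching<L extends { id: string }>(
  api: SpendLimitsApi<L>,
  matches: (limit: L) => boolean,
): Promise<string[]> {
  // Finish paging before deleting so the listing is not mutated mid-iteration.
  const ids: string[] = [];
  for await (const limit of api.list()) {
    if (matches(limit)) ids.push(limit.id);
  }
  for (const id of ids) {
    await api.delete(id);
  }
  return ids;
}
```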

#### Effective

Methods:

- <code title="get /v1/organizations/spend_limits/effective">client.beta.organization.spendLimits.effective.<a href="./src/resources/beta/organization/spend-limits/effective.ts">list</a>({ ...params }) -> BetaSpendSummariesPageCursor</code>

#### IncreaseRequests

Types:

- <code><a href="./src/resources/beta/organization/spend-limits/increase-requests.ts">BetaSpendLimitIncreaseRequest</a></code>
- <code><a href="./src/resources/beta/organization/spend-limits/increase-requests.ts">BetaSpendLimitIncreaseRequestActor</a></code>
- <code><a href="./src/resources/beta/organization/spend-limits/increase-requests.ts">BetaSpendLimitIncreaseRequestAutoApprovalResolution</a></code>
- <code><a href="./src/resources/beta/organization/spend-limits/increase-requests.ts">BetaSpendLimitIncreaseRequestDecisionResolution</a></code>
- <code><a href="./src/resources/beta/organization/spend-limits/increase-requests.ts">BetaSpendLimitIncreaseRequestResolution</a></code>
- <code><a href="./src/resources/beta/organization/spend-limits/increase-requests.ts">BetaSpendLimitIncreaseRequestResolvedBy</a></code>
- <code><a href="./src/resources/beta/organization/spend-limits/increase-requests.ts">BetaSpendLimitIncreaseRequestStatus</a></code>
- <code><a href="./src/resources/beta/organization/spend-limits/increase-requests.ts">IncreaseRequestApproveResponse</a></code>

Methods:

- <code title="get /v1/organizations/spend_limit_increase_requests/{spend_limit_increase_request_id}">client.beta.organization.spendLimits.increaseRequests.<a href="./src/resources/beta/organization/spend-limits/increase-requests.ts">retrieve</a>(spendLimitIncreaseRequestID) -> BetaSpendLimitIncreaseRequest</code>
- <code title="get /v1/organizations/spend_limit_increase_requests">client.beta.organization.spendLimits.increaseRequests.<a href="./src/resources/beta/organization/spend-limits/increase-requests.ts">list</a>({ ...params }) -> BetaSpendLimitIncreaseRequestsPageCursor</code>
- <code title="post /v1/organizations/spend_limit_increase_requests/{spend_limit_increase_request_id}/approve">client.beta.organization.spendLimits.increaseRequests.<a href="./src/resources/beta/organization/spend-limits/increase-requests.ts">approve</a>(spendLimitIncreaseRequestID, { ...params }) -> IncreaseRequestApproveResponse</code>
- <code title="post /v1/organizations/spend_limit_increase_requests/{spend_limit_increase_request_id}/deny">client.beta.organization.spendLimits.increaseRequests.<a href="./src/resources/beta/organization/spend-limits/increase-requests.ts">deny</a>(spendLimitIncreaseRequestID, { ...params }) -> BetaSpendLimitIncreaseRequest</code>
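
`list`, `approve`, and `deny` together form a review workflow. A minimal sketch follows, assuming each request exposes its ID as `id` and that `list` is async-iterable without required params. The approve and deny params are left generic, and `Decision`, `IncreaseRequestsApi`, and `triage` are hypothetical names.

```typescript
// Hypothetical outcome chosen by the caller for each request.
type Decision<A, D> =
  | { action: 'approve'; params: A }
  | { action: 'deny'; params: D }
  | { action: 'skip' };

// Hypothetical narrow view of `spendLimits.increaseRequests`.
// Assumption: each request carries its identifier in an `id` field.
interface IncreaseRequestsApi<R extends { id: string }, A, D> {
  list(): AsyncIterable<R>;
  approve(id: string, params: A): Promise<unknown>;
  deny(id: string, params: D): Promise<unknown>;
}

// Applies `decide` to every request and returns a count per action.
async function triage<R extends { id: string }, A, D>(
  api: IncreaseRequestsApi<R, A, D>,
  decide: (request: R) => Decision<A, D>,
): Promise<{ approve: number; deny: number; skip: number }> {
  // Read the full list first, since resolving requests may change the listing.
  const requests: R[] = [];
  for await (const request of api.list()) requests.push(request);

  const counts = { approve: 0, deny: 0, skip: 0 };
  for (const request of requests) {
    const decision = decide(request);
    if (decision.action === 'approve') await api.approve(request.id, decision.params);
    else if (decision.action === 'deny') await api.deny(request.id, decision.params);
    counts[decision.action]++;
  }
  return counts;
}
```

Returning `skip` for requests that are already resolved keeps the helper from acting on them twice.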

### RBACGroups

Types:

- <code><a href="./src/resources/beta/organization/rbac-groups/rbac-groups.ts">BetaDeletedRBACGroup</a></code>
- <code><a href="./src/resources/beta/organization/rbac-groups/rbac-groups.ts">BetaRBACGroup</a></code>
- <code><a href="./src/resources/beta/organization/rbac-groups/rbac-groups.ts">BetaRBACGroupNotFoundErrorDetails</a></code>
- <code><a href="./src/resources/beta/organization/rbac-groups/rbac-groups.ts">BetaRBACGroupNotFoundError</a></code>

Methods:

- <code title="post /v1/organizations/rbac_groups">client.beta.organization.rbacGroups.<a href="./src/resources/beta/organization/rbac-groups/rbac-groups.ts">create</a>({ ...params }) -> BetaRBACGroup</code>
- <code title="get /v1/organizations/rbac_groups/{rbac_group_id}">client.beta.organization.rbacGroups.<a href="./src/resources/beta/organization/rbac-groups/rbac-groups.ts">retrieve</a>(rbacGroupID) -> BetaRBACGroup</code>
- <code title="post /v1/organizations/rbac_groups/{rbac_group_id}">client.beta.organization.rbacGroups.<a href="./src/resources/beta/organization/rbac-groups/rbac-groups.ts">update</a>(rbacGroupID, { ...params }) -> BetaRBACGroup</code>
- <code title="get /v1/organizations/rbac_groups">client.beta.organization.rbacGroups.<a href="./src/resources/beta/organization/rbac-groups/rbac-groups.ts">list</a>({ ...params }) -> BetaRBACGroupsPageCursor</code>
- <code title="delete /v1/organizations/rbac_groups/{rbac_group_id}">client.beta.organization.rbacGroups.<a href="./src/resources/beta/organization/rbac-groups/rbac-groups.ts">delete</a>(rbacGroupID) -> BetaDeletedRBACGroup</code>
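
`retrieve` needs an `rbacGroupID`, so finding a group by any other property can be done through `list`. A minimal find-or-create sketch follows, assuming `list` is async-iterable without required params. Group fields and create params are left generic; `GroupsApi` and `findOrCreateGroup` are hypothetical names.

```typescript
// Hypothetical narrow view of `rbacGroups`.
// Assumption: `list` yields groups across all pages.
interface GroupsApi<G, P> {
  list(): AsyncIterable<G>;
  create(params: P): Promise<G>;
}

// Returns the first group accepted by `matches`, or creates one if none match.
async function findOrCreateGroup<G, P>(
  api: GroupsApi<G, P>,
  matches: (group: G) => boolean,
  params: P,
): Promise<G> {
  for await (const group of api.list()) {
    if (matches(group)) return group;
  }
  return api.create(params);
}
```

The lookup and the create are separate requests, so two concurrent callers could both reach `create`.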

#### Members

Types:

- <code><a href="./src/resources/beta/organization/rbac-groups/members.ts">BetaDeletedRBACGroupMember</a></code>
- <code><a href="./src/resources/beta/organization/rbac-groups/members.ts">BetaRBACGroupMember</a></code>

Methods:

- <code title="get /v1/organizations/rbac_groups/{rbac_group_id}/members">client.beta.organization.rbacGroups.members.<a href="./src/resources/beta/organization/rbac-groups/members.ts">list</a>(rbacGroupID, { ...params }) -> BetaRBACGroupMembersPageCursor</code>
- <code title="post /v1/organizations/rbac_groups/{rbac_group_id}/members">client.beta.organization.rbacGroups.members.<a href="./src/resources/beta/organization/rbac-groups/members.ts">add</a>(rbacGroupID, { ...params }) -> BetaRBACGroupMember</code>
- <code title="delete /v1/organizations/rbac_groups/{rbac_group_id}/members/{user_id}">client.beta.organization.rbacGroups.members.<a href="./src/resources/beta/organization/rbac-groups/members.ts">remove</a>(userID, { ...params }) -> BetaDeletedRBACGroupMember</code>
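
These three methods are enough to reconcile a group against a desired set of users. A minimal sketch follows. The `user_id` and `rbac_group_id` keys are assumptions inferred from the path templates, and `GroupMembersApi` and `syncMembers` are hypothetical names.

```typescript
// Hypothetical narrow view of `rbacGroups.members`.
// Assumption: `user_id` and `rbac_group_id` mirror the path template names.
interface GroupMembersApi {
  list(rbacGroupID: string): AsyncIterable<{ user_id: string }>;
  add(rbacGroupID: string, params: { user_id: string }): Promise<unknown>;
  remove(userID: string, params: { rbac_group_id: string }): Promise<unknown>;
}

// Adds missing users, removes extra users, and reports both lists.
async function syncMembers(
  api: GroupMembersApi,
  rbacGroupID: string,
  desiredUserIDs: string[],
): Promise<{ added: string[]; removed: string[] }> {
  const current = new Set<string>();
  for await (const member of api.list(rbacGroupID)) current.add(member.user_id);

  const desired = new Set(desiredUserIDs);
  const added = Array.from(desired).filter((id) => !current.has(id));
  const removed = Array.from(current).filter((id) => !desired.has(id));

  for (const id of added) await api.add(rbacGroupID, { user_id: id });
  // `remove` takes the user ID positionally and the group ID in params.
  for (const id of removed) await api.remove(id, { rbac_group_id: rbacGroupID });
  return { added, removed };
}
```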

### RBACRoles

Types:

- <code><a href="./src/resources/beta/organization/rbac-roles/rbac-roles.ts">BetaRBACRole</a></code>
- <code><a href="./src/resources/beta/organization/rbac-roles/rbac-roles.ts">BetaRBACRoleSource</a></code>
- <code><a href="./src/resources/beta/organization/rbac-roles/rbac-roles.ts">BetaRBACRoleSourceBuiltIn</a></code>
- <code><a href="./src/resources/beta/organization/rbac-roles/rbac-roles.ts">BetaRBACRoleSourceCustom</a></code>

Methods:

- <code title="get /v1/organizations/rbac_roles/{rbac_role_id}">client.beta.organization.rbacRoles.<a href="./src/resources/beta/organization/rbac-roles/rbac-roles.ts">retrieve</a>(rbacRoleID) -> BetaRBACRole</code>
- <code title="get /v1/organizations/rbac_roles">client.beta.organization.rbacRoles.<a href="./src/resources/beta/organization/rbac-roles/rbac-roles.ts">list</a>({ ...params }) -> BetaRBACRolesPageCursor</code>

#### Permissions

Types:

- <code><a href="./src/resources/beta/organization/rbac-roles/permissions.ts">BetaRBACAllConnectorsPermissionResource</a></code>
- <code><a href="./src/resources/beta/organization/rbac-roles/permissions.ts">BetaRBACConnectorPermissionResource</a></code>
- <code><a href="./src/resources/beta/organization/rbac-roles/permissions.ts">BetaRBACConnectorScopePermissionResource</a></code>
- <code><a href="./src/resources/beta/organization/rbac-roles/permissions.ts">BetaRBACConnectorToolPermissionResource</a></code>
- <code><a href="./src/resources/beta/organization/rbac-roles/permissions.ts">BetaRBACOrganizationPermissionResource</a></code>
- <code><a href="./src/resources/beta/organization/rbac-roles/permissions.ts">BetaRBACRolePermission</a></code>

Methods:

- <code title="get /v1/organizations/rbac_roles/{rbac_role_id}/permissions">client.beta.organization.rbacRoles.permissions.<a href="./src/resources/beta/organization/rbac-roles/permissions.ts">list</a>(rbacRoleID, { ...params }) -> BetaRBACRolePermissionsPageCursor</code>
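
Permissions are listed per role, so a full picture combines `rbacRoles.list` with `permissions.list`. A minimal sketch follows, assuming each `BetaRBACRole` exposes its ID as `id` and that both lists are async-iterable without required params. `RolesApi` and `permissionsByRole` are hypothetical names.

```typescript
// Hypothetical narrow view of `rbacRoles`.
// Assumption: each role carries its identifier in an `id` field.
interface RolesApi<P> {
  list(): AsyncIterable<{ id: string }>;
  permissions: { list(rbacRoleID: string): AsyncIterable<P> };
}

// Builds a map from role ID to that role's permissions.
async function permissionsByRole<P>(api: RolesApi<P>): Promise<Map<string, P[]>> {
  const result = new Map<string, P[]>();
  for await (const role of api.list()) {
    const permissions: P[] = [];
    for await (const permission of api.permissions.list(role.id)) {
      permissions.push(permission);
    }
    // Roles with no permissions still get an entry with an empty array.
    result.set(role.id, permissions);
  }
  return result;
}
```

This issues at least one permissions request per role, so the request count grows with the number of roles.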

### Plugins

Types:

- <code><a href="./src/resources/beta/organization/plugins/plugins.ts">BetaDeletedPlugin</a></code>
- <code><a href="./src/resources/beta/organization/plugins/plugins.ts">BetaPlugin</a></code>
- <code><a href="./src/resources/beta/organization/plugins/plugins.ts">BetaPluginActor</a></code>
- <code><a href="./src/resources/beta/organization/plugins/plugins.ts">BetaPluginAPIActor</a></code>
- <code><a href="./src/resources/beta/organization/plugins/plugins.ts">BetaPluginComponent</a></code>
- <code><a href="./src/resources/beta/organization/plugins/plugins.ts">BetaPluginContentScan</a></code>
- <code><a href="./src/resources/beta/organization/plugins/plugins.ts">BetaPluginInstallationPreference</a></code>
- <code><a href="./src/resources/beta/organization/plugins/plugins.ts">BetaPluginInstallationTarget</a></code>
- <code><a href="./src/resources/beta/organization/plugins/plugins.ts">BetaPluginOwner</a></code>
- <code><a href="./src/resources/beta/organization/plugins/plugins.ts">BetaPluginOwnerOrganization</a></code>
- <code><a href="./src/resources/beta/organization/plugins/plugins.ts">BetaPluginOwnerType</a></code>
- <code><a href="./src/resources/beta/organization/plugins/plugins.ts">BetaPluginOwnerUser</a></code>
- <code><a href="./src/resources/beta/organization/plugins/plugins.ts">BetaPluginReach</a></code>
- <code><a href="./src/resources/beta/organization/plugins/plugins.ts">BetaPluginShareTarget</a></code>
- <code><a href="./src/resources/beta/organization/plugins/plugins.ts">BetaPluginTargetOrganization</a></code>
- <code><a href="./src/resources/beta/organization/plugins/plugins.ts">BetaPluginTargetOrganizationMember</a></code>
- <code><a href="./src/resources/beta/organization/plugins/plugins.ts">BetaPluginTargetRBACGroup</a></code>
- <code><a href="./src/resources/beta/organization/plugins/plugins.ts">BetaPluginUserActor</a></code>

Methods:

- <code title="post /v1/organizations/plugins">client.beta.organization.plugins.<a href="./src/resources/beta/organization/plugins/plugins.ts">create</a>({ ...params }) -> BetaPlugin</code>
- <code title="get /v1/organizations/plugins/{plugin_id}">client.beta.organization.plugins.<a href="./src/resources/beta/organization/plugins/plugins.ts">retrieve</a>(pluginID, { ...params }) -> BetaPlugin</code>
- <code title="post /v1/organizations/plugins/{plugin_id}">client.beta.organization.plugins.<a href="./src/resources/beta/organization/plugins/plugins.ts">update</a>(pluginID, { ...params }) -> BetaPlugin</code>
- <code title="get /v1/organizations/plugins">client.beta.organization.plugins.<a href="./src/resources/beta/organization/plugins/plugins.ts">list</a>({ ...params }) -> BetaPluginsPageCursor</code>
- <code title="delete /v1/organizations/plugins/{plugin_id}">client.beta.organization.plugins.<a href="./src/resources/beta/organization/plugins/plugins.ts">delete</a>(pluginID, { ...params }) -> BetaDeletedPlugin</code>

#### Versions

Types:

- <code><a href="./src/resources/beta/organization/plugins/versions.ts">BetaPluginVersion</a></code>

Methods:

- <code title="post /v1/organizations/plugins/{plugin_id}/versions">client.beta.organization.plugins.versions.<a href="./src/resources/beta/organization/plugins/versions.ts">create</a>(pluginID, { ...params }) -> BetaPluginVersion</code>
- <code title="get /v1/organizations/plugins/{plugin_id}/versions/{version}">client.beta.organization.plugins.versions.<a href="./src/resources/beta/organization/plugins/versions.ts">retrieve</a>(version, { ...params }) -> BetaPluginVersion</code>
- <code title="get /v1/organizations/plugins/{plugin_id}/versions">client.beta.organization.plugins.versions.<a href="./src/resources/beta/organization/plugins/versions.ts">list</a>(pluginID, { ...params }) -> BetaPluginVersionsPageCursor</code>
- <code title="get /v1/organizations/plugins/{plugin_id}/versions/{version}/content">client.beta.organization.plugins.versions.<a href="./src/resources/beta/organization/plugins/versions.ts">download</a>(version, { ...params }) -> Response</code>
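
`retrieve` and `download` take only `version` positionally even though their paths also contain `{plugin_id}`. The minimal sketch here assumes the plugin ID travels in the params object as `plugin_id` and that the returned `Response` supports the Fetch API's `arrayBuffer()`. `VersionsClient` and `downloadPluginVersion` are hypothetical names.

```typescript
// Hypothetical view of `client.beta.organization.plugins.versions`.
// Assumption: the parent path segment is passed as `plugin_id` in params.
interface VersionsClient {
  download(
    version: string,
    params: { plugin_id: string },
  ): Promise<{ arrayBuffer(): Promise<ArrayBuffer> }>;
}

// Hypothetical helper: reads the whole response body into memory as bytes.
async function downloadPluginVersion(
  versions: VersionsClient,
  pluginID: string,
  version: string,
): Promise<Uint8Array> {
  const response = await versions.download(version, { plugin_id: pluginID });
  return new Uint8Array(await response.arrayBuffer());
}
```

Buffering keeps the sketch short; streaming the response body would likely suit large downloads better.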

#### InstallationSettings

Types:

- <code><a href="./src/resources/beta/organization/plugins/installation-settings.ts">BetaDeletedPluginInstallationSetting</a></code>
- <code><a href="./src/resources/beta/organization/plugins/installation-settings.ts">BetaPluginInstallationSetting</a></code>

Methods:

- <code title="post /v1/organizations/plugins/{plugin_id}/installation_settings/{target}">client.beta.organization.plugins.installationSettings.<a href="./src/resources/beta/organization/plugins/installation-settings.ts">update</a>(target, { ...params }) -> BetaPluginInstallationSetting</code>
- <code title="get /v1/organizations/plugins/{plugin_id}/installation_settings">client.beta.organization.plugins.installationSettings.<a href="./src/resources/beta/organization/plugins/installation-settings.ts">list</a>(pluginID, { ...params }) -> BetaPluginInstallationSettingsPageCursor</code>
- <code title="delete /v1/organizations/plugins/{plugin_id}/installation_settings/{target}">client.beta.organization.plugins.installationSettings.<a href="./src/resources/beta/organization/plugins/installation-settings.ts">remove</a>(target, { ...params }) -> BetaDeletedPluginInstallationSetting</code>
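
A minimal sketch of applying per-target settings with `update` and clearing them with `remove`. It assumes `{plugin_id}` is passed as `plugin_id` in params and leaves the settings body generic, since its fields are defined in the linked source. `InstallationSettingsClient` and `applyInstallationSettings` are hypothetical names.

```typescript
// Hypothetical view of `client.beta.organization.plugins.installationSettings`.
// Assumption: the parent path segment is passed as `plugin_id` in params.
interface InstallationSettingsClient<S extends object> {
  update(target: string, params: S & { plugin_id: string }): Promise<unknown>;
  remove(target: string, params: { plugin_id: string }): Promise<unknown>;
}

// Hypothetical helper: a `null` entry removes the setting for that target,
// any other entry updates it. Calls run one at a time, in insertion order.
async function applyInstallationSettings<S extends object>(
  installationSettings: InstallationSettingsClient<S>,
  pluginID: string,
  desired: Map<string, S | null>,
): Promise<void> {
  for (const [target, settings] of desired) {
    if (settings === null) {
      await installationSettings.remove(target, { plugin_id: pluginID });
    } else {
      await installationSettings.update(target, { ...settings, plugin_id: pluginID });
    }
  }
}
```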

#### Shares

Types:

- <code><a href="./src/resources/beta/organization/plugins/shares.ts">BetaPluginShare</a></code>

Methods:

- <code title="get /v1/organizations/plugins/{plugin_id}/shares">client.beta.organization.plugins.shares.<a href="./src/resources/beta/organization/plugins/shares.ts">list</a>(pluginID, { ...params }) -> BetaPluginSharesPageCursor</code>

### PluginMarketplaces

Types:

- <code><a href="./src/resources/beta/organization/plugin-marketplaces.ts">BetaPluginMarketplace</a></code>
- <code><a href="./src/resources/beta/organization/plugin-marketplaces.ts">BetaPluginMarketplaceSource</a></code>
- <code><a href="./src/resources/beta/organization/plugin-marketplaces.ts">BetaPluginMarketplaceValidationPluginErrorObject</a></code>
- <code><a href="./src/resources/beta/organization/plugin-marketplaces.ts">BetaPluginMarketplaceValidationPluginWarning</a></code>
- <code><a href="./src/resources/beta/organization/plugin-marketplaces.ts">BetaPluginMarketplaceValidationPluginWarnings</a></code>
- <code><a href="./src/resources/beta/organization/plugin-marketplaces.ts">BetaPluginMarketplaceValidationReport</a></code>
- <code><a href="./src/resources/beta/organization/plugin-marketplaces.ts">BetaPluginMarketplaceValidationPluginError</a></code>

Methods:

- <code title="get /v1/organizations/plugin_marketplaces/{marketplace_id}">client.beta.organization.pluginMarketplaces.<a href="./src/resources/beta/organization/plugin-marketplaces.ts">retrieve</a>(marketplaceID, { ...params }) -> BetaPluginMarketplace</code>
- <code title="post /v1/organizations/plugin_marketplaces/{marketplace_id}">client.beta.organization.pluginMarketplaces.<a href="./src/resources/beta/organization/plugin-marketplaces.ts">update</a>(marketplaceID, { ...params }) -> BetaPluginMarketplace</code>
- <code title="get /v1/organizations/plugin_marketplaces">client.beta.organization.pluginMarketplaces.<a href="./src/resources/beta/organization/plugin-marketplaces.ts">list</a>({ ...params }) -> BetaPluginMarketplacesPageCursor</code>
- <code title="post /v1/organizations/plugin_marketplaces/validate_archive">client.beta.organization.pluginMarketplaces.<a href="./src/resources/beta/organization/plugin-marketplaces.ts">validateArchive</a>({ ...params }) -> BetaPluginMarketplaceValidationReport</code>
- <code title="post /v1/organizations/plugin_marketplaces/validate_repository">client.beta.organization.pluginMarketplaces.<a href="./src/resources/beta/organization/plugin-marketplaces.ts">validateRepository</a>({ ...params }) -> BetaPluginMarketplaceValidationReport</code>

### Academy

#### Enrollments

Types:

- <code><a href="./src/resources/beta/organization/academy/enrollments.ts">BetaAcademyEnrollment</a></code>
- <code><a href="./src/resources/beta/organization/academy/enrollments.ts">BetaAcademyEnrollmentCompletedStatus</a></code>
- <code><a href="./src/resources/beta/organization/academy/enrollments.ts">BetaAcademyEnrollmentEnrolledStatus</a></code>
- <code><a href="./src/resources/beta/organization/academy/enrollments.ts">BetaAcademyEnrollmentInProgressStatus</a></code>
- <code><a href="./src/resources/beta/organization/academy/enrollments.ts">BetaAcademyEnrollmentStatus</a></code>
- <code><a href="./src/resources/beta/organization/academy/enrollments.ts">BetaAcademyEnrollmentUserActor</a></code>
- <code><a href="./src/resources/beta/organization/academy/enrollments.ts">BetaAcademyEnrollmentWithdrawnStatus</a></code>

Methods:

- <code title="get /v1/organizations/academy/enrollments">client.beta.organization.academy.enrollments.<a href="./src/resources/beta/organization/academy/enrollments.ts">list</a>({ ...params }) -> BetaAcademyEnrollmentsPageCursor</code>

### Connectors

Types:

- <code><a href="./src/resources/beta/organization/connectors/connectors.ts">BetaConnector</a></code>
- <code><a href="./src/resources/beta/organization/connectors/connectors.ts">BetaConnectorAPIActor</a></code>
- <code><a href="./src/resources/beta/organization/connectors/connectors.ts">BetaConnectorPreviouslyRemovedErrorDetails</a></code>
- <code><a href="./src/resources/beta/organization/connectors/connectors.ts">BetaConnectorRequiresSetupErrorDetails</a></code>
- <code><a href="./src/resources/beta/organization/connectors/connectors.ts">BetaConnectorSystemActor</a></code>
- <code><a href="./src/resources/beta/organization/connectors/connectors.ts">BetaConnectorToolPolicy</a></code>
- <code><a href="./src/resources/beta/organization/connectors/connectors.ts">BetaConnectorUnavailableErrorDetails</a></code>
- <code><a href="./src/resources/beta/organization/connectors/connectors.ts">BetaConnectorUserActor</a></code>
- <code><a href="./src/resources/beta/organization/connectors/connectors.ts">BetaDirectoryConnector</a></code>
- <code><a href="./src/resources/beta/organization/connectors/connectors.ts">BetaTooManyConnectorsErrorDetails</a></code>
- <code><a href="./src/resources/beta/organization/connectors/connectors.ts">BetaConnectorPreviouslyRemovedError</a></code>
- <code><a href="./src/resources/beta/organization/connectors/connectors.ts">BetaConnectorRequiresSetupError</a></code>
- <code><a href="./src/resources/beta/organization/connectors/connectors.ts">BetaConnectorUnavailableError</a></code>
- <code><a href="./src/resources/beta/organization/connectors/connectors.ts">BetaTooManyConnectorsError</a></code>

Methods:

- <code title="get /v1/organizations/connectors/{connector_id}">client.beta.organization.connectors.<a href="./src/resources/beta/organization/connectors/connectors.ts">retrieve</a>(connectorID, { ...params }) -> BetaConnector</code>
- <code title="get /v1/organizations/connectors">client.beta.organization.connectors.<a href="./src/resources/beta/organization/connectors/connectors.ts">list</a>({ ...params }) -> BetaConnectorsPageCursor</code>

#### RBACRoles

Types:

- <code><a href="./src/resources/beta/organization/connectors/rbac-roles.ts">BetaConnectorRBACRole</a></code>

Methods:

- <code title="get /v1/organizations/connectors/{connector_id}/rbac_roles">client.beta.organization.connectors.rbacRoles.<a href="./src/resources/beta/organization/connectors/rbac-roles.ts">list</a>(connectorID, { ...params }) -> BetaConnectorRBACRolesPageCursor</code>

### ConnectorRequests

Types:

- <code><a href="./src/resources/beta/organization/connector-requests/connector-requests.ts">BetaConnectorRequest</a></code>
- <code><a href="./src/resources/beta/organization/connector-requests/connector-requests.ts">BetaConnectorRequestApprovedErrorDetails</a></code>
- <code><a href="./src/resources/beta/organization/connector-requests/connector-requests.ts">BetaConnectorRequestDeniedErrorDetails</a></code>
- <code><a href="./src/resources/beta/organization/connector-requests/connector-requests.ts">BetaConnectorRequestResolvedBy</a></code>
- <code><a href="./src/resources/beta/organization/connector-requests/connector-requests.ts">BetaConnectorRequestStatus</a></code>
- <code><a href="./src/resources/beta/organization/connector-requests/connector-requests.ts">BetaTooManyConnectorRequestsErrorDetails</a></code>
- <code><a href="./src/resources/beta/organization/connector-requests/connector-requests.ts">BetaConnectorRequestApprovedError</a></code>
- <code><a href="./src/resources/beta/organization/connector-requests/connector-requests.ts">BetaConnectorRequestDeniedError</a></code>
- <code><a href="./src/resources/beta/organization/connector-requests/connector-requests.ts">BetaTooManyConnectorRequestsError</a></code>

Methods:

- <code title="get /v1/organizations/connector_requests/{directory_connector_id}">client.beta.organization.connectorRequests.<a href="./src/resources/beta/organization/connector-requests/connector-requests.ts">retrieve</a>(directoryConnectorID, { ...params }) -> BetaConnectorRequest</code>
- <code title="get /v1/organizations/connector_requests">client.beta.organization.connectorRequests.<a href="./src/resources/beta/organization/connector-requests/connector-requests.ts">list</a>({ ...params }) -> BetaConnectorRequestsPageCursor</code>
- <code title="post /v1/organizations/connector_requests/{directory_connector_id}/approve">client.beta.organization.connectorRequests.<a href="./src/resources/beta/organization/connector-requests/connector-requests.ts">approve</a>(directoryConnectorID, { ...params }) -> BetaConnectorRequest</code>
- <code title="post /v1/organizations/connector_requests/{directory_connector_id}/deny">client.beta.organization.connectorRequests.<a href="./src/resources/beta/organization/connector-requests/connector-requests.ts">deny</a>(directoryConnectorID, { ...params }) -> BetaConnectorRequest</code>
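
A minimal sketch of triaging requests with `list`, `approve`, and `deny`. List results are async-iterable. `ConnectorRequestsClient`, `Decision`, and `triageConnectorRequests` are hypothetical names, and the policy and the ID lookup are supplied by the caller.

```typescript
// Hypothetical decision returned by the caller's policy.
type Decision = 'approve' | 'deny' | 'skip';

// Hypothetical view of `client.beta.organization.connectorRequests`.
// Iterating list() with `for await` spans all pages.
interface ConnectorRequestsClient<R> {
  list(): AsyncIterable<R>;
  approve(directoryConnectorID: string): Promise<unknown>;
  deny(directoryConnectorID: string): Promise<unknown>;
}

// Hypothetical helper: returns the number of requests approved or denied.
async function triageConnectorRequests<R>(
  connectorRequests: ConnectorRequestsClient<R>,
  directoryConnectorIDOf: (request: R) => string,
  decide: (request: R) => Decision,
): Promise<number> {
  // Read every page before changing anything, so pagination is not
  // interleaved with writes to the same collection.
  const requests: R[] = [];
  for await (const request of connectorRequests.list()) {
    requests.push(request);
  }

  let resolved = 0;
  for (const request of requests) {
    const decision = decide(request);
    if (decision === 'skip') continue;
    await connectorRequests[decision](directoryConnectorIDOf(request));
    resolved += 1;
  }
  return resolved;
}
```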

#### Requesters

Types:

- <code><a href="./src/resources/beta/organization/connector-requests/requesters.ts">BetaConnectorRequestRequester</a></code>

Methods:

- <code title="get /v1/organizations/connector_requests/{directory_connector_id}/requesters">client.beta.organization.connectorRequests.requesters.<a href="./src/resources/beta/organization/connector-requests/requesters.ts">list</a>(directoryConnectorID, { ...params }) -> BetaConnectorRequestRequestersPageCursor</code>

### ConnectorRequestBlocks

Types:

- <code><a href="./src/resources/beta/organization/connector-request-blocks.ts">BetaBlockNotRecordedErrorDetails</a></code>
- <code><a href="./src/resources/beta/organization/connector-request-blocks.ts">BetaBlockNotRemovedErrorDetails</a></code>
- <code><a href="./src/resources/beta/organization/connector-request-blocks.ts">BetaConnectorRequestBlock</a></code>
- <code><a href="./src/resources/beta/organization/connector-request-blocks.ts">BetaDeletedConnectorRequestBlock</a></code>
- <code><a href="./src/resources/beta/organization/connector-request-blocks.ts">BetaBlockNotRecordedError</a></code>
- <code><a href="./src/resources/beta/organization/connector-request-blocks.ts">BetaBlockNotRemovedError</a></code>

Methods:

- <code title="get /v1/organizations/connector_request_blocks/{directory_connector_id}">client.beta.organization.connectorRequestBlocks.<a href="./src/resources/beta/organization/connector-request-blocks.ts">retrieve</a>(directoryConnectorID, { ...params }) -> BetaConnectorRequestBlock</code>
- <code title="get /v1/organizations/connector_request_blocks">client.beta.organization.connectorRequestBlocks.<a href="./src/resources/beta/organization/connector-request-blocks.ts">list</a>({ ...params }) -> BetaConnectorRequestBlocksPageCursor</code>
- <code title="delete /v1/organizations/connector_request_blocks/{directory_connector_id}">client.beta.organization.connectorRequestBlocks.<a href="./src/resources/beta/organization/connector-request-blocks.ts">delete</a>(directoryConnectorID, { ...params }) -> BetaDeletedConnectorRequestBlock</code>
- <code title="post /v1/organizations/connector_request_blocks/{directory_connector_id}">client.beta.organization.connectorRequestBlocks.<a href="./src/resources/beta/organization/connector-request-blocks.ts">set</a>(directoryConnectorID, { ...params }) -> BetaConnectorRequestBlock</code>

### TelemetryDestinations

Types:

- <code><a href="./src/resources/beta/organization/telemetry-destinations/telemetry-destinations.ts">BetaDeletedTelemetryDestination</a></code>
- <code><a href="./src/resources/beta/organization/telemetry-destinations/telemetry-destinations.ts">BetaTelemetryDestination</a></code>
- <code><a href="./src/resources/beta/organization/telemetry-destinations/telemetry-destinations.ts">BetaTelemetryDestinationContentMode</a></code>
- <code><a href="./src/resources/beta/organization/telemetry-destinations/telemetry-destinations.ts">BetaTelemetryDestinationDeliveryHealth</a></code>
- <code><a href="./src/resources/beta/organization/telemetry-destinations/telemetry-destinations.ts">BetaTelemetryDestinationDisabledReason</a></code>
- <code><a href="./src/resources/beta/organization/telemetry-destinations/telemetry-destinations.ts">BetaTelemetryDestinationDisabledReasonCaller</a></code>
- <code><a href="./src/resources/beta/organization/telemetry-destinations/telemetry-destinations.ts">BetaTelemetryDestinationDisabledReasonInvalidAddress</a></code>
- <code><a href="./src/resources/beta/organization/telemetry-destinations/telemetry-destinations.ts">BetaTelemetryDestinationDisabledReasonRedirect</a></code>
- <code><a href="./src/resources/beta/organization/telemetry-destinations/telemetry-destinations.ts">BetaTelemetryDestinationDisabledReasonSustainedFailure</a></code>
- <code><a href="./src/resources/beta/organization/telemetry-destinations/telemetry-destinations.ts">BetaTelemetryDestinationSignalDeliveryHealth</a></code>
- <code><a href="./src/resources/beta/organization/telemetry-destinations/telemetry-destinations.ts">BetaTelemetryDestinationState</a></code>
- <code><a href="./src/resources/beta/organization/telemetry-destinations/telemetry-destinations.ts">BetaTelemetryDestinationStateDisabled</a></code>
- <code><a href="./src/resources/beta/organization/telemetry-destinations/telemetry-destinations.ts">BetaTelemetryDestinationStateDisabledParams</a></code>
- <code><a href="./src/resources/beta/organization/telemetry-destinations/telemetry-destinations.ts">BetaTelemetryDestinationStateEnabled</a></code>
- <code><a href="./src/resources/beta/organization/telemetry-destinations/telemetry-destinations.ts">BetaTelemetryDestinationStateEnabledParams</a></code>
- <code><a href="./src/resources/beta/organization/telemetry-destinations/telemetry-destinations.ts">BetaTelemetryDestinationStateParams</a></code>
- <code><a href="./src/resources/beta/organization/telemetry-destinations/telemetry-destinations.ts">BetaTelemetryDestinationTestFailure</a></code>
- <code><a href="./src/resources/beta/organization/telemetry-destinations/telemetry-destinations.ts">BetaTelemetryDestinationTestResponse</a></code>
- <code><a href="./src/resources/beta/organization/telemetry-destinations/telemetry-destinations.ts">BetaTelemetryDestinationTestResult</a></code>
- <code><a href="./src/resources/beta/organization/telemetry-destinations/telemetry-destinations.ts">BetaTelemetryDestinationTestSuccess</a></code>
- <code><a href="./src/resources/beta/organization/telemetry-destinations/telemetry-destinations.ts">BetaTelemetryDestinationTraces</a></code>
- <code><a href="./src/resources/beta/organization/telemetry-destinations/telemetry-destinations.ts">BetaTelemetryDestinationTracesParams</a></code>
- <code><a href="./src/resources/beta/organization/telemetry-destinations/telemetry-destinations.ts">BetaTelemetryDestinationWorkspaces</a></code>
- <code><a href="./src/resources/beta/organization/telemetry-destinations/telemetry-destinations.ts">BetaTelemetryDestinationWorkspacesAll</a></code>
- <code><a href="./src/resources/beta/organization/telemetry-destinations/telemetry-destinations.ts">BetaTelemetryDestinationWorkspacesAllParams</a></code>
- <code><a href="./src/resources/beta/organization/telemetry-destinations/telemetry-destinations.ts">BetaTelemetryDestinationWorkspacesExclude</a></code>
- <code><a href="./src/resources/beta/organization/telemetry-destinations/telemetry-destinations.ts">BetaTelemetryDestinationWorkspacesExcludeParams</a></code>
- <code><a href="./src/resources/beta/organization/telemetry-destinations/telemetry-destinations.ts">BetaTelemetryDestinationWorkspacesInclude</a></code>
- <code><a href="./src/resources/beta/organization/telemetry-destinations/telemetry-destinations.ts">BetaTelemetryDestinationWorkspacesIncludeParams</a></code>
- <code><a href="./src/resources/beta/organization/telemetry-destinations/telemetry-destinations.ts">BetaTelemetryDestinationWorkspacesParams</a></code>

Methods:

- <code title="post /v1/organizations/telemetry_destinations">client.beta.organization.telemetryDestinations.<a href="./src/resources/beta/organization/telemetry-destinations/telemetry-destinations.ts">create</a>({ ...params }) -> BetaTelemetryDestination</code>
- <code title="get /v1/organizations/telemetry_destinations/{destination_id}">client.beta.organization.telemetryDestinations.<a href="./src/resources/beta/organization/telemetry-destinations/telemetry-destinations.ts">retrieve</a>(destinationID, { ...params }) -> BetaTelemetryDestination</code>
- <code title="post /v1/organizations/telemetry_destinations/{destination_id}">client.beta.organization.telemetryDestinations.<a href="./src/resources/beta/organization/telemetry-destinations/telemetry-destinations.ts">update</a>(destinationID, { ...params }) -> BetaTelemetryDestination</code>
- <code title="get /v1/organizations/telemetry_destinations">client.beta.organization.telemetryDestinations.<a href="./src/resources/beta/organization/telemetry-destinations/telemetry-destinations.ts">list</a>({ ...params }) -> BetaTelemetryDestinationsPageCursor</code>
- <code title="delete /v1/organizations/telemetry_destinations/{destination_id}">client.beta.organization.telemetryDestinations.<a href="./src/resources/beta/organization/telemetry-destinations/telemetry-destinations.ts">delete</a>(destinationID, { ...params }) -> BetaDeletedTelemetryDestination</code>
- <code title="post /v1/organizations/telemetry_destinations/{destination_id}/test">client.beta.organization.telemetryDestinations.<a href="./src/resources/beta/organization/telemetry-destinations/telemetry-destinations.ts">test</a>(destinationID, { ...params }) -> BetaTelemetryDestinationTestResponse</code>
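
One way to use `test` is to verify a destination right after `create` and roll back with `delete` if the check fails. This minimal sketch assumes a destination exposes `id` and that `test` and `delete` params are optional; the caller decides what counts as a passing `BetaTelemetryDestinationTestResponse`. `TelemetryDestinationsClient` and `createVerifiedDestination` are hypothetical names.

```typescript
// Hypothetical view of `client.beta.organization.telemetryDestinations`.
// Assumption: the created destination has an `id` field.
interface TelemetryDestinationsClient<C, D extends { id: string }, T> {
  create(params: C): Promise<D>;
  test(destinationID: string): Promise<T>;
  delete(destinationID: string): Promise<unknown>;
}

// Hypothetical helper: keeps the destination only if `passed` accepts the test response.
async function createVerifiedDestination<C, D extends { id: string }, T>(
  destinations: TelemetryDestinationsClient<C, D, T>,
  params: C,
  passed: (response: T) => boolean,
): Promise<D> {
  const destination = await destinations.create(params);
  let ok = false;
  try {
    ok = passed(await destinations.test(destination.id));
  } finally {
    // Also runs when test() throws, so a failed check triggers the delete call.
    if (!ok) await destinations.delete(destination.id);
  }
  if (!ok) throw new Error(`Test failed for destination ${destination.id}`);
  return destination;
}
```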

#### Workspaces

Types:

- <code><a href="./src/resources/beta/organization/telemetry-destinations/workspaces.ts">BetaDeletedTelemetryDestinationWorkspace</a></code>
- <code><a href="./src/resources/beta/organization/telemetry-destinations/workspaces.ts">BetaTelemetryDestinationWorkspace</a></code>

Methods:

- <code title="get /v1/organizations/telemetry_destinations/{destination_id}/workspaces">client.beta.organization.telemetryDestinations.workspaces.<a href="./src/resources/beta/organization/telemetry-destinations/workspaces.ts">list</a>(destinationID, { ...params }) -> BetaTelemetryDestinationWorkspacesPageCursor</code>
- <code title="post /v1/organizations/telemetry_destinations/{destination_id}/workspaces/{workspace_id}">client.beta.organization.telemetryDestinations.workspaces.<a href="./src/resources/beta/organization/telemetry-destinations/workspaces.ts">add</a>(workspaceID, { ...params }) -> BetaTelemetryDestinationWorkspace</code>
- <code title="delete /v1/organizations/telemetry_destinations/{destination_id}/workspaces/{workspace_id}">client.beta.organization.telemetryDestinations.workspaces.<a href="./src/resources/beta/organization/telemetry-destinations/workspaces.ts">remove</a>(workspaceID, { ...params }) -> BetaDeletedTelemetryDestinationWorkspace</code>

### Webhooks

Types:

- <code><a href="./src/resources/beta/organization/webhooks.ts">BetaDeletedOrganizationWebhookEndpoint</a></code>
- <code><a href="./src/resources/beta/organization/webhooks.ts">BetaNewOrganizationWebhookEndpoint</a></code>
- <code><a href="./src/resources/beta/organization/webhooks.ts">BetaOrganizationWebhookEndpoint</a></code>
- <code><a href="./src/resources/beta/organization/webhooks.ts">BetaOrganizationWebhookEndpointSigningSecret</a></code>
- <code><a href="./src/resources/beta/organization/webhooks.ts">BetaOrganizationWebhookEndpointState</a></code>

Methods:

- <code title="post /v1/organizations/webhooks">client.beta.organization.webhooks.<a href="./src/resources/beta/organization/webhooks.ts">create</a>({ ...params }) -> BetaNewOrganizationWebhookEndpoint</code>
- <code title="get /v1/organizations/webhooks/{webhook_endpoint_id}">client.beta.organization.webhooks.<a href="./src/resources/beta/organization/webhooks.ts">retrieve</a>(webhookEndpointID, { ...params }) -> BetaOrganizationWebhookEndpoint</code>
- <code title="post /v1/organizations/webhooks/{webhook_endpoint_id}">client.beta.organization.webhooks.<a href="./src/resources/beta/organization/webhooks.ts">update</a>(webhookEndpointID, { ...params }) -> BetaOrganizationWebhookEndpoint</code>
- <code title="get /v1/organizations/webhooks">client.beta.organization.webhooks.<a href="./src/resources/beta/organization/webhooks.ts">list</a>({ ...params }) -> BetaOrganizationWebhookEndpointsPage</code>
- <code title="delete /v1/organizations/webhooks/{webhook_endpoint_id}">client.beta.organization.webhooks.<a href="./src/resources/beta/organization/webhooks.ts">delete</a>(webhookEndpointID, { ...params }) -> BetaDeletedOrganizationWebhookEndpoint</code>
- <code title="post /v1/organizations/webhooks/{webhook_endpoint_id}/regenerate_signing_secret">client.beta.organization.webhooks.<a href="./src/resources/beta/organization/webhooks.ts">regenerateSigningSecret</a>(webhookEndpointID, { ...params }) -> BetaOrganizationWebhookEndpointSigningSecret</code>
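
A minimal sketch of rotating the signing secret of every endpoint with `list` and `regenerateSigningSecret`. It assumes endpoints expose `id`, that params are optional, and that the list result is async-iterable. `WebhooksClient`, `rotateAllSigningSecrets`, and the `store` callback are hypothetical.

```typescript
// Hypothetical view of `client.beta.organization.webhooks`.
// Assumption: endpoints carry an `id` field and list() spans all pages.
interface WebhooksClient<S> {
  list(): AsyncIterable<{ id: string }>;
  regenerateSigningSecret(webhookEndpointID: string): Promise<S>;
}

// Hypothetical helper: returns the IDs whose new secret was handed to `store`.
async function rotateAllSigningSecrets<S>(
  webhooks: WebhooksClient<S>,
  store: (webhookEndpointID: string, secret: S) => Promise<void>,
): Promise<string[]> {
  const ids: string[] = [];
  for await (const endpoint of webhooks.list()) {
    ids.push(endpoint.id);
  }

  for (const id of ids) {
    // Persist each secret before moving on; any error stops the loop.
    await store(id, await webhooks.regenerateSigningSecret(id));
  }
  return ids;
}
```

Rotating one endpoint at a time means a failure in `store` leaves at most one regenerated secret unsaved.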

### Apps

#### ProjectTagKeys

Types:

- <code><a href="./src/resources/beta/organization/apps/project-tag-keys/project-tag-keys.ts">BetaProjectTagKey</a></code>
- <code><a href="./src/resources/beta/organization/apps/project-tag-keys/project-tag-keys.ts">BetaTagKeyArchivedErrorDetails</a></code>
- <code><a href="./src/resources/beta/organization/apps/project-tag-keys/project-tag-keys.ts">BetaTagKeyNotListErrorDetails</a></code>
- <code><a href="./src/resources/beta/organization/apps/project-tag-keys/project-tag-keys.ts">BetaTagValueArchivedErrorDetails</a></code>
- <code><a href="./src/resources/beta/organization/apps/project-tag-keys/project-tag-keys.ts">BetaTagValueNotOnListErrorDetails</a></code>
- <code><a href="./src/resources/beta/organization/apps/project-tag-keys/project-tag-keys.ts">BetaTooManyListedTagValuesErrorDetails</a></code>
- <code><a href="./src/resources/beta/organization/apps/project-tag-keys/project-tag-keys.ts">BetaTooManyUnlistedTagValuesErrorDetails</a></code>
- <code><a href="./src/resources/beta/organization/apps/project-tag-keys/project-tag-keys.ts">BetaUnknownTagKeyErrorDetails</a></code>
- <code><a href="./src/resources/beta/organization/apps/project-tag-keys/project-tag-keys.ts">BetaTagKeyArchivedError</a></code>
- <code><a href="./src/resources/beta/organization/apps/project-tag-keys/project-tag-keys.ts">BetaTagKeyNotListError</a></code>
- <code><a href="./src/resources/beta/organization/apps/project-tag-keys/project-tag-keys.ts">BetaTagValueArchivedError</a></code>
- <code><a href="./src/resources/beta/organization/apps/project-tag-keys/project-tag-keys.ts">BetaTagValueNotOnListError</a></code>
- <code><a href="./src/resources/beta/organization/apps/project-tag-keys/project-tag-keys.ts">BetaTooManyListedTagValuesError</a></code>
- <code><a href="./src/resources/beta/organization/apps/project-tag-keys/project-tag-keys.ts">BetaTooManyUnlistedTagValuesError</a></code>
- <code><a href="./src/resources/beta/organization/apps/project-tag-keys/project-tag-keys.ts">BetaUnknownTagKeyError</a></code>

Methods:

- <code title="get /v1/organizations/apps/project_tag_keys/{project_tag_key_id}">client.beta.organization.apps.projectTagKeys.<a href="./src/resources/beta/organization/apps/project-tag-keys/project-tag-keys.ts">retrieve</a>(projectTagKeyID, { ...params }) -> BetaProjectTagKey</code>
- <code title="get /v1/organizations/apps/project_tag_keys">client.beta.organization.apps.projectTagKeys.<a href="./src/resources/beta/organization/apps/project-tag-keys/project-tag-keys.ts">list</a>({ ...params }) -> BetaProjectTagKeysPageCursor</code>

##### Values

Types:

- <code><a href="./src/resources/beta/organization/apps/project-tag-keys/values.ts">BetaProjectTagValue</a></code>

Methods:

- <code title="post /v1/organizations/apps/project_tag_keys/{project_tag_key_id}/values">client.beta.organization.apps.projectTagKeys.values.<a href="./src/resources/beta/organization/apps/project-tag-keys/values.ts">create</a>(projectTagKeyID, { ...params }) -> BetaProjectTagValue</code>
- <code title="get /v1/organizations/apps/project_tag_keys/{project_tag_key_id}/values">client.beta.organization.apps.projectTagKeys.values.<a href="./src/resources/beta/organization/apps/project-tag-keys/values.ts">list</a>(projectTagKeyID, { ...params }) -> BetaProjectTagValuesPageCursor</code>
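
A minimal find-or-create sketch built on `list` and `create`. The `value` field (on both the item and the create params) is an assumption, as is async iteration over the list result. `TagValuesClient` and `ensureTagValue` are hypothetical names.

```typescript
// Hypothetical view of `client.beta.organization.apps.projectTagKeys.values`.
// Assumption: items and create params both use a `value` string.
interface TagValuesClient<V extends { value: string }> {
  list(projectTagKeyID: string): AsyncIterable<V>;
  create(projectTagKeyID: string, params: { value: string }): Promise<V>;
}

// Hypothetical helper: returns the existing entry if present, otherwise creates it.
async function ensureTagValue<V extends { value: string }>(
  values: TagValuesClient<V>,
  projectTagKeyID: string,
  value: string,
): Promise<V> {
  for await (const existing of values.list(projectTagKeyID)) {
    if (existing.value === value) return existing;
  }
  return values.create(projectTagKeyID, { value });
}
```

The lookup and the create are separate requests, so concurrent callers could still both attempt the create.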

#### Projects

##### Tags

Types:

- <code><a href="./src/resources/beta/organization/apps/projects/tags.ts">BetaProjectTags</a></code>

Methods:

- <code title="get /v1/organizations/apps/projects/{claude_project_id}/tags">client.beta.organization.apps.projects.tags.<a href="./src/resources/beta/organization/apps/projects/tags.ts">retrieve</a>(claudeProjectID, { ...params }) -> BetaProjectTags</code>
- <code title="post /v1/organizations/apps/projects/{claude_project_id}/tags">client.beta.organization.apps.projects.tags.<a href="./src/resources/beta/organization/apps/projects/tags.ts">update</a>(claudeProjectID, { ...params }) -> BetaProjectTags</code>

### ClaudeCode

#### ManagedSettings

Types:

- <code><a href="./src/resources/beta/organization/claude-code/managed-settings/managed-settings.ts">BetaCMEKFeatureUnsupportedErrorDetails</a></code>
- <code><a href="./src/resources/beta/organization/claude-code/managed-settings/managed-settings.ts">BetaRBACGroupManagedSettingsNotFoundErrorDetails</a></code>
- <code><a href="./src/resources/beta/organization/claude-code/managed-settings/managed-settings.ts">BetaRBACGroupOrderLimitExceededErrorDetails</a></code>
- <code><a href="./src/resources/beta/organization/claude-code/managed-settings/managed-settings.ts">BetaSettingsDocumentLimitExceededErrorDetails</a></code>
- <code><a href="./src/resources/beta/organization/claude-code/managed-settings/managed-settings.ts">BetaSettingsHistoryLimitExceededErrorDetails</a></code>
- <code><a href="./src/resources/beta/organization/claude-code/managed-settings/managed-settings.ts">BetaCMEKFeatureUnsupportedError</a></code>
- <code><a href="./src/resources/beta/organization/claude-code/managed-settings/managed-settings.ts">BetaRBACGroupManagedSettingsNotFoundError</a></code>
- <code><a href="./src/resources/beta/organization/claude-code/managed-settings/managed-settings.ts">BetaRBACGroupOrderLimitExceededError</a></code>
- <code><a href="./src/resources/beta/organization/claude-code/managed-settings/managed-settings.ts">BetaSettingsDocumentLimitExceededError</a></code>
- <code><a href="./src/resources/beta/organization/claude-code/managed-settings/managed-settings.ts">BetaSettingsHistoryLimitExceededError</a></code>

##### Configuration

Types:

- <code><a href="./src/resources/beta/organization/claude-code/managed-settings/configuration.ts">BetaClaudeCodeManagedSettingsConfiguration</a></code>
- <code><a href="./src/resources/beta/organization/claude-code/managed-settings/configuration.ts">BetaClaudeCodeManagedSettingsMode</a></code>
- <code><a href="./src/resources/beta/organization/claude-code/managed-settings/configuration.ts">BetaClaudeCodeManagedSettingsModeParam</a></code>
- <code><a href="./src/resources/beta/organization/claude-code/managed-settings/configuration.ts">BetaClaudeCodeManagedSettingsOrganizationMode</a></code>
- <code><a href="./src/resources/beta/organization/claude-code/managed-settings/configuration.ts">BetaClaudeCodeManagedSettingsOrganizationModeParam</a></code>
- <code><a href="./src/resources/beta/organization/claude-code/managed-settings/configuration.ts">BetaClaudeCodeManagedSettingsRBACGroupsMode</a></code>
- <code><a href="./src/resources/beta/organization/claude-code/managed-settings/configuration.ts">BetaClaudeCodeManagedSettingsRBACGroupsModeParam</a></code>

Methods:

- <code title="get /v1/organizations/claude_code/managed_settings/configuration">client.beta.organization.claudeCode.managedSettings.configuration.<a href="./src/resources/beta/organization/claude-code/managed-settings/configuration.ts">retrieve</a>({ ...params }) -> BetaClaudeCodeManagedSettingsConfiguration</code>
- <code title="post /v1/organizations/claude_code/managed_settings/configuration">client.beta.organization.claudeCode.managedSettings.configuration.<a href="./src/resources/beta/organization/claude-code/managed-settings/configuration.ts">update</a>({ ...params }) -> BetaClaudeCodeManagedSettingsConfiguration</code>
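
A minimal sketch of combining `retrieve` and `update` to capture the configuration before and after a change. Only the method names come from the list above. The `ConfigurationResource` interface, the open-ended record types, the `updateConfiguration` helper, and calling `retrieve` with no params are assumptions; the real shapes are in `configuration.ts`.

```typescript
// Assumption: stand-ins for the SDK's parameter and response types.
type ConfigurationParams = Record<string, unknown>;
type ManagedSettingsConfiguration = Record<string, unknown>;

// Hypothetical view of managedSettings.configuration (retrieve params assumed optional).
interface ConfigurationResource {
  retrieve(): Promise<ManagedSettingsConfiguration>;
  update(params: ConfigurationParams): Promise<ManagedSettingsConfiguration>;
}

// Hypothetical helper: read the current value, apply the update, return both.
async function updateConfiguration(configuration: ConfigurationResource, params: ConfigurationParams) {
  const before = await configuration.retrieve();
  const after = await configuration.update(params);
  return { before, after };
}
```

The two calls are separate requests, so another writer could change the configuration between them.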

##### RBACGroups

Types:

- <code><a href="./src/resources/beta/organization/claude-code/managed-settings/rbac-groups.ts">BetaClaudeCodeRBACGroupManagedSettings</a></code>
- <code><a href="./src/resources/beta/organization/claude-code/managed-settings/rbac-groups.ts">BetaClaudeCodeRBACGroupManagedSettingsSummary</a></code>
- <code><a href="./src/resources/beta/organization/claude-code/managed-settings/rbac-groups.ts">BetaClaudeCodeRBACGroupStatus</a></code>
- <code><a href="./src/resources/beta/organization/claude-code/managed-settings/rbac-groups.ts">BetaClaudeCodeRBACGroupStatusActive</a></code>
- <code><a href="./src/resources/beta/organization/claude-code/managed-settings/rbac-groups.ts">BetaClaudeCodeRBACGroupStatusDeleted</a></code>
- <code><a href="./src/resources/beta/organization/claude-code/managed-settings/rbac-groups.ts">BetaClaudeCodeRBACGroupStatusUnknown</a></code>
- <code><a href="./src/resources/beta/organization/claude-code/managed-settings/rbac-groups.ts">BetaDeletedClaudeCodeRBACGroupManagedSettings</a></code>

Methods:

- <code title="get /v1/organizations/claude_code/managed_settings/rbac_groups/{rbac_group_id}">client.beta.organization.claudeCode.managedSettings.rbacGroups.<a href="./src/resources/beta/organization/claude-code/managed-settings/rbac-groups.ts">retrieve</a>(rbacGroupID, { ...params }) -> BetaClaudeCodeRBACGroupManagedSettings</code>
- <code title="get /v1/organizations/claude_code/managed_settings/rbac_groups">client.beta.organization.claudeCode.managedSettings.rbacGroups.<a href="./src/resources/beta/organization/claude-code/managed-settings/rbac-groups.ts">list</a>({ ...params }) -> BetaClaudeCodeRBACGroupManagedSettingsSummariesPageCursor</code>
- <code title="delete /v1/organizations/claude_code/managed_settings/rbac_groups/{rbac_group_id}">client.beta.organization.claudeCode.managedSettings.rbacGroups.<a href="./src/resources/beta/organization/claude-code/managed-settings/rbac-groups.ts">delete</a>(rbacGroupID, { ...params }) -> BetaDeletedClaudeCodeRBACGroupManagedSettings</code>
- <code title="post /v1/organizations/claude_code/managed_settings/rbac_groups/{rbac_group_id}">client.beta.organization.claudeCode.managedSettings.rbacGroups.<a href="./src/resources/beta/organization/claude-code/managed-settings/rbac-groups.ts">set</a>(rbacGroupID, { ...params }) -> BetaClaudeCodeRBACGroupManagedSettings</code>
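
No `create` or `update` method is listed for this resource, so writes appear to go through `set` and removals through `delete`. The sketch below routes between the two. The `RBACGroupsResource` interface, the `setOrClear` helper, the untyped params, and calling `delete` with no params are assumptions.

```typescript
// Assumption: stand-in for the real `set` params defined in rbac-groups.ts.
type RBACGroupSetParams = Record<string, unknown>;

// Hypothetical view of managedSettings.rbacGroups (delete params assumed optional).
interface RBACGroupsResource {
  set(rbacGroupID: string, params: RBACGroupSetParams): Promise<unknown>;
  delete(rbacGroupID: string): Promise<unknown>;
}

// Hypothetical helper: null removes the group's settings, anything else writes them.
function setOrClear(
  rbacGroups: RBACGroupsResource,
  rbacGroupID: string,
  params: RBACGroupSetParams | null,
): Promise<unknown> {
  if (params === null) {
    return rbacGroups.delete(rbacGroupID);
  }
  return rbacGroups.set(rbacGroupID, params);
}
```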

##### RBACGroupDefault

Types:

- <code><a href="./src/resources/beta/organization/claude-code/managed-settings/rbac-group-default.ts">BetaClaudeCodeRBACGroupDefaultManagedSettings</a></code>

Methods:

- <code title="get /v1/organizations/claude_code/managed_settings/rbac_group_default">client.beta.organization.claudeCode.managedSettings.rbacGroupDefault.<a href="./src/resources/beta/organization/claude-code/managed-settings/rbac-group-default.ts">retrieve</a>({ ...params }) -> BetaClaudeCodeRBACGroupDefaultManagedSettings</code>
- <code title="post /v1/organizations/claude_code/managed_settings/rbac_group_default">client.beta.organization.claudeCode.managedSettings.rbacGroupDefault.<a href="./src/resources/beta/organization/claude-code/managed-settings/rbac-group-default.ts">update</a>({ ...params }) -> BetaClaudeCodeRBACGroupDefaultManagedSettings</code>
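
One possible client-side pattern is to read a group's own settings and fall back to `rbacGroupDefault.retrieve` when the group has none. This is a sketch, assuming a missing group entry surfaces as an error with `status` 404 and that both `retrieve` calls accept no params. The `ManagedSettingsResource` interface and both helpers are hypothetical, and the server's own precedence rules may differ.

```typescript
// Assumption: stand-in for both the group and the default settings types.
type ManagedSettings = Record<string, unknown>;

// Hypothetical view of claudeCode.managedSettings (params assumed optional).
interface ManagedSettingsResource {
  rbacGroups: { retrieve(rbacGroupID: string): Promise<ManagedSettings> };
  rbacGroupDefault: { retrieve(): Promise<ManagedSettings> };
}

// Assumption: "no settings for this group" is reported as an error with status 404.
function isNotFound(err: unknown): boolean {
  return typeof err === 'object' && err !== null && (err as { status?: unknown }).status === 404;
}

// Hypothetical helper: prefer the group's settings, otherwise return the default.
async function groupOrDefaultSettings(
  managedSettings: ManagedSettingsResource,
  rbacGroupID: string,
): Promise<ManagedSettings> {
  try {
    return await managedSettings.rbacGroups.retrieve(rbacGroupID);
  } catch (err) {
    // Any error other than a 404 is passed on to the caller.
    if (!isNotFound(err)) throw err;
    return managedSettings.rbacGroupDefault.retrieve();
  }
}
```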

### ClaudeTag

Types:

- <code><a href="./src/resources/beta/organization/claude-tag/claude-tag.ts">BetaAPIKeyScopeMissingErrorDetails</a></code>
- <code><a href="./src/resources/beta/organization/claude-tag/claude-tag.ts">BetaBundleAttachmentNotSupportedErrorDetails</a></code>
- <code><a href="./src/resources/beta/organization/claude-tag/claude-tag.ts">BetaBundleLimitExceededErrorDetails</a></code>
- <code><a href="./src/resources/beta/organization/claude-tag/claude-tag.ts">BetaBundleOnCallErrorDetails</a></code>
- <code><a href="./src/resources/beta/organization/claude-tag/claude-tag.ts">BetaClaudeTagCredentialsNotEnabledErrorDetails</a></code>
- <code><a href="./src/resources/beta/organization/claude-tag/claude-tag.ts">BetaClaudeTagDefaultSettingSource</a></code>
- <code><a href="./src/resources/beta/organization/claude-tag/claude-tag.ts">BetaClaudeTagGuestPolicy</a></code>
- <code><a href="./src/resources/beta/organization/claude-tag/claude-tag.ts">BetaClaudeTagGuestPolicyAllow</a></code>
- <code><a href="./src/resources/beta/organization/claude-tag/claude-tag.ts">BetaClaudeTagGuestPolicyChannelOnly</a></code>
- <code><a href="./src/resources/beta/organization/claude-tag/claude-tag.ts">BetaClaudeTagGuestPolicyRestrict</a></code>
- <code><a href="./src/resources/beta/organization/claude-tag/claude-tag.ts">BetaClaudeTagReplyMode</a></code>
- <code><a href="./src/resources/beta/organization/claude-tag/claude-tag.ts">BetaClaudeTagReplyModeAlwaysAwake</a></code>
- <code><a href="./src/resources/beta/organization/claude-tag/claude-tag.ts">BetaClaudeTagReplyModeAutomatic</a></code>
- <code><a href="./src/resources/beta/organization/claude-tag/claude-tag.ts">BetaClaudeTagReplyModeMentionOnly</a></code>
- <code><a href="./src/resources/beta/organization/claude-tag/claude-tag.ts">BetaClaudeTagReplyModeThread</a></code>
- <code><a href="./src/resources/beta/organization/claude-tag/claude-tag.ts">BetaClaudeTagSettingSource</a></code>
- <code><a href="./src/resources/beta/organization/claude-tag/claude-tag.ts">BetaClaudeTagSettingSources</a></code>
- <code><a href="./src/resources/beta/organization/claude-tag/claude-tag.ts">BetaClaudeTagSettings</a></code>
- <code><a href="./src/resources/beta/organization/claude-tag/claude-tag.ts">BetaClaudeTagSettingsCreate</a></code>
- <code><a href="./src/resources/beta/organization/claude-tag/claude-tag.ts">BetaClaudeTagSettingsUpdate</a></code>
- <code><a href="./src/resources/beta/organization/claude-tag/claude-tag.ts">BetaClaudeTagSlackChannelIdentifiers</a></code>
- <code><a href="./src/resources/beta/organization/claude-tag/claude-tag.ts">BetaClaudeTagSlackChannelSettingSource</a></code>
- <code><a href="./src/resources/beta/organization/claude-tag/claude-tag.ts">BetaClaudeTagSlackDefaultSettingSource</a></code>
- <code><a href="./src/resources/beta/organization/claude-tag/claude-tag.ts">BetaClaudeTagSlackGridChannelSettingSource</a></code>
- <code><a href="./src/resources/beta/organization/claude-tag/claude-tag.ts">BetaClaudeTagSlackParentChannelSettingSource</a></code>
- <code><a href="./src/resources/beta/organization/claude-tag/claude-tag.ts">BetaClaudeTagSlackWorkspaceIdentifiers</a></code>
- <code><a href="./src/resources/beta/organization/claude-tag/claude-tag.ts">BetaClaudeTagSlackWorkspaceSettingSource</a></code>
- <code><a href="./src/resources/beta/organization/claude-tag/claude-tag.ts">BetaClaudeTagWritesNotEnabledErrorDetails</a></code>
- <code><a href="./src/resources/beta/organization/claude-tag/claude-tag.ts">BetaComplianceConfigurationRestrictedErrorDetails</a></code>
- <code><a href="./src/resources/beta/organization/claude-tag/claude-tag.ts">BetaDomainAlreadyExistsErrorDetails</a></code>
- <code><a href="./src/resources/beta/organization/claude-tag/claude-tag.ts">BetaDomainLimitExceededErrorDetails</a></code>
- <code><a href="./src/resources/beta/organization/claude-tag/claude-tag.ts">BetaDomainReadOnlyErrorDetails</a></code>
- <code><a href="./src/resources/beta/organization/claude-tag/claude-tag.ts">BetaOrganizationLevelScopedAPIKeyRequiredErrorDetails</a></code>
- <code><a href="./src/resources/beta/organization/claude-tag/claude-tag.ts">BetaPluginLimitExceededErrorDetails</a></code>
- <code><a href="./src/resources/beta/organization/claude-tag/claude-tag.ts">BetaPluginNotAvailableErrorDetails</a></code>
- <code><a href="./src/resources/beta/organization/claude-tag/claude-tag.ts">BetaRepositoryLimitExceededErrorDetails</a></code>
- <code><a href="./src/resources/beta/organization/claude-tag/claude-tag.ts">BetaRepositoryNotAvailableErrorDetails</a></code>
- <code><a href="./src/resources/beta/organization/claude-tag/claude-tag.ts">BetaRepositoryReadOnlyErrorDetails</a></code>
- <code><a href="./src/resources/beta/organization/claude-tag/claude-tag.ts">BetaRepositoryRenamedErrorDetails</a></code>
- <code><a href="./src/resources/beta/organization/claude-tag/claude-tag.ts">BetaRepositoryWritableErrorDetails</a></code>
- <code><a href="./src/resources/beta/organization/claude-tag/claude-tag.ts">BetaSlackChannelSetUpEnvironmentNotFoundErrorDetails</a></code>
- <code><a href="./src/resources/beta/organization/claude-tag/claude-tag.ts">BetaSlackChannelSetUpSettingsConflictErrorDetails</a></code>
- <code><a href="./src/resources/beta/organization/claude-tag/claude-tag.ts">BetaSlackChannelSetUpSettingsRefusedErrorDetails</a></code>
- <code><a href="./src/resources/beta/organization/claude-tag/claude-tag.ts">BetaBundleAttachmentNotSupportedError</a></code>
- <code><a href="./src/resources/beta/organization/claude-tag/claude-tag.ts">BetaBundleLimitExceededError</a></code>
- <code><a href="./src/resources/beta/organization/claude-tag/claude-tag.ts">BetaBundleOnCallError</a></code>
- <code><a href="./src/resources/beta/organization/claude-tag/claude-tag.ts">BetaDomainLimitExceededError</a></code>
- <code><a href="./src/resources/beta/organization/claude-tag/claude-tag.ts">BetaDomainReadOnlyError</a></code>
- <code><a href="./src/resources/beta/organization/claude-tag/claude-tag.ts">BetaPluginLimitExceededError</a></code>
- <code><a href="./src/resources/beta/organization/claude-tag/claude-tag.ts">BetaPluginNotAvailableError</a></code>
- <code><a href="./src/resources/beta/organization/claude-tag/claude-tag.ts">BetaRepositoryLimitExceededError</a></code>
- <code><a href="./src/resources/beta/organization/claude-tag/claude-tag.ts">BetaRepositoryNotAvailableError</a></code>
- <code><a href="./src/resources/beta/organization/claude-tag/claude-tag.ts">BetaRepositoryReadOnlyError</a></code>
- <code><a href="./src/resources/beta/organization/claude-tag/claude-tag.ts">BetaRepositoryRenamedError</a></code>
- <code><a href="./src/resources/beta/organization/claude-tag/claude-tag.ts">BetaRepositoryWritableError</a></code>
- <code><a href="./src/resources/beta/organization/claude-tag/claude-tag.ts">BetaSlackChannelSetUpSettingsRefusedError</a></code>
- <code><a href="./src/resources/beta/organization/claude-tag/claude-tag.ts">BetaAPIKeyScopeMissingError</a></code>
- <code><a href="./src/resources/beta/organization/claude-tag/claude-tag.ts">BetaClaudeTagCredentialsNotEnabledError</a></code>
- <code><a href="./src/resources/beta/organization/claude-tag/claude-tag.ts">BetaClaudeTagWritesNotEnabledError</a></code>
- <code><a href="./src/resources/beta/organization/claude-tag/claude-tag.ts">BetaComplianceConfigurationRestrictedError</a></code>
- <code><a href="./src/resources/beta/organization/claude-tag/claude-tag.ts">BetaOrganizationLevelScopedAPIKeyRequiredError</a></code>
- <code><a href="./src/resources/beta/organization/claude-tag/claude-tag.ts">BetaSlackChannelSetUpEnvironmentNotFoundError</a></code>
- <code><a href="./src/resources/beta/organization/claude-tag/claude-tag.ts">BetaDomainAlreadyExistsError</a></code>
- <code><a href="./src/resources/beta/organization/claude-tag/claude-tag.ts">BetaSlackChannelSetUpSettingsConflictError</a></code>

#### SlackChannels

Types:

- <code><a href="./src/resources/beta/organization/claude-tag/slack-channels.ts">BetaClaudeTagDeletedSlackChannel</a></code>
- <code><a href="./src/resources/beta/organization/claude-tag/slack-channels.ts">BetaClaudeTagSlackChannel</a></code>

Methods:

- <code title="post /v1/organizations/claude_tag/slack_channels">client.beta.organization.claudeTag.slackChannels.<a href="./src/resources/beta/organization/claude-tag/slack-channels.ts">create</a>({ ...params }) -> BetaClaudeTagSlackChannel</code>
- <code title="get /v1/organizations/claude_tag/slack_channels/{id}">client.beta.organization.claudeTag.slackChannels.<a href="./src/resources/beta/organization/claude-tag/slack-channels.ts">retrieve</a>(id, { ...params }) -> BetaClaudeTagSlackChannel</code>
- <code title="post /v1/organizations/claude_tag/slack_channels/{id}">client.beta.organization.claudeTag.slackChannels.<a href="./src/resources/beta/organization/claude-tag/slack-channels.ts">update</a>(id, { ...params }) -> BetaClaudeTagSlackChannel</code>
- <code title="get /v1/organizations/claude_tag/slack_channels">client.beta.organization.claudeTag.slackChannels.<a href="./src/resources/beta/organization/claude-tag/slack-channels.ts">list</a>({ ...params }) -> BetaClaudeTagSlackChannelsPageCursor</code>
- <code title="delete /v1/organizations/claude_tag/slack_channels/{id}">client.beta.organization.claudeTag.slackChannels.<a href="./src/resources/beta/organization/claude-tag/slack-channels.ts">delete</a>(id, { ...params }) -> BetaClaudeTagDeletedSlackChannel</code>
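
Because `list` returns a page cursor, results may span several pages. A minimal sketch of walking all of them for one Slack workspace, passed as `slack_workspace_id`. The value returned by `list` is async-iterable over individual channels, and each channel has an `id` field. The `SlackChannelsResource` interface and `listChannelIDs` helper are hypothetical.

```typescript
// Only the `id` field of BetaClaudeTagSlackChannel is modeled.
interface SlackChannel {
  id: string;
}

// Hypothetical view of claudeTag.slackChannels (list is async-iterable).
interface SlackChannelsResource {
  list(params: { slack_workspace_id: string }): AsyncIterable<SlackChannel>;
}

// Hypothetical helper: consume the whole iterator and collect the channel IDs.
async function listChannelIDs(slackChannels: SlackChannelsResource, slackWorkspaceID: string): Promise<string[]> {
  const ids: string[] = [];
  for await (const channel of slackChannels.list({ slack_workspace_id: slackWorkspaceID })) {
    ids.push(channel.id);
  }
  return ids;
}
```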

#### SlackWorkspaces

Types:

- <code><a href="./src/resources/beta/organization/claude-tag/slack-workspaces.ts">BetaClaudeTagSlackWorkspace</a></code>

Methods:

- <code title="get /v1/organizations/claude_tag/slack_workspaces/{id}">client.beta.organization.claudeTag.slackWorkspaces.<a href="./src/resources/beta/organization/claude-tag/slack-workspaces.ts">retrieve</a>(id, { ...params }) -> BetaClaudeTagSlackWorkspace</code>
- <code title="post /v1/organizations/claude_tag/slack_workspaces/{id}">client.beta.organization.claudeTag.slackWorkspaces.<a href="./src/resources/beta/organization/claude-tag/slack-workspaces.ts">update</a>(id, { ...params }) -> BetaClaudeTagSlackWorkspace</code>
- <code title="get /v1/organizations/claude_tag/slack_workspaces">client.beta.organization.claudeTag.slackWorkspaces.<a href="./src/resources/beta/organization/claude-tag/slack-workspaces.ts">list</a>({ ...params }) -> BetaClaudeTagSlackWorkspacesPageCursor</code>
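
No `create` or `delete` method is listed for workspaces, so a typical flow would discover them with `list` and then call `update`. The sketch below applies one set of params to every workspace. The async-iterable `list`, the `id` field, the untyped params, and the `updateAllWorkspaces` helper are assumptions.

```typescript
// Assumption: stand-ins for the types defined in slack-workspaces.ts.
type WorkspaceUpdateParams = Record<string, unknown>;
interface SlackWorkspace {
  id: string;
}

// Hypothetical view of claudeTag.slackWorkspaces (list assumed async-iterable).
interface SlackWorkspacesResource {
  list(): AsyncIterable<SlackWorkspace>;
  update(id: string, params: WorkspaceUpdateParams): Promise<SlackWorkspace>;
}

// Hypothetical helper: collect every ID first, then update one workspace at a time.
async function updateAllWorkspaces(
  slackWorkspaces: SlackWorkspacesResource,
  params: WorkspaceUpdateParams,
): Promise<SlackWorkspace[]> {
  const ids: string[] = [];
  for await (const workspace of slackWorkspaces.list()) {
    ids.push(workspace.id);
  }
  const updated: SlackWorkspace[] = [];
  for (const id of ids) {
    updated.push(await slackWorkspaces.update(id, params));
  }
  return updated;
}
```

Finishing the listing before the first write keeps the updates from interleaving with pagination.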

#### Bundles

Types:

- <code><a href="./src/resources/beta/organization/claude-tag/bundles/bundles.ts">BetaClaudeTagBundle</a></code>

Methods:

- <code title="post /v1/organizations/claude_tag/bundles">client.beta.organization.claudeTag.bundles.<a href="./src/resources/beta/organization/claude-tag/bundles/bundles.ts">create</a>({ ...params }) -> BetaClaudeTagBundle</code>
- <code title="get /v1/organizations/claude_tag/bundles/{bundle_id}">client.beta.organization.claudeTag.bundles.<a href="./src/resources/beta/organization/claude-tag/bundles/bundles.ts">retrieve</a>(bundleID, { ...params }) -> BetaClaudeTagBundle</code>
- <code title="post /v1/organizations/claude_tag/bundles/{bundle_id}">client.beta.organization.claudeTag.bundles.<a href="./src/resources/beta/organization/claude-tag/bundles/bundles.ts">update</a>(bundleID, { ...params }) -> BetaClaudeTagBundle</code>
- <code title="get /v1/organizations/claude_tag/bundles">client.beta.organization.claudeTag.bundles.<a href="./src/resources/beta/organization/claude-tag/bundles/bundles.ts">list</a>({ ...params }) -> BetaClaudeTagBundlesPageCursor</code>
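
`create` and `update` both use POST and both return a `BetaClaudeTagBundle`; only `update` takes a `bundleID`. A minimal sketch that picks between them, using one untyped params object for both calls (the real create and update params may differ). The `BundlesResource` interface and the `saveBundle` helper are hypothetical.

```typescript
// Stand-ins for the types defined in bundles.ts.
type BundleParams = Record<string, unknown>;
type ClaudeTagBundle = Record<string, unknown>;

// Hypothetical view of claudeTag.bundles.
interface BundlesResource {
  create(params: BundleParams): Promise<ClaudeTagBundle>;
  update(bundleID: string, params: BundleParams): Promise<ClaudeTagBundle>;
}

// Hypothetical helper: create when no ID is known, otherwise update that bundle.
function saveBundle(bundles: BundlesResource, params: BundleParams, bundleID?: string): Promise<ClaudeTagBundle> {
  return bundleID === undefined ? bundles.create(params) : bundles.update(bundleID, params);
}
```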

##### Plugins

Types:

- <code><a href="./src/resources/beta/organization/claude-tag/bundles/plugins.ts">BetaClaudeTagBundlePlugins</a></code>

Methods:

- <code title="get /v1/organizations/claude_tag/bundles/{bundle_id}/plugins">client.beta.organization.claudeTag.bundles.plugins.<a href="./src/resources/beta/organization/claude-tag/bundles/plugins.ts">retrieve</a>(bundleID, { ...params }) -> BetaClaudeTagBundlePlugins</code>
- <code title="post /v1/organizations/claude_tag/bundles/{bundle_id}/plugins">client.beta.organization.claudeTag.bundles.plugins.<a href="./src/resources/beta/organization/claude-tag/bundles/plugins.ts">update</a>(bundleID, { ...params }) -> BetaClaudeTagBundlePlugins</code>

##### Repositories

Types:

- <code><a href="./src/resources/beta/organization/claude-tag/bundles/repositories.ts">BetaClaudeTagBundleRepositories</a></code>

Methods:

- <code title="get /v1/organizations/claude_tag/bundles/{bundle_id}/repositories">client.beta.organization.claudeTag.bundles.repositories.<a href="./src/resources/beta/organization/claude-tag/bundles/repositories.ts">retrieve</a>(bundleID, { ...params }) -> BetaClaudeTagBundleRepositories</code>
- <code title="post /v1/organizations/claude_tag/bundles/{bundle_id}/repositories">client.beta.organization.claudeTag.bundles.repositories.<a href="./src/resources/beta/organization/claude-tag/bundles/repositories.ts">update</a>(bundleID, { ...params }) -> BetaClaudeTagBundleRepositories</code>
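
A bundle, its plugins, and its repositories are all read by `bundleID` alone, so the three requests can be issued concurrently. This sketch assumes each `retrieve` accepts no params; the `BundleReader` interface and `describeBundle` helper are hypothetical.

```typescript
// Hypothetical shape shared by the three retrieve methods (params assumed optional).
interface RetrieveByBundle {
  retrieve(bundleID: string): Promise<unknown>;
}

// Hypothetical view of claudeTag.bundles with two of its subresources.
interface BundleReader extends RetrieveByBundle {
  plugins: RetrieveByBundle;
  repositories: RetrieveByBundle;
}

// Hypothetical helper: start all three reads at once; rejects if any of them fails.
async function describeBundle(bundles: BundleReader, bundleID: string) {
  const [bundle, plugins, repositories] = await Promise.all([
    bundles.retrieve(bundleID),
    bundles.plugins.retrieve(bundleID),
    bundles.repositories.retrieve(bundleID),
  ]);
  return { bundle, plugins, repositories };
}
```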

##### Credentials

Types:

- <code><a href="./src/resources/beta/organization/claude-tag/bundles/credentials.ts">BetaClaudeTagBundleCredential</a></code>
- <code><a href="./src/resources/beta/organization/claude-tag/bundles/credentials.ts">BetaClaudeTagBundleCredentialAnthropicOIDCAuth</a></code>
- <code><a href="./src/resources/beta/organization/claude-tag/bundles/credentials.ts">BetaClaudeTagBundleCredentialAuth</a></code>
- <code><a href="./src/resources/beta/organization/claude-tag/bundles/credentials.ts">BetaClaudeTagBundleCredentialAuthParam</a></code>
- <code><a href="./src/resources/beta/organization/claude-tag/bundles/credentials.ts">BetaClaudeTagBundleCredentialAuthUpdate</a></code>
- <code><a href="./src/resources/beta/organization/claude-tag/bundles/credentials.ts">BetaClaudeTagBundleCredentialAWSSigV4Auth</a></code>
- <code><a href="./src/resources/beta/organization/claude-tag/bundles/credentials.ts">BetaClaudeTagBundleCredentialBasicAuth</a></code>
- <code><a href="./src/resources/beta/organization/claude-tag/bundles/credentials.ts">BetaClaudeTagBundleCredentialBasicAuthParam</a></code>
- <code><a href="./src/resources/beta/organization/claude-tag/bundles/credentials.ts">BetaClaudeTagBundleCredentialBearerAuth</a></code>
- <code><a href="./src/resources/beta/organization/claude-tag/bundles/credentials.ts">BetaClaudeTagBundleCredentialBearerAuthParam</a></code>
- <code><a href="./src/resources/beta/organization/claude-tag/bundles/credentials.ts">BetaClaudeTagBundleCredentialBodyParamAuth</a></code>
- <code><a href="./src/resources/beta/organization/claude-tag/bundles/credentials.ts">BetaClaudeTagBundleCredentialGCPIAPAuth</a></code>
- <code><a href="./src/resources/beta/organization/claude-tag/bundles/credentials.ts">BetaClaudeTagBundleCredentialGCPServiceAccountKeyAuth</a></code>
- <code><a href="./src/resources/beta/organization/claude-tag/bundles/credentials.ts">BetaClaudeTagBundleCredentialGCPServiceAccountKeyAuthParam</a></code>
- <code><a href="./src/resources/beta/organization/claude-tag/bundles/credentials.ts">BetaClaudeTagBundleCredentialGCPServiceAccountKeyAuthUpdate</a></code>
- <code><a href="./src/resources/beta/organization/claude-tag/bundles/credentials.ts">BetaClaudeTagBundleCredentialHeader</a></code>
- <code><a href="./src/resources/beta/organization/claude-tag/bundles/credentials.ts">BetaClaudeTagBundleCredentialHeaderParam</a></code>
- <code><a href="./src/resources/beta/organization/claude-tag/bundles/credentials.ts">BetaClaudeTagBundleCredentialMCPOAuthAuth</a></code>
- <code><a href="./src/resources/beta/organization/claude-tag/bundles/credentials.ts">BetaClaudeTagBundleCredentialOAuth2AuthorizationCodeAuth</a></code>
- <code><a href="./src/resources/beta/organization/claude-tag/bundles/credentials.ts">BetaClaudeTagBundleCredentialOAuth2ClientCredentialsAuth</a></code>
- <code><a href="./src/resources/beta/organization/claude-tag/bundles/credentials.ts">BetaClaudeTagBundleCredentialOAuth2JWTBearerAuth</a></code>
- <code><a href="./src/resources/beta/organization/claude-tag/bundles/credentials.ts">BetaClaudeTagBundleCredentialOAuth2JWTBearerAuthParam</a></code>
- <code><a href="./src/resources/beta/organization/claude-tag/bundles/credentials.ts">BetaClaudeTagBundleCredentialOAuth2JWTBearerAuthUpdate</a></code>
- <code><a href="./src/resources/beta/organization/claude-tag/bundles/credentials.ts">BetaClaudeTagDeletedBundleCredential</a></code>

Methods:

- <code title="post /v1/organizations/claude_tag/bundles/{bundle_id}/credentials">client.beta.organization.claudeTag.bundles.credentials.<a href="./src/resources/beta/organization/claude-tag/bundles/credentials.ts">create</a>(bundleID, { ...params }) -> BetaClaudeTagBundleCredential</code>
- <code title="get /v1/organizations/claude_tag/bundles/{bundle_id}/credentials/{credential_id}">client.beta.organization.claudeTag.bundles.credentials.<a href="./src/resources/beta/organization/claude-tag/bundles/credentials.ts">retrieve</a>(credentialID, { ...params }) -> BetaClaudeTagBundleCredential</code>
- <code title="post /v1/organizations/claude_tag/bundles/{bundle_id}/credentials/{credential_id}">client.beta.organization.claudeTag.bundles.credentials.<a href="./src/resources/beta/organization/claude-tag/bundles/credentials.ts">update</a>(credentialID, { ...params }) -> BetaClaudeTagBundleCredential</code>
- <code title="get /v1/organizations/claude_tag/bundles/{bundle_id}/credentials">client.beta.organization.claudeTag.bundles.credentials.<a href="./src/resources/beta/organization/claude-tag/bundles/credentials.ts">list</a>(bundleID, { ...params }) -> BetaClaudeTagBundleCredentialsPageCursor</code>
- <code title="delete /v1/organizations/claude_tag/bundles/{bundle_id}/credentials/{credential_id}">client.beta.organization.claudeTag.bundles.credentials.<a href="./src/resources/beta/organization/claude-tag/bundles/credentials.ts">delete</a>(credentialID, { ...params }) -> BetaClaudeTagDeletedBundleCredential</code>
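
The `retrieve`, `update`, and `delete` paths contain both `{bundle_id}` and `{credential_id}`, but their signatures take only `credentialID` positionally. The sketch below assumes the bundle is passed as a `bundle_id` field inside the params object. The async-iterable `list`, the `id` field, the `CredentialsResource` interface, and the `retrieveAllCredentials` helper are also assumptions.

```typescript
// Assumption: only the `id` field of BetaClaudeTagBundleCredential is modeled.
interface BundleCredential {
  id: string;
}

// Hypothetical view of claudeTag.bundles.credentials.
interface CredentialsResource {
  list(bundleID: string): AsyncIterable<BundleCredential>;
  // Assumption: the parent path parameter travels in params as `bundle_id`.
  retrieve(credentialID: string, params: { bundle_id: string }): Promise<BundleCredential>;
}

// Hypothetical helper: list by bundle ID, then fetch each credential by its own ID.
async function retrieveAllCredentials(
  credentials: CredentialsResource,
  bundleID: string,
): Promise<BundleCredential[]> {
  const results: BundleCredential[] = [];
  for await (const credential of credentials.list(bundleID)) {
    results.push(await credentials.retrieve(credential.id, { bundle_id: bundleID }));
  }
  return results;
}
```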

##### Domains

Types:

- <code><a href="./src/resources/beta/organization/claude-tag/bundles/domains.ts">BetaClaudeTagBundleDomain</a></code>
- <code><a href="./src/resources/beta/organization/claude-tag/bundles/domains.ts">BetaClaudeTagBundleDomainAction</a></code>
- <code><a href="./src/resources/beta/organization/claude-tag/bundles/domains.ts">BetaClaudeTagBundleDomainAllow</a></code>
- <code><a href="./src/resources/beta/organization/claude-tag/bundles/domains.ts">BetaClaudeTagBundleDomainBlock</a></code>
- <code><a href="./src/resources/beta/organization/claude-tag/bundles/domains.ts">BetaClaudeTagBundleDomainMatch</a></code>
- <code><a href="./src/resources/beta/organization/claude-tag/bundles/domains.ts">BetaClaudeTagBundleDomainMatchParam</a></code>
- <code><a href="./src/resources/beta/organization/claude-tag/bundles/domains.ts">BetaClaudeTagBundleDomainMatchUpdate</a></code>
- <code><a href="./src/resources/beta/organization/claude-tag/bundles/domains.ts">BetaClaudeTagBundleDomainMethod</a></code>
- <code><a href="./src/resources/beta/organization/claude-tag/bundles/domains.ts">BetaClaudeTagDeletedBundleDomain</a></code>

Methods:

- <code title="post /v1/organizations/claude_tag/bundles/{bundle_id}/domains">client.beta.organization.claudeTag.bundles.domains.<a href="./src/resources/beta/organization/claude-tag/bundles/domains.ts">create</a>(bundleID, { ...params }) -> BetaClaudeTagBundleDomain</code>
- <code title="get /v1/organizations/claude_tag/bundles/{bundle_id}/domains/{domain_id}">client.beta.organization.claudeTag.bundles.domains.<a href="./src/resources/beta/organization/claude-tag/bundles/domains.ts">retrieve</a>(domainID, { ...params }) -> BetaClaudeTagBundleDomain</code>
- <code title="post /v1/organizations/claude_tag/bundles/{bundle_id}/domains/{domain_id}">client.beta.organization.claudeTag.bundles.domains.<a href="./src/resources/beta/organization/claude-tag/bundles/domains.ts">update</a>(domainID, { ...params }) -> BetaClaudeTagBundleDomain</code>
- <code title="get /v1/organizations/claude_tag/bundles/{bundle_id}/domains">client.beta.organization.claudeTag.bundles.domains.<a href="./src/resources/beta/organization/claude-tag/bundles/domains.ts">list</a>(bundleID, { ...params }) -> BetaClaudeTagBundleDomainsPageCursor</code>
- <code title="delete /v1/organizations/claude_tag/bundles/{bundle_id}/domains/{domain_id}">client.beta.organization.claudeTag.bundles.domains.<a href="./src/resources/beta/organization/claude-tag/bundles/domains.ts">delete</a>(domainID, { ...params }) -> BetaClaudeTagDeletedBundleDomain</code>
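
`create` takes `bundleID` as its first argument, while `update` and `delete` take `domainID`. A small wrapper can bind the bundle once so callers do not have to track that difference. This is a sketch, assuming the bundle is passed to `update` and `delete` as a `bundle_id` param; the `DomainsResource` interface, the untyped params, and the `domainsForBundle` helper are hypothetical.

```typescript
// Assumption: stand-in for the create and update params defined in domains.ts.
type DomainParams = Record<string, unknown>;

// Hypothetical view of claudeTag.bundles.domains (`bundle_id` param is assumed).
interface DomainsResource {
  create(bundleID: string, params: DomainParams): Promise<unknown>;
  update(domainID: string, params: DomainParams & { bundle_id: string }): Promise<unknown>;
  delete(domainID: string, params: { bundle_id: string }): Promise<unknown>;
}

// Hypothetical helper: returns the same operations with the bundle ID filled in.
function domainsForBundle(domains: DomainsResource, bundleID: string) {
  return {
    create: (params: DomainParams) => domains.create(bundleID, params),
    // bundle_id is spread last so it always refers to the bound bundle.
    update: (domainID: string, params: DomainParams) =>
      domains.update(domainID, { ...params, bundle_id: bundleID }),
    delete: (domainID: string) => domains.delete(domainID, { bundle_id: bundleID }),
  };
}
```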

##### Targets

Types:

- <code><a href="./src/resources/beta/organization/claude-tag/bundles/targets.ts">BetaClaudeTagBundleTarget</a></code>
- <code><a href="./src/resources/beta/organization/claude-tag/bundles/targets.ts">BetaClaudeTagBundleTargetCreate</a></code>
- <code><a href="./src/resources/beta/organization/claude-tag/bundles/targets.ts">BetaClaudeTagDeletedBundleTarget</a></code>
- <code><a href="./src/resources/beta/organization/claude-tag/bundles/targets.ts">BetaClaudeTagSlackChannelBundleTarget</a></code>
- <code><a href="./src/resources/beta/organization/claude-tag/bundles/targets.ts">BetaClaudeTagSlackChannelBundleTargetCreate</a></code>
- <code><a href="./src/resources/beta/organization/claude-tag/bundles/targets.ts">BetaClaudeTagSlackWorkspaceBundleTarget</a></code>
- <code><a href="./src/resources/beta/organization/claude-tag/bundles/targets.ts">BetaClaudeTagSlackWorkspaceBundleTargetCreate</a></code>

Methods:

- <code title="post /v1/organizations/claude_tag/bundles/{bundle_id}/targets">client.beta.organization.claudeTag.bundles.targets.<a href="./src/resources/beta/organization/claude-tag/bundles/targets.ts">create</a>(bundleID, { ...params }) -> BetaClaudeTagBundleTarget</code>
- <code title="get /v1/organizations/claude_tag/bundles/{bundle_id}/targets/{target_id}">client.beta.organization.claudeTag.bundles.targets.<a href="./src/resources/beta/organization/claude-tag/bundles/targets.ts">retrieve</a>(targetID, { ...params }) -> BetaClaudeTagBundleTarget</code>
- <code title="get /v1/organizations/claude_tag/bundles/{bundle_id}/targets">client.beta.organization.claudeTag.bundles.targets.<a href="./src/resources/beta/organization/claude-tag/bundles/targets.ts">list</a>(bundleID, { ...params }) -> BetaClaudeTagBundleTargetsPageCursor</code>
- <code title="delete /v1/organizations/claude_tag/bundles/{bundle_id}/targets/{target_id}">client.beta.organization.claudeTag.bundles.targets.<a href="./src/resources/beta/organization/claude-tag/bundles/targets.ts">delete</a>(targetID, { ...params }) -> BetaClaudeTagDeletedBundleTarget</code>
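
No `update` method is listed for targets, so one way to change a target is to create the new one and then delete the old one. A minimal sketch, in which `delete` receives the bundle as a `bundle_id` param. The `TargetsResource` interface, the untyped params, and the `replaceTarget` helper are hypothetical.

```typescript
// Stand-ins for the types defined in targets.ts.
type TargetCreateParams = Record<string, unknown>;
type BundleTarget = Record<string, unknown>;

// Hypothetical view of claudeTag.bundles.targets.
interface TargetsResource {
  create(bundleID: string, params: TargetCreateParams): Promise<BundleTarget>;
  delete(targetID: string, params: { bundle_id: string }): Promise<unknown>;
}

// Hypothetical helper: create first, so a failed create leaves the old target in place.
async function replaceTarget(
  targets: TargetsResource,
  bundleID: string,
  oldTargetID: string,
  params: TargetCreateParams,
): Promise<BundleTarget> {
  const created = await targets.create(bundleID, params);
  await targets.delete(oldTargetID, { bundle_id: bundleID });
  return created;
}
```

The swap is not atomic: if `delete` fails, both targets remain and the caller has to clean up.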
