# Browser toolset

`browser_toolset_20260801` is a _toolset_: one `tools[]` entry that declares a family of member tools (`navigate`, `screenshot`, `left_click`, …). Each call arrives as a `tool_use` block whose `name` is the member and whose `toolset_name` is `'browser'`.

The SDK ships no browser driver and no URL policy. It ships the abstract class a driver subclasses. Before a call reaches the driver, the SDK runs your `urlPolicy` (on `navigate`), your `filePolicy` (on `file_upload`) and then your `confirm` (on every call). An example driver for the Chrome DevTools Protocol is in [claude-quickstarts](https://github.com/anthropics/claude-quickstarts).

## Quick start

```ts
import Anthropic from '@anthropic-ai/sdk';
import { MyBrowser, examplePolicy } from './my-browser'; // your driver and your URL policy, both shown below

// backend is your own connection to the browser, the object MyBrowser wraps
const browser = new MyBrowser(backend, { urlPolicy: examplePolicy(['example.com', 'iana.org']) });
try {
  const runner = new Anthropic().beta.messages.toolRunner({
    model: 'claude-sonnet-5-6',
    max_tokens: 1024,
    tools: [browser],
    messages: [{ role: 'user', content: 'Open example.com and tell me the page heading.' }],
  });
  for await (const message of runner) console.log(message);
} finally {
  await browser.close();
}
```

- You close the browser. The runner ([helpers.md](helpers.md#tool-helpers)) never does, so one instance can serve several runs.
- The runner runs a turn's browser actions in order and stops at the first one that fails or is refused. Other tools in the turn still run.
- Before you deploy a driver, read [Running a browser toolset safely](#running-a-browser-toolset-safely).

Without the runner, pass `browser.toJSON()` in the `tools` of `client.beta.messages.create()` and answer each browser `tool_use` in the reply (`message` below) with `browser.toolResult(toolUse)`. A refusal or failure comes back as an `is_error` result, and your loop must not run the turn's later browser actions:

```ts
const content = 'Not executed: an earlier action in this turn failed.';
const results: Anthropic.Beta.BetaToolResultBlockParam[] = [];
for (const use of message.content) {
  // only browser calls are answered here: other tools in the turn need their own results
  if (use.type !== 'tool_use' || use.toolset_name !== browser.toolsetName) continue;
  const { id: tool_use_id, toolset_name } = use; // a skipped tool_use still needs a result
  if (!results[results.length - 1]?.is_error) results.push(await browser.toolResult(use));
  else results.push({ type: 'tool_result', tool_use_id, toolset_name, is_error: true, content });
}
```

## Implement a driver

```ts
import {
  BetaAbstractBrowserToolset20260801,
  type BetaBrowserToolsetOptions,
  type BetaToolsetCallContext,
} from '@anthropic-ai/sdk/helpers/beta/toolsets';
import type * as Beta from '@anthropic-ai/sdk/resources/beta';

export class MyBrowser extends BetaAbstractBrowserToolset20260801 {
  protected backend: Backend; // whatever reaches your browser: a DevTools client, a hosted browser's API

  constructor(backend: Backend, options: Omit<BetaBrowserToolsetOptions, 'browserState'>) {
    const tabs = () =>
      backend.tabs().map((t) => ({ tab_id: t.id, title: t.title, url: t.url, active: t.active }));
    super({ ...options, browserState: () => ({ tabs: tabs(), state_changes: backend.drainChanges() }) });
    this.backend = backend;
  }

  protected override async navigate(ctx: BetaToolsetCallContext, input: Beta.BetaBrowserNavigateInput) {
    const page = await this.backend.goto(input.url, input.tab_id); // as the model wrote it: see Addresses
    return { url: page.url, status: page.status, title: page.title };
  }

  protected override async screenshot(ctx: BetaToolsetCallContext, input: Beta.BetaBrowserScreenshotInput) {
    return { data: await this.backend.pngBase64(input.tab_id) };
  }

  protected override async left_click(ctx: BetaToolsetCallContext, input: Beta.BetaBrowserLeftClickInput) {
    await this.backend.click(input.target, input.tab_id);
  }

  override async close() {
    await super.close(); // first: it waits for calls in flight
    await this.backend.close();
  }
}
```
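
`MyBrowser` leaves `backend.tabs()` and `backend.drainChanges()` to you. The sketch below shows one way to back them: buffer changes as they happen, hand each one over once, and keep a failed tab read from throwing out of `browserState`. `StateReporter`, `StateChange` and `TabReport` are hypothetical names, and `StateChange` lists only dismissed dialogs and refused navigations: your driver also reports tabs opened and downloads (the generated `BetaBrowserStateChange` types).

```ts
// Simplified: leaves out the generated BetaBrowserStateChange types (tabs opened and downloads).
type StateChange =
  | { type: 'dialog_dismissed'; kind: string; message: string }
  | { type: 'navigation_refused' };

interface TabReport {
  tab_id: string;
  title: string;
  url: string;
  active: boolean;
}

/** Hypothetical helper: buffers state changes between two browserState calls. */
class StateReporter {
  private pending: StateChange[] = [];
  private lastTabs: TabReport[] = [];

  /** Call this from your browser event handlers. */
  record(change: StateChange): void {
    this.pending.push(change);
  }

  /** Builds one report and empties the buffer, so each change is reported once. */
  report(readTabs: () => TabReport[]): { tabs: TabReport[]; state_changes: StateChange[] } {
    try {
      this.lastTabs = readTabs();
    } catch {
      // An exception from browserState stops the run, so fall back to the previous tab list.
    }
    return { tabs: this.lastTabs, state_changes: this.pending.splice(0) };
  }
}
```

The fallback trades accuracy for uptime: after a failed read, `confirm` is shown an older URL. If that matters for the members you gate, refuse them until a read succeeds.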

Override the members your backend supports. A member you don't override is sent to the API as `enabled: false`. So is one written as an arrow-function field, which compiles but is not detected: write members as methods. From inside a member, call another member's method directly: calling `run` or `toolResult` there would wait on the call already in progress and never return.

`input` is what the model sent, typed as `BetaBrowser<Member>Input`, and that type's doc comment is the member's contract. For a `file_upload` call, both `confirm` and your member get the `paths` and `document_ids` your file policy returned, not the model's.

Import the names in this guide from `@anthropic-ai/sdk/helpers/beta/toolsets`, and the generated types from `@anthropic-ai/sdk/resources/beta`.
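
A method lives on the class prototype, while an arrow-function field is set on each instance, after `super()` returns. This sketch shows why that difference can hide an override. `Base`, `Driver` and `overridesOnPrototype` are hypothetical, not the SDK's code.

```ts
// Hypothetical stand-in for the abstract base class.
class Base {
  navigate(): string {
    return 'not served';
  }
  screenshot(): string {
    return 'not served';
  }
}

class Driver extends Base {
  // A method: stored on Driver.prototype.
  override navigate(): string {
    return 'method';
  }
  // An arrow-function field: stored on each instance, so Driver.prototype never has it.
  override screenshot = (): string => 'field';
}

/** This sketch's check: a member counts as overridden when the subclass prototype replaces it. */
function overridesOnPrototype(cls: { prototype: Base }, member: keyof Base): boolean {
  return cls.prototype[member] !== Base.prototype[member];
}

console.log(overridesOnPrototype(Driver, 'navigate')); // true
console.log(overridesOnPrototype(Driver, 'screenshot')); // false
console.log(new Driver().screenshot()); // field (it works when called, but the check misses it)
```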

Members: `navigate`, `list_tabs`, `new_tab`, `switch_tab`, `close_tab`, `read_page`, `get_page_text`, `read_console`, `read_network`, `find`, `form_input`, `file_upload`, `scroll_to`, `screenshot`, `zoom`, `left_click`, `right_click`, `middle_click`, `double_click`, `triple_click`, `hover`, `left_click_drag`, `left_mouse_down`, `left_mouse_up`, `mouse_move`, `scroll`, `type` (the method is `type_`), `key`, `hold_key`, `wait`, `javascript_exec`.

- **State.** `browserState(ctx)`, the driver's report of the browser, is a required constructor option, not a method you override. The SDK calls it after every call, failed and refused ones included. Return every open tab and drain your state changes: tabs opened and downloads (the generated `BetaBrowserStateChange` types), and a `{ type: 'dialog_dismissed', kind, message }` for every native dialog you dismiss, since no member answers a dialog. Catch failures inside it: an exception from it stops the run.
- **Tabs.** Mark exactly one tab `active`, truthfully, and honor `tab_id` in every member that takes one: `confirm` is shown the tab URL from your last report, not from the browser. After `new_tab`, the new tab must be the only active one, or the call fails.
- **Results.** Each member's signature in the base class gives its return type. A string is text for the model: at most one line from an action such as a click. The SDK sends the text of a reading member such as `get_page_text` uncut, so bound its length. The model does not see what `new_tab`, `switch_tab` and `list_tabs` return: it reads the `browser_state` block.
- **Addresses.** `navigate` receives `input.url` as the model wrote it, or the word `back`, `forward` or `reload`. Read the address the way your `urlPolicy` does: add `https://` when it has no scheme, and refuse every other scheme you don't mean to open, such as `javascript:`, `view-source:`, `data:` and `file:`.
- **Coordinates.** Coordinates are viewport pixels, in the frame of a full-viewport screenshot. Capture the viewport, not the full page, at device scale factor 1, or scale the coordinates yourself. The SDK never resizes an image, and the API rejects one over [the model's image limits](https://platform.claude.com/docs/en/agents-and-tools/tool-use/computer-use-tool#handle-coordinate-scaling-for-higher-resolutions).
- **Input values.** The SDK checks only that `navigate`'s `url` is a string, and that `file_upload`'s `paths` and `document_ids` are lists of strings. Throw `ToolError` for a missing or malformed field, and for a `wait` or `hold_key` `duration` longer than you support. Nested values such as `input.target` are shared with the message history: replace them, never edit them in place. If you merge `input` into another object recursively, skip the keys `__proto__`, `constructor` and `prototype`, which reach you as the model sent them.
- **Errors.** When a member throws `ToolError` or any other exception, the model reads its text, unredacted, and the run continues. Keep paths and URLs out of that text and out of `download_failed.error`: use fixed phrases, never `String(err)`. A `ToolsetUsageError`, which signals a mistake in your code or options, propagates and stops the run.
- **Try it without the API.** Pass a hand-built `BetaToolUseBlock` to `toolResult()`, which runs the policies and `confirm` too: `await browser.toolResult({ type: 'tool_use', id: 'toolu_1', toolset_name: 'browser', name: 'navigate', input: { url: 'example.com' } })`.
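
The **Addresses** rule can be sketched as a small resolver that `navigate` calls first. It assumes you only mean to open `http:` and `https:` pages. `resolveAddress` and `NavTarget` are hypothetical names, and the local `ToolError` stands in for the one the SDK exports.

```ts
class ToolError extends Error {} // stand-in: import the SDK's ToolError in a real driver

type NavTarget =
  | { kind: 'history'; action: 'back' | 'forward' | 'reload' }
  | { kind: 'url'; href: string };

/** Hypothetical helper: turns navigate's raw input.url into something safe to open. */
function resolveAddress(raw: string): NavTarget {
  if (raw === 'back' || raw === 'forward' || raw === 'reload') return { kind: 'history', action: raw };

  // Whitespace or control characters could hide a scheme from the test below.
  if (/[\s\x00-\x1f\x7f]/.test(raw)) throw new ToolError('the address contains whitespace or a control character');

  const withScheme = /^[a-z][a-z0-9+.-]*:/i.test(raw) ? raw : `https://${raw}`;
  let parsed: URL;
  try {
    parsed = new URL(withScheme);
  } catch {
    throw new ToolError('the address could not be parsed'); // a fixed phrase, not String(err)
  }
  // Allow-list the schemes (assumption: http and https only) instead of listing the bad ones.
  if (parsed.protocol !== 'http:' && parsed.protocol !== 'https:') {
    throw new ToolError('only http and https addresses are supported');
  }
  return { kind: 'url', href: parsed.href };
}
```

`resolveAddress('example.com')` resolves to `https://example.com/`, and `resolveAddress('javascript:alert(1)')` throws.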
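
For **Coordinates**, if the screenshot you send is not the same size as the viewport (a device scale factor other than 1, or an image you shrank to fit the limits), map the model's point back before you click. A minimal sketch, assuming an `[x, y]` point; `toViewport` and `Size` are hypothetical names.

```ts
interface Size {
  width: number;
  height: number;
}

/** Hypothetical helper: maps a point in screenshot pixels to viewport pixels, per axis. */
function toViewport(point: [number, number], screenshot: Size, viewport: Size): [number, number] {
  const [x, y] = point;
  return [
    Math.round((x * viewport.width) / screenshot.width),
    Math.round((y * viewport.height) / screenshot.height),
  ];
}

// Example sizes (assumption): a 1280x800 viewport captured at device scale factor 2.
const clickAt = toViewport([1000, 600], { width: 2560, height: 1600 }, { width: 1280, height: 800 });
console.log(clickAt); // x = 500, y = 300
```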
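
The **Input values** rule can be sketched as two helpers: a bound on `duration`, and a recursive merge that copies instead of editing in place and skips the three unsafe keys. `checkDuration` and `mergeInput` are hypothetical names, `max` is in whatever unit the member's doc comment gives, and the local `ToolError` stands in for the SDK's.

```ts
class ToolError extends Error {} // stand-in: import the SDK's ToolError in a real driver

/** Hypothetical helper: accepts a finite, non-negative duration up to max. */
function checkDuration(value: unknown, max: number): number {
  if (typeof value !== 'number' || !Number.isFinite(value) || value < 0) {
    throw new ToolError('duration must be a non-negative number');
  }
  if (value > max) throw new ToolError(`duration must be at most ${max}`);
  return value;
}

type Plain = Record<string, unknown>;
const UNSAFE_KEYS = new Set(['__proto__', 'constructor', 'prototype']);
const isPlain = (v: unknown): v is Plain => typeof v === 'object' && v !== null && !Array.isArray(v);

/** Hypothetical helper: merges input over current and returns new objects and arrays for input's values. */
function mergeInput(current: unknown, input: unknown): unknown {
  if (Array.isArray(input)) return input.map((item) => mergeInput(undefined, item)); // arrays replace
  if (!isPlain(input)) return input;
  const out: Plain = isPlain(current) ? { ...current } : {};
  for (const key of Object.keys(input)) {
    if (UNSAFE_KEYS.has(key)) continue; // JSON.parse keeps __proto__ as an ordinary own key
    out[key] = mergeInput(out[key], input[key]);
  }
  return out;
}
```

Because every nested value from `input` is copied, editing the result cannot change the message history.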

## Options

To change an option, build a new toolset and a new runner. An exception from `urlPolicy`, `filePolicy` or `confirm` refuses the call.

| option        | what it is                                                                              | left unset                                                                   |
| ------------- | --------------------------------------------------------------------------------------- | ---------------------------------------------------------------------------- |
| `configs`     | `{ <member>: { enabled: boolean } }`, which turns a member on or off                    | `file_upload`, `read_console`, `read_network` and `javascript_exec` stay off |
| `urlPolicy`   | `(ctx, url) => void`, your check on the address of each `navigate`                      | `navigate` is not checked                                                    |
| `filePolicy`  | a `BetaFilePolicy`, such as `BetaNodeFilePolicy`                                        | uploads are refused, and download paths stay hidden                          |
| `confirm`     | `(ctx) => boolean`, asked before every call                                             | nothing is asked                                                             |
| `toolConfigs` | other fields of the `tools[]` entry, such as `{ cache_control: { type: 'ephemeral' } }` | none are sent                                                                |

**Approval.** Only `true` from `confirm(ctx)` approves: any other answer refuses the call (throw `ToolError` to word the refusal). Return `true` for the members you don't gate. `javascript_exec` and `file_upload` cannot be enabled without a `confirm`.

`ctx.tabURL` is the target tab's URL in the driver's last report. The page may have moved since, and the approved call runs wherever the tab is by then. `undefined` (on the first call, or for a tab the report does not list) means the page is unknown, not that the tab is empty. If you remember approvals per site, ask again whenever the URL is missing or has no host (`about:blank`, a browser error page).
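
A minimal sketch of remembering approvals per site, assuming a site is an `http:` or `https:` origin and an approval covers one member on that origin. `siteOf`, `SiteApprovals` and the `ask` callback are hypothetical.

```ts
/** Hypothetical helper: the origin of an http(s) URL, or undefined when the page is unknown. */
function siteOf(tabURL: string | undefined): string | undefined {
  if (!tabURL) return undefined;
  try {
    const url = new URL(tabURL);
    // about:blank and browser-internal pages are not http(s), so they never become a key.
    return url.protocol === 'http:' || url.protocol === 'https:' ? url.origin : undefined;
  } catch {
    return undefined;
  }
}

class SiteApprovals {
  private approved = new Set<string>();

  /** Asks once per member and site, and every time when the site is unknown. */
  async check(member: string, tabURL: string | undefined, ask: () => Promise<boolean>): Promise<boolean> {
    const site = siteOf(tabURL);
    const key = site === undefined ? undefined : `${member} ${site}`;
    if (key !== undefined && this.approved.has(key)) return true;
    const ok = (await ask()) === true;
    if (ok && key !== undefined) this.approved.add(key); // refusals are not remembered
    return ok;
  }
}
```

A remembered approval covers any later input, so it does not suit `javascript_exec` or `file_upload`.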

Show the approver the member, the page and the input, with every invisible character escaped (in `tabURL` too): the model may be relaying page content, and what the approver reads must be what runs.

```ts
import type { BetaConfirmContext } from '@anthropic-ai/sdk/helpers/beta/toolsets';

export async function confirm(ctx: BetaConfirmContext): Promise<boolean> {
  if (!['javascript_exec', 'file_upload'].includes(ctx.member)) return true;
  // JSON.stringify leaves non-ASCII characters as they are, so escape everything outside printable ASCII
  const escape = (ch: string) => `\\u{${ch.codePointAt(0)!.toString(16)}}`;
  const shown = (value: unknown) => JSON.stringify(value, null, 2).replace(/[^\n -~]/gu, escape);
  const page = ctx.tabURL ? shown(ctx.tabURL) : 'an unknown page';
  // askUser is your own function for asking a person
  return askUser(`Allow ${ctx.member} on ${page}?\n${shown(ctx.input)}`);
}
```

**Hooks.** Override `execute(ctx, name, input)` and call `super.execute(...)` to run code around every call, or skip `super` to forward every call to a remote browser. `execute` runs after the policies and `confirm`, so nothing checks an input you change there. Overriding it marks every member as served, so the model is offered every member that is on by default: use `configs` to turn off the ones you don't serve.
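
One way to build that `configs` value is to start from the member list in this guide and turn off everything you don't serve. `ALL_MEMBERS` and `configsFor` are hypothetical names, and the list is copied by hand, so check it against the toolset version you use.

```ts
// Copied from this guide's member list (assumption: it matches your toolset version).
const ALL_MEMBERS = [
  'navigate', 'list_tabs', 'new_tab', 'switch_tab', 'close_tab', 'read_page', 'get_page_text',
  'read_console', 'read_network', 'find', 'form_input', 'file_upload', 'scroll_to', 'screenshot',
  'zoom', 'left_click', 'right_click', 'middle_click', 'double_click', 'triple_click', 'hover',
  'left_click_drag', 'left_mouse_down', 'left_mouse_up', 'mouse_move', 'scroll', 'type', 'key',
  'hold_key', 'wait', 'javascript_exec',
];

/** Hypothetical helper: disables every unserved member and leaves served ones at their default. */
function configsFor(served: string[]): Record<string, { enabled: boolean }> {
  const configs: Record<string, { enabled: boolean }> = {};
  for (const member of ALL_MEMBERS) {
    if (served.indexOf(member) === -1) configs[member] = { enabled: false };
  }
  return configs;
}

const configs = configsFor(['navigate', 'screenshot', 'left_click']);
```

The helper never turns a member on, so an off-by-default member such as `read_console` still needs its own `{ enabled: true }`.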

## Running a browser toolset safely

The pages the model visits steer its actions: a page can try to point the browser at internal services, pull files off the host or trigger consequential actions. Do all of this before you run a driver against anything but a throwaway profile.

1. **Pass a `urlPolicy`.** Left unset, `navigate` is not checked. See [URL policy](#url-policy).
2. **Intercept requests in the driver.** The policy sees only the address the model asks for: not a redirect, a subresource or a navigation a page starts. The toolset does not expose the policy, so keep it (`this.policy = options.urlPolicy`) and call it from your request handler as `await this.policy?.({}, url)`. An async policy refuses nothing unless you await it. Abort the request on any exception, and report a page-started navigation you refuse as a `{ type: 'navigation_refused' }` state change.
3. **Put egress rules on the browser's container.** Allow only the hosts the task needs. This is the backstop: interception does not see every request. An open DevTools port is unauthenticated full control of the browser and bypasses the policies and `confirm`, so let only the model loop's host reach it.
4. **Pass a `filePolicy`, or leave `file_upload` off.** `file_upload` lets the page the model is browsing read files from the browser host. See [File policy](#file-policy).
5. **Gate consequential members with `confirm`.** It sees the member, its input and the tab's URL, not what a click does. Ask a person for `javascript_exec` and `file_upload` everywhere, and for clicks, `type`, `key` and `form_input` on sites where purchases, messages or accepting terms can happen.
6. **Isolate the browser.** Run it in one container or VM per session, with a fresh profile, no credentials, no mounts beyond the upload roots and the download directory, and no filesystem shared with other tools the model can call. Keep the model loop, the toolset and the API key outside it.
7. **Treat everything a page returns as untrusted.** That includes titles, URLs, file names and downloaded files: never execute them, store them as trusted or forward them unchecked. URLs reach the model and `confirm` unredacted, including any credentials and `data:` bodies.
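
Step 2 can be sketched as a request handler that awaits the policy and fails closed. `InterceptedRequest` is a hypothetical wrapper around whatever your backend's interception API provides, and `UrlPolicy` is a simplified stand-in for `BetaURLPolicy`.

```ts
// Simplified stand-in (assumption) for BetaURLPolicy.
type UrlPolicy = (ctx: object, url: string) => void | Promise<void>;

// Hypothetical wrapper around one paused request in your backend.
interface InterceptedRequest {
  url: string;
  pageStartedNavigation: boolean;
  proceed(): Promise<void>;
  abort(): Promise<void>;
}

async function handleRequest(
  policy: UrlPolicy | undefined,
  request: InterceptedRequest,
  stateChanges: Array<{ type: string }>,
): Promise<void> {
  try {
    await policy?.({}, request.url); // without await, an async refusal would be missed
  } catch {
    // Any exception refuses, not only ToolError.
    if (request.pageStartedNavigation) stateChanges.push({ type: 'navigation_refused' });
    await request.abort();
    return;
  }
  await request.proceed(); // outside the try, so a failure here is not reported as a refusal
}
```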
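
Step 5 can be sketched as a predicate that `confirm` checks before it asks a person. `needsPerson` and `sensitiveHosts` are hypothetical. Gating the drag, raw mouse-button and `hold_key` members, and asking on an unknown page, are cautious choices made here, not SDK behavior.

```ts
const ALWAYS_ASK = new Set(['javascript_exec', 'file_upload']);
const ASK_ON_SENSITIVE_SITES = new Set([
  'left_click', 'right_click', 'middle_click', 'double_click', 'triple_click',
  'type', 'key', 'form_input',
  // Assumption: these can act like a click or a key press, so they are gated too.
  'left_click_drag', 'left_mouse_down', 'left_mouse_up', 'hold_key',
]);

/** Hypothetical helper: true when confirm should ask a person before this call. */
function needsPerson(member: string, tabURL: string | undefined, sensitiveHosts: string[]): boolean {
  if (ALWAYS_ASK.has(member)) return true;
  if (!ASK_ON_SENSITIVE_SITES.has(member)) return false;
  let host = '';
  try {
    host = tabURL ? new URL(tabURL).hostname.replace(/\.$/, '') : '';
  } catch {
    // An unparsable URL leaves host empty, which counts as an unknown page.
  }
  if (host === '') return true;
  return sensitiveHosts.some((h) => host === h || host.endsWith('.' + h));
}
```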

**Hosted browsers.** Egress rules and isolation (3, 6) are the provider's, so a request your interception misses can reach whatever the provider's network can. A hosted browser cannot mount your upload roots: refuse path uploads and use `document_ids`, or check paths where the browser runs.
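
A minimal sketch of refusing path uploads at the top of a hosted driver's `file_upload`, assuming both fields are optional lists of strings. `documentIdsOnly` is a hypothetical name, and the local `ToolError` stands in for the SDK's.

```ts
class ToolError extends Error {} // stand-in: import the SDK's ToolError in a real driver

/** Hypothetical helper: returns the document IDs to attach and refuses any path upload. */
function documentIdsOnly(input: { paths?: string[]; document_ids?: string[] }): string[] {
  if (input.paths !== undefined && input.paths.length > 0) {
    throw new ToolError('path uploads are not supported: use document_ids'); // no path in the message
  }
  if (input.document_ids === undefined || input.document_ids.length === 0) {
    throw new ToolError('document_ids must list at least one document');
  }
  return input.document_ids.slice(); // a copy, so later edits do not touch input
}
```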

### URL policy

`urlPolicy(ctx, url)` returns nothing to allow and throws `ToolError` to refuse. `url` is the string exactly as the model wrote it: not trimmed, not normalized, no scheme added. `back`, `forward` and `reload` are not put to the policy.

```ts
import { ToolError, type BetaURLPolicy } from '@anthropic-ai/sdk/helpers/beta/toolsets';

/** An example, not a production policy: http(s) pages on the allowed hosts or their subdomains. */
export function examplePolicy(allowedHosts: string[]): BetaURLPolicy {
  const hosts = allowedHosts.map((entry) => entry.trim().toLowerCase().replace(/\.$/, '')).filter(Boolean);
  return (_ctx, url) => {
    // A browser, or a trim() in your driver, drops these before it reads the scheme, so a leading space
    // would hide a scheme such as file: from the test below.
    if (/[\s\x00-\x1f\x7f]/.test(url)) {
      throw new ToolError('blocked: the address contains whitespace or a control character');
    }
    // Judge what the browser will open: no scheme means https://, and URL reads a backslash as a slash.
    const withScheme = /^[a-z][a-z0-9+.-]*:/i.test(url) ? url : `https://${url}`;
    const { protocol, hostname: host } = new URL(withScheme); // a parse error throws, which also refuses
    const onAllowedHost = hosts.some((h) => host === h || host.endsWith('.' + h));
    if (!['http:', 'https:'].includes(protocol) || !onAllowedHost) {
      throw new ToolError(`blocked: ${url} is not on an allowed host`);
    }
  };
}
```

A production policy needs more: parse the address the way a browser reads it, and account for the many spellings of one host or IP address. This example reads the `localhost:` in a bare `localhost:3000` as a scheme and refuses the address.
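
The sketch below shows some of those spellings and what the standard `URL` parser makes of them, which is why a policy should compare the parsed hostname and never the raw string. `canonicalHost` and `isIpLiteral` are hypothetical helpers, and `evil.test` is a placeholder host.

```ts
/** Hypothetical helper: the parsed hostname, without the trailing dot URL keeps. */
function canonicalHost(address: string): string {
  return new URL(address).hostname.replace(/\.$/, '');
}

/** Hypothetical helper: URL serializes IPv4 as dotted decimal and IPv6 in brackets. */
function isIpLiteral(host: string): boolean {
  return host.startsWith('[') || /^\d+\.\d+\.\d+\.\d+$/.test(host);
}

console.log(canonicalHost('http://2130706433/')); // 127.0.0.1
console.log(canonicalHost('http://0x7f.1/')); // 127.0.0.1
console.log(canonicalHost('http://[::ffff:127.0.0.1]/')); // [::ffff:7f00:1]
console.log(canonicalHost('https://EXAMPLE.com./')); // example.com
console.log(canonicalHost('https://example.com@evil.test/')); // evil.test
console.log(canonicalHost('https://evil.test\\@example.com/')); // evil.test
```

Refusing every IP literal closes the numeric spellings. It does not stop a name that resolves to an internal address, which is a job for the egress rules.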

### File policy

`BetaNodeFilePolicy` is the `filePolicy` the SDK ships. It judges paths on the machine that runs the SDK, so mount the upload roots at the same path in the browser's container. To write your own, implement `BetaFilePolicy` and build on `betaCheckUploadPath(path, roots)`, exported beside `BetaNodeFilePolicy`.

```ts
import { BetaNodeFilePolicy } from '@anthropic-ai/sdk/helpers/beta/toolsets/node';

const browser = new MyBrowser(backend, {
  configs: { file_upload: { enabled: true } }, // MyBrowser must also implement file_upload
  confirm, // required: file_upload cannot be enabled without it
  filePolicy: new BetaNodeFilePolicy({
    uploadRoots: ['/task/uploads'],
    uploadDocumentIds: ['file_011CNha8iCJcU1wXNR6q4V8w'], // Files API documents the model may attach
    downloadDir: '/task/downloads',
  }),
});
```

- Create the upload roots first: a missing root grants nothing. A symlink in a root must be relative and stay inside that root. Let nothing the model can reach write to the roots, because the check runs once, before the driver opens the file.
- Point the driver at one dedicated download directory, outside every upload root and out of reach of the model's other tools. `downloadDir` does not move downloads: it bounds the paths the model may see, and only with `exposeDownloadPaths: true`. `BetaNodeFilePolicy` compares it with the upload roots as written, ignoring letter case, so pass real paths, not symlinks.
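
Both points can be sketched as a startup step that creates the directories, resolves them to real paths and refuses an overlap before the policy is built. `prepareDirectories` is a hypothetical helper, and refusing a root inside the download directory as well is a cautious choice made here.

```ts
import * as fs from 'node:fs';
import * as path from 'node:path';

/** True when child is parent or lies below it, ignoring letter case. */
function isInside(parent: string, child: string): boolean {
  const rel = path.relative(parent.toLowerCase(), child.toLowerCase());
  return rel === '' || (rel !== '..' && !rel.startsWith('..' + path.sep) && !path.isAbsolute(rel));
}

/** Hypothetical helper: returns real paths to pass as uploadRoots and downloadDir. */
function prepareDirectories(roots: string[], downloads: string): { uploadRoots: string[]; downloadDir: string } {
  const real = (dir: string): string => {
    fs.mkdirSync(dir, { recursive: true }); // a missing root grants nothing, so create it first
    return fs.realpathSync(dir); // resolves symlinks
  };
  const uploadRoots = roots.map(real);
  const downloadDir = real(downloads);
  for (const root of uploadRoots) {
    if (isInside(root, downloadDir) || isInside(downloadDir, root)) {
      throw new Error('the download directory overlaps an upload root');
    }
  }
  return { uploadRoots, downloadDir };
}
```

Mount the returned upload roots at the same paths in the browser's container.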
