# Computer toolset

`computer_toolset_20260801` is one `tools[]` entry that gives the model a family of desktop tools (`screenshot`, `left_click`, `type`, …), which the SDK's identifiers call _members_. The SDK ships no desktop driver: you subclass `BetaAbstractComputerToolset20260801` and implement the tools your backend supports.

## Quick start

```ts
import Anthropic from '@anthropic-ai/sdk';
import { MyDesktop, confirm } from './my-desktop'; // both shown below

// `backend` is your own connection to the desktop (see "Implement a driver")
const desktop = new MyDesktop(backend, { confirm });
try {
  const runner = new Anthropic().beta.messages.toolRunner({
    model: 'claude-sonnet-5-6',
    max_tokens: 1024,
    tools: [desktop],
    messages: [{ role: 'user', content: 'Open the calculator and compute 17 * 23.' }],
  });
  for await (const message of runner) console.log(message);
} finally {
  await desktop.close();
}
```

- Closing the desktop is your job: the runner ([helpers.md](helpers.md#tool-helpers)) never calls `close()`.
- The runner runs a turn's computer actions in order and stops at the first one that fails or is refused. Other tools in the turn still run.

Without the runner, pass `desktop.toJSON()` in the `tools` of `client.beta.messages.create()` and answer each computer `tool_use` in the reply (`message` below) with `desktop.toolResult(toolUse)`. A refusal or failure comes back as an `is_error` result, and your loop must not run the turn's later computer actions:

```ts
const content = 'Not executed: an earlier computer action in this turn failed.';
const results: Anthropic.Beta.BetaToolResultBlockParam[] = [];
for (const use of message.content) {
  if (use.type !== 'tool_use' || use.toolset_name !== desktop.toolsetName) continue;
  const { id: tool_use_id, toolset_name } = use; // a skipped tool_use still needs a result
  // a skipped result is also `is_error`, so one failure skips every later computer action
  if (!results[results.length - 1]?.is_error) results.push(await desktop.toolResult(use));
  else results.push({ type: 'tool_result', tool_use_id, toolset_name, is_error: true, content });
}
```
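
That loop answers only the computer calls, and every other `tool_use` in the turn still needs its own result. A minimal sketch of a check to run before you send the results back, assuming pared-down block shapes; `unanswered`, `ContentBlock` and `ResultBlock` are hypothetical names, not SDK exports:

```ts
// Hypothetical, pared-down shapes: only the fields this check reads.
type ContentBlock = { type: string; id?: string };
type ResultBlock = { tool_use_id: string };

/** Returns the ids of the `tool_use` blocks that have no matching result yet. */
function unanswered(content: ContentBlock[], results: ResultBlock[]): string[] {
  const answered = new Set(results.map((result) => result.tool_use_id));
  const missing: string[] = [];
  for (const block of content) {
    if (block.type !== 'tool_use' || block.id === undefined) continue;
    if (!answered.has(block.id)) missing.push(block.id);
  }
  return missing;
}
```

If `unanswered(message.content, results)` is not empty, run or refuse those calls before the next request.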

## Implement a driver

```ts
import {
  BetaAbstractComputerToolset20260801,
  type BetaComputerToolsetOptions,
  type BetaToolsetCallContext,
} from '@anthropic-ai/sdk/helpers/beta/toolsets';
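import type { BetaComputerLeftClickInput, BetaComputerTypeInput } from '@anthropic-ai/sdk/resources/beta';

// not part of the SDK: an assumed shape covering only the calls this driver makes
export interface Backend {
  pngBase64(): Promise<string>;
  click(coordinate: BetaComputerLeftClickInput['coordinate'], text: BetaComputerLeftClickInput['text']): Promise<void>;
  type(text: BetaComputerTypeInput['text']): Promise<void>;
  close(): Promise<void>;
}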

export class MyDesktop extends BetaAbstractComputerToolset20260801 {
  protected backend: Backend; // whatever reaches your desktop: a VNC client, a remote-desktop API, xdotool

  constructor(backend: Backend, options: BetaComputerToolsetOptions) {
    super(options);
    this.backend = backend;
  }

  protected override async screenshot() {
    return { data: await this.backend.pngBase64() };
  }

  protected override async left_click(ctx: BetaToolsetCallContext, input: BetaComputerLeftClickInput) {
    await this.backend.click(input.coordinate, input.text); // see Coordinates
  }

  protected override async type_(ctx: BetaToolsetCallContext, input: BetaComputerTypeInput) {
    await this.backend.type(input.text);
  }

  override async close() {
    await super.close(); // first: it waits for calls in flight
    await this.backend.close();
  }
}
```

Override the tools your backend supports: `key`, `hold_key`, `type` (the method is `type_`), `cursor_position`, `mouse_move`, `left_mouse_down`, `left_mouse_up`, `left_click`, `left_click_drag`, `right_click`, `middle_click`, `double_click`, `triple_click`, `scroll`, `wait`, `screenshot`, `zoom`. `input` is what the model sent, typed as `BetaComputer<Tool>Input` from `@anthropic-ai/sdk/resources/beta`. That type's doc comment is the tool's contract.

A tool you don't override is sent to the API as `enabled: false`. So is a tool written as an arrow-function field, which compiles but is not detected: write tools as methods. To reuse one tool from inside another, call its method directly: calling `run` or `toolResult` there would wait on the call already in progress.
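
An arrow-function field goes unnoticed because the SDK finds tools on the prototype: methods live on the prototype, while a subclass's fields are assigned to the instance. A minimal sketch; `Base` and `Driver` are hypothetical stand-ins:

```ts
// Hypothetical stand-in for the SDK's base class.
class Base {
  get served(): string[] {
    // Tools are found on the prototype, where fields don't live.
    return ['screenshot', 'zoom'].filter((tool) => tool in Object.getPrototypeOf(this));
  }
}

class Driver extends Base {
  // a method: on the prototype, so it is found
  async screenshot() {
    return 'png';
  }

  // a field: assigned to the instance, not on the prototype
  zoom = async () => 'png';
}

console.log(new Driver().served.join(', ')); // prints "screenshot"
```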

- **Results.** `screenshot` and `zoom` return a `BetaScreenshotResult`, and `cursor_position` returns a `BetaComputerCursorPositionResult`. Every other tool returns either nothing or one line of text for the model. The SDK never resizes an image, and the API rejects one over [the model's image limits](https://platform.claude.com/docs/en/agents-and-tools/tool-use/computer-use-tool#handle-coordinate-scaling-for-higher-resolutions). Capture a `zoom` region at display resolution instead of cropping the scaled screenshot.
- **Coordinates.** Every coordinate the model sends is in pixels of the full screenshot, not of the display or a `zoom` image. Your driver must scale each one to display pixels, report `cursor_position` back in screenshot pixels, and keep the capture size fixed for the session. Scale into a new array: the arrays in `input` are shared with the message history.
- **Input values.** The SDK does not check `input`. Throw `ToolError` for a missing or malformed field, a coordinate outside the display (don't clamp it), and a `duration`, `repeat` or `scroll_amount` your backend should not honor.
- **Errors.** When a tool throws `ToolError` (from `@anthropic-ai/sdk/helpers/beta/toolsets`) or any other exception, the model reads the error's text, unredacted, and the run continues. Keep error text to fixed phrases: an exception's message can carry screen content, a host name or a session token. The one exception is `ToolsetUsageError`, which signals a mistake in your code or options: it propagates and stops the run.
- **Try it without the API.** Pass a hand-built `BetaToolUseBlock` to `toolResult()`: `await desktop.toolResult({ type: 'tool_use', id: 'toolu_1', toolset_name: 'computer', name: 'left_click', input: { coordinate: [640, 360] } })`.
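
The coordinate, input and error rules above can be sketched as a few helpers. This is one possible approach, assuming a linear scale between screenshot and display. `toDisplay`, `toScreenshot`, `bounded` and `guarded` are hypothetical names, and the local `ToolError` stands in for the SDK's class so the sketch runs alone:

```ts
// Hypothetical stand-in: import the real `ToolError` from the SDK in your driver.
class ToolError extends Error {}

type Size = { width: number; height: number };
type Point = [number, number];

/** Validates a model coordinate and scales it into a new array of display pixels. */
function toDisplay(coordinate: unknown, shot: Size, display: Size): Point {
  if (!Array.isArray(coordinate) || coordinate.length !== 2 || !coordinate.every(Number.isFinite)) {
    throw new ToolError('coordinate must be [x, y]');
  }
  const x = Math.floor((coordinate[0] * display.width) / shot.width);
  const y = Math.floor((coordinate[1] * display.height) / shot.height);
  // refuse instead of clamping, so the click never lands somewhere the model didn't pick
  if (x < 0 || y < 0 || x >= display.width || y >= display.height) {
    throw new ToolError('coordinate is outside the display');
  }
  return [x, y];
}

/** Converts a display position back to screenshot pixels, for `cursor_position`. */
function toScreenshot([x, y]: Point, shot: Size, display: Size): Point {
  // rounding can overshoot the last pixel by one, so cap the reported value
  return [
    Math.min(shot.width - 1, Math.round((x * shot.width) / display.width)),
    Math.min(shot.height - 1, Math.round((y * shot.height) / display.height)),
  ];
}

/** Accepts a finite number from 0 to `max`; `max` is a limit you choose. */
function bounded(field: string, value: unknown, max: number): number {
  if (typeof value !== 'number' || !Number.isFinite(value) || value < 0 || value > max) {
    throw new ToolError(`${field} is out of range`);
  }
  return value;
}

/** Runs a backend call and replaces any failure with a fixed phrase for the model. */
async function guarded<T>(phrase: string, action: () => Promise<T>): Promise<T> {
  try {
    return await action();
  } catch {
    throw new ToolError(phrase); // the original message never reaches the model
  }
}

const shot = { width: 1280, height: 720 }; // example sizes
const display = { width: 2560, height: 1440 };
console.log(toDisplay([640, 360], shot, display).join(', ')); // prints "1280, 720"
```

Wrap only backend calls in `guarded`, since it hides every error it catches, including ones you want to propagate.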

## Options

- `configs: { zoom: { enabled: false } }` turns a tool off.
- `toolConfigs: { cache_control: { type: 'ephemeral' } }` sets `cache_control` on the `tools[]` entry.
- `confirm` is called before each tool call runs, and only `true` approves it: any other answer refuses the call, and so does an exception (throw `ToolError` to word the refusal). Without `confirm`, every call runs unasked, clicks included. The constructor requires `confirm` while `type`, `key` or `hold_key` is enabled. Turning those three off doesn't stop key presses, because the `text` of a click, scroll or drag still reaches your driver. Show the approver the tool and its input, with every invisible character escaped: the model may be relaying screen content, and what the approver reads must be what runs.

```ts
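import type { BetaComputerConfirmContext } from '@anthropic-ai/sdk/helpers/beta/toolsets';
import { askUser } from './ask-user'; // hypothetical: your own prompt, resolving to true on approval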

export async function confirm(ctx: BetaComputerConfirmContext): Promise<boolean> {
  // the `text` of a click, scroll or drag can press any key
  const pressesKeys = 'text' in ctx.input && !!ctx.input.text;
  if (!['type', 'key', 'hold_key'].includes(ctx.member) && !pressesKeys) return true;
  // JSON.stringify leaves non-ASCII characters as they are: escape them all
  const escape = (ch: string) => `\\u{${ch.codePointAt(0)!.toString(16)}}`;
  return askUser(`Allow ${ctx.member}?\n${JSON.stringify(ctx.input, null, 2).replace(/[^\n -~]/gu, escape)}`);
}
```
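
To see why the escaping matters, consider an input that hides a right-to-left override (U+202E). A minimal sketch that applies the same replacement as `confirm` above; `escapeChar`, `forApprover` and the file name are made up for illustration:

```ts
// Hypothetical helpers: the same escaping as `confirm`, pulled out for a quick check.
const escapeChar = (ch: string) => `\\u{${ch.codePointAt(0)!.toString(16)}}`;
const forApprover = (value: unknown) => JSON.stringify(value, null, 2).replace(/[^\n -~]/gu, escapeChar);

// unescaped, a bidi-aware display can show this text as "reportexe.txt"
console.log(forApprover({ text: 'report\u202Etxt.exe' }));
// {
//   "text": "report\u{202e}txt.exe"
// }
```

The `u` flag makes the pattern match whole code points, so a character outside the Basic Multilingual Plane becomes one escape instead of two.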

**Hooks.** Override `execute(ctx, name, input)` and call `super.execute(...)` to run code around every call, or skip `super` to forward every call to a remote desktop. `execute` runs after `confirm`, so nothing checks an input you change there. Overriding `execute` marks every tool as served, so the model is offered all of them: use `configs` to turn off the ones you don't serve.
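
One way to build that `configs` value is to list what you serve and disable the rest. A minimal sketch, assuming `configs` is keyed by tool name (`type`, not `type_`); `ALL_TOOLS` and `onlyServe` are hypothetical names:

```ts
// The tools listed under "Implement a driver".
const ALL_TOOLS = [
  'key', 'hold_key', 'type', 'cursor_position', 'mouse_move', 'left_mouse_down',
  'left_mouse_up', 'left_click', 'left_click_drag', 'right_click', 'middle_click',
  'double_click', 'triple_click', 'scroll', 'wait', 'screenshot', 'zoom',
] as const;
type Tool = (typeof ALL_TOOLS)[number];
type Configs = Partial<Record<Tool, { enabled: false }>>;

/** Hypothetical helper: disables every tool that is not in `served`. */
function onlyServe(served: readonly Tool[]): Configs {
  const configs: Configs = {};
  for (const tool of ALL_TOOLS) {
    // Assumption: the key is the tool name, as in `configs: { zoom: { enabled: false } }`.
    if (!served.includes(tool)) configs[tool] = { enabled: false };
  }
  return configs;
}
```

Pass the result as an option, for example `{ configs: onlyServe(['screenshot', 'left_click']), confirm }`.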

## Running a computer toolset safely

What is on the screen steers the model: a page, a document or a message can try to make it type into the wrong window or trigger consequential actions. Before you run a driver against anything but a throwaway machine:

1. **Isolate the desktop.** Run it in one container or VM per session, with no credentials or host mounts and egress only to the hosts the task needs. Keep the model loop, the toolset and the API key outside it.
2. **Gate consequential actions with `confirm`.** It sees the tool and its input, not what a click does on the screen. If the desktop has applications that can send, pay or delete, have a person approve clicks too. With a terminal, a run dialog or a launcher focused, whatever is typed runs as a command. The `text` of a click, scroll or drag can press any key, so ask about those calls too.
3. **Treat the screen as untrusted.** Check screen contents, window titles and clipboard text before you execute them, store them as trusted or forward them.
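
For a desktop that can send, pay or delete, step 2 can be sketched as an allowlist: a few tools run unasked and a person approves everything else. This is one possible policy, assuming the four tools in `READ_ONLY` change nothing on your desktop; `makeConfirm`, `ConfirmContext` and `askUser` are hypothetical names:

```ts
// Hypothetical, pared-down stand-in for `BetaComputerConfirmContext`.
type ConfirmContext = { member: string; input: unknown };

// Assumption: these tools only observe or pause.
const READ_ONLY = new Set(['screenshot', 'zoom', 'cursor_position', 'wait']);

/** Builds a `confirm` that asks a person about every tool outside `READ_ONLY`. */
function makeConfirm(askUser: (prompt: string) => Promise<boolean>) {
  return async (ctx: ConfirmContext): Promise<boolean> => {
    if (READ_ONLY.has(ctx.member)) return true;
    // escape everything outside printable ASCII, keeping the JSON's line breaks
    const shown = JSON.stringify(ctx.input, null, 2).replace(
      /[^\n -~]/gu,
      (ch) => `\\u{${ch.codePointAt(0)!.toString(16)}}`,
    );
    return askUser(`Allow ${ctx.member}?\n${shown}`);
  };
}
```

An allowlist fails closed: a tool you forgot to classify prompts the approver instead of running silently.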
