# Message Helpers

## Streaming Responses

```ts
anthropic.messages.stream({ … }, options?): MessageStream
```

`anthropic.messages.stream()` returns a `MessageStream`, which emits events, is async iterable, and exposes
helper methods that accumulate stream events into a convenient shape, making it easier to reason about the
conversation.

Alternatively, you can use `anthropic.messages.create({ stream: true, … })`, which returns an async
iterable of the raw stream events and uses less memory (most notably, it does not accumulate a message
object for you).
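Because nothing is accumulated for you on that path, you keep only what you need. A minimal sketch that keeps just
the text, where `collectText` is a hypothetical helper and `RawEvent` is an assumed, trimmed-down stand-in for the
SDK's `MessageStreamEvent` type:

```ts
// Assumption: a reduced stand-in for the SDK's event type, with only the fields read here.
type RawEvent = { type: string; delta?: { type?: string; text?: string } };

// Hypothetical helper: concatenates text deltas and ignores every other event.
async function collectText(events: AsyncIterable<RawEvent>): Promise<string> {
  let text = '';
  for await (const event of events) {
    if (event.type === 'content_block_delta' && event.delta?.type === 'text_delta') {
      text += event.delta.text ?? '';
    }
  }
  return text;
}
```

In real code you would use the SDK's own event type and pass in the awaited result of `create({ stream: true, … })`.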

If you need to cancel a stream, you can `break` from a `for await` loop or call `stream.abort()`.

If the stream fails, a `for await` loop yields the events that arrived before the failure and then throws the
error.
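Both behaviors can be handled in one loop. In this sketch, `readUpTo` and its `maxEvents` limit are hypothetical, and
the stream is treated as a plain async iterable:

```ts
type ReadResult<T> = { events: T[]; error?: unknown };

// Hypothetical helper: reads at most `maxEvents` events and keeps them even if the stream fails.
async function readUpTo<T>(stream: AsyncIterable<T>, maxEvents: number): Promise<ReadResult<T>> {
  const events: T[] = [];
  try {
    for await (const event of stream) {
      events.push(event);
      // Leaving the loop early closes the iterator, which cancels the stream.
      if (events.length >= maxEvents) break;
    }
  } catch (error) {
    // The events that arrived before the failure are already in `events`.
    return { events, error };
  }
  return { events };
}
```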

See an example of streaming helpers in action in [`examples/streaming.ts`](examples/streaming.ts).

## MessageStream API

### Events

#### `.on('connect', () => …)`

The first event, fired when the connection to the Anthropic API is established.

#### `.on('streamEvent', (event: MessageStreamEvent, snapshot: Message) => …)`

The event fired when a stream event is received from the API. It only fires while streaming. The `snapshot` is
the accumulated `Message`, built up progressively as events arrive.

An event of a type this SDK version doesn't know is passed through as received, with the snapshot unchanged.
It isn't fired for anything that arrives before `message_start`, because there is no snapshot yet. `for await` and
`.toReadableStream()` do yield those events.

#### `.on('text', (textDelta: string, textSnapshot: string) => …)`

The event fired when a text delta is sent by the API. The second parameter, `textSnapshot`, is the text
accumulated so far in the current content block.
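The delta suits incremental output, while the snapshot suits checks on the text so far. A minimal sketch, where
`printUpTo` is a hypothetical helper and `TextStream` is an assumed stand-in for the two `MessageStream` members it uses:

```ts
// Assumption: only the parts of `MessageStream` that this sketch needs.
interface TextStream {
  on(event: 'text', listener: (textDelta: string, textSnapshot: string) => void): unknown;
  abort(): void;
}

// Hypothetical helper: writes each delta and aborts once the snapshot reaches `maxChars`.
function printUpTo(stream: TextStream, maxChars: number, write: (chunk: string) => void): void {
  stream.on('text', (textDelta, textSnapshot) => {
    write(textDelta);
    if (textSnapshot.length >= maxChars) stream.abort();
  });
}
```

An aborted stream does not finish normally, so also listen for `abort` or catch the rejection from any promise you await on it.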

#### `.on('inputJson', (partialJson: string, jsonSnapshot: unknown) => …)`

The event fired when a JSON delta is sent by the API. The second parameter, `jsonSnapshot`, is the input
parsed so far from the accumulated deltas.

#### `.on('message', (message: Message) => …)`

The event fired when the API finishes streaming a message. Corresponds to the `message_stop` SSE event.

#### `.on('contentBlock', (content: ContentBlock) => …)`

The event fired when the API finishes streaming a content block. Corresponds to the
`content_block_stop` SSE event.

#### `.on('incompleteContentBlock', (content: BetaIncompleteContentBlock) => …)`

Beta streams only. With `resumption` enabled and the `resumption-2026-10-08` beta, a block that was cut off fires this
event in place of `contentBlock`, and moves from the message's `content` to its `incomplete_content`. `finalText()` leaves
its text out, and rejects if there is no other text. The response that resumes the turn repeats the block. `text`,
`thinking`, `inputJson` and `citation` do not fire for the repeated output, but their snapshots include it.
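Since a cut-off block fires this event in place of `contentBlock`, listening to both tells you whether anything was cut
off. A minimal sketch, where `trackBlocks` is a hypothetical helper and `Block` and `BlockStream` are assumed stand-ins
for the SDK types:

```ts
// Assumption: reduced stand-ins for the SDK's block and beta stream types.
type Block = { type: string };
interface BlockStream {
  on(event: 'contentBlock' | 'incompleteContentBlock', listener: (content: Block) => void): unknown;
}

// Hypothetical helper: sorts blocks by the event that delivered them.
function trackBlocks(stream: BlockStream): { complete: Block[]; incomplete: Block[] } {
  const complete: Block[] = [];
  const incomplete: Block[] = [];
  stream.on('contentBlock', (content) => complete.push(content));
  stream.on('incompleteContentBlock', (content) => incomplete.push(content));
  // Both arrays fill up as the stream runs, so read them after it ends.
  return { complete, incomplete };
}
```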

#### `.on('finalMessage', (message: Message) => …)`

The event fired for the final message. It is currently equivalent to the `message` event, but fires after it.

#### `.on('error', (error: AnthropicError) => …)`

The event fired when an error is encountered while streaming.

#### `.on('abort', (error: APIUserAbortError) => …)`

The event fired when the stream receives a signal to abort.

#### `.on('end', () => …)`

The last event fired in the stream.
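Because `end` comes last, it is a convenient place to report how the stream finished. This sketch assumes `end` also
fires after `error` and `abort`; `waitForOutcome`, `Outcome` and `LifecycleStream` are hypothetical names:

```ts
type Outcome = { kind: 'completed' } | { kind: 'failed'; error: unknown } | { kind: 'aborted' };

// Assumption: only the lifecycle events of `MessageStream`.
interface LifecycleStream {
  on(event: 'error' | 'abort', listener: (error: unknown) => void): unknown;
  on(event: 'end', listener: () => void): unknown;
}

// Hypothetical helper: never rejects, and resolves once `end` fires.
function waitForOutcome(stream: LifecycleStream): Promise<Outcome> {
  return new Promise((resolve) => {
    let outcome: Outcome = { kind: 'completed' };
    stream.on('error', (error) => {
      outcome = { kind: 'failed', error };
    });
    stream.on('abort', () => {
      outcome = { kind: 'aborted' };
    });
    // Assumption: `end` follows `error` and `abort` too.
    stream.on('end', () => resolve(outcome));
  });
}
```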

### Methods

#### `.abort()`

Aborts the runner and the streaming request, equivalent to `.controller.abort()`. Calling `.abort()` on a
`MessageStream` will also abort any in-flight network requests.

#### `await .done()`

A promise which resolves, with no value, when the stream is done.

#### `.currentMessage`

Returns the current state of the message that is being accumulated, or `undefined` if there is no such
message.

#### `await .finalMessage()`

A promise which resolves with the last message received from the API. Rejects if no such message exists.

#### `await .finalText()`

A promise which resolves with the text of the last message received from the API.

### Fields

#### `.messages`

A mutable array of all messages in the conversation.

#### `.controller`

The underlying `AbortController` for the stream.

## Structured Outputs

The SDK provides helpers for parsing structured JSON outputs from Claude using JSON Schema, Zod, or any library implementing [Standard Schema](https://standardschema.dev).

### Usage with Zod

```ts
import { zodOutputFormat } from '@anthropic-ai/sdk/helpers/zod';
import Anthropic from '@anthropic-ai/sdk';
import { z } from 'zod/v4';

const client = new Anthropic();

const NumbersResponse = z.object({
  primes: z.array(z.number()),
});

const message = await client.messages.parse({
  model: 'claude-sonnet-5-6',
  max_tokens: 1024,
  messages: [{ role: 'user', content: 'What are the first 3 prime numbers?' }],
  output_config: {
    format: zodOutputFormat(NumbersResponse),
  },
});

console.log(message.parsed_output?.primes); // [2, 3, 5]
```

### Usage with Standard Schema (Valibot, ArkType, ...)

Standard Schema support is currently available under the beta namespace (`@anthropic-ai/sdk/helpers/beta/standard-schema` with `client.beta.messages.parse()`).

```ts
import { betaStandardSchemaOutputFormat } from '@anthropic-ai/sdk/helpers/beta/standard-schema';
import Anthropic from '@anthropic-ai/sdk';
import * as v from 'valibot';
import { toStandardJsonSchema } from '@valibot/to-json-schema';

const client = new Anthropic();

const NumbersResponse = toStandardJsonSchema(
  v.object({
    primes: v.array(v.number()),
  }),
);

const message = await client.beta.messages.parse({
  model: 'claude-sonnet-5-6',
  max_tokens: 1024,
  messages: [{ role: 'user', content: 'What are the first 3 prime numbers?' }],
  output_config: {
    format: betaStandardSchemaOutputFormat(NumbersResponse),
  },
});

console.log(message.parsed_output?.primes); // [2, 3, 5]
```

The JSON schema sent to the API is derived from the schema's `~standard.jsonSchema` (Standard JSON Schema) interface. For libraries or versions that don't implement it, pass the `jsonSchema` option explicitly.
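To show when that option is needed, here is a minimal hand-written Standard Schema with a synchronous `validate` but no `jsonSchema`, next to the JSON schema you would supply yourself. `PrimesSchema`, `primesJsonSchema` and the `'example'` vendor name are hypothetical:

```ts
type Primes = { primes: number[] };
type ValidationResult = { value: Primes; issues?: undefined } | { issues: { message: string }[] };

// Hypothetical schema: implements `~standard.validate` but not `~standard.jsonSchema`.
const PrimesSchema = {
  '~standard': {
    version: 1 as const,
    vendor: 'example',
    // Only used for type inference; it has no value at runtime.
    types: undefined as { input: unknown; output: Primes } | undefined,
    validate(value: unknown): ValidationResult {
      const primes = (value as { primes?: unknown } | null | undefined)?.primes;
      if (Array.isArray(primes) && primes.every((p) => typeof p === 'number')) {
        return { value: { primes } };
      }
      return { issues: [{ message: 'primes must be an array of numbers' }] };
    },
  },
};

// Hypothetical JSON schema describing the same shape, written by hand.
const primesJsonSchema: Record<string, unknown> = {
  type: 'object',
  properties: { primes: { type: 'array', items: { type: 'number' } } },
  required: ['primes'],
};
```

You would then pass both as `betaStandardSchemaOutputFormat(PrimesSchema, { jsonSchema: primesJsonSchema })`. Keeping the two in sync is up to you.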

### Usage with JSON Schema

```ts
import { jsonSchemaOutputFormat } from '@anthropic-ai/sdk/helpers/json-schema';
import Anthropic from '@anthropic-ai/sdk';

const client = new Anthropic();

const NumbersResponse = {
  type: 'object',
  properties: {
    primes: { type: 'array', items: { type: 'number' } },
  },
  required: ['primes'],
} as const;

const message = await client.messages.parse({
  model: 'claude-sonnet-5-6',
  max_tokens: 1024,
  messages: [{ role: 'user', content: 'What are the first 3 prime numbers?' }],
  output_config: {
    format: jsonSchemaOutputFormat(NumbersResponse),
  },
});

console.log(message.parsed_output?.primes); // [2, 3, 5]
```

### `zodOutputFormat(zodObject)`

Creates a JSON schema output format from a Zod schema. The response will be validated and parsed using Zod.

### `betaStandardSchemaOutputFormat(schema, options?)`

Creates a JSON schema output format from a [Standard Schema](https://standardschema.dev). The response will be validated and parsed using the schema's (synchronous) `~standard.validate`. Options:

- `jsonSchema?: Record<string, unknown>` - The JSON schema to send to the API, instead of deriving it from `~standard.jsonSchema`

### `jsonSchemaOutputFormat(schema, options?)`

Creates a JSON schema output format from a raw JSON schema. Options:

- `transform?: boolean` - Whether to transform the schema for Claude compatibility (default: `true`)

### Examples

See the following example files:

- [`examples/structured-outputs-zod.ts`](examples/structured-outputs-zod.ts)
- [`examples/structured-outputs-standard-schema.ts`](examples/structured-outputs-standard-schema.ts)
- [`examples/structured-outputs-json-schema.ts`](examples/structured-outputs-json-schema.ts)
- [`examples/structured-outputs-streaming.ts`](examples/structured-outputs-streaming.ts)
- [`examples/structured-outputs-raw.ts`](examples/structured-outputs-raw.ts)

## Message Threads

A message thread (beta) keeps the conversation on the server, so each request sends only the new messages instead of the whole history. `client.beta.messages.thread(...)` takes what `create()` takes and sends nothing until the first turn.

```ts
import Anthropic from '@anthropic-ai/sdk';

const client = new Anthropic();

const thread = client.beta.messages.thread({
  model: 'claude-sonnet-5-6',
  max_tokens: 1024,
  system: 'You are a support agent for Acme.',
});

const first = await thread.send({ role: 'user', content: "My order #4821 hasn't arrived." });
const second = await thread.send({ role: 'user', content: "It's been two weeks." });
```

`thread.toolRunner()` runs the [tool loop](#tool-helpers) over this thread.

With `resumption` enabled and the `resumption-2026-10-08` beta, a `send()` with no messages resumes a reply that has a token. If `thread.toolRunner()` stopped there, call it again instead.

The params and `headers` of the call that stopped, credentials included, carry over to that resume unless you pass new ones, `update()` them or change them with a tool runner's `setMessagesParams()`. To go back to the thread's own value, or after editing a value in place, use `update()`, because `setMessagesParams()` doesn't count those as changes. For most params, the API rejects a resume that changes them. New `headers` replace all of the call's headers. The call's `fallback_credit_token` and its other request options, such as `signal`, don't carry over.

Objects you pass aren't copied and edits to them can reach later requests, including automatic resumes, so give each user their own thread and objects.
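One way to follow that advice is to build fresh params for every user instead of sharing one object. In this sketch, `paramsFor`, `threadCache` and the choice of `metadata.user_id` as the per-user field are assumptions for illustration:

```ts
// Assumption: a small subset of the params that `create()` takes.
type ThreadParams = { model: string; max_tokens: number; system: string; metadata: { user_id: string } };

// Hypothetical factory: returns new objects on every call, so nothing is shared between users.
function paramsFor(userId: string): ThreadParams {
  return {
    model: 'claude-sonnet-5-6',
    max_tokens: 1024,
    system: 'You are a support agent for Acme.',
    metadata: { user_id: userId },
  };
}

// Hypothetical cache: creates one thread per user on first use and reuses it afterwards.
function threadCache<T>(createThread: (params: ThreadParams) => T): (userId: string) => T {
  const threads = new Map<string, T>();
  return (userId) => {
    let thread = threads.get(userId);
    if (thread === undefined) {
      thread = createThread(paramsFor(userId));
      threads.set(userId, thread);
    }
    return thread;
  };
}
```

You would create it with `threadCache((params) => client.beta.messages.thread(params))`. The map never evicts entries, so a long-running server would need its own expiry.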

If you use `thread.toolRunner()` or might resume by hand, set credentials and MCP servers on the thread, not per call. A runner that resumes a call sends the tool results without that call's values. Pass per-call values again after any failed call or broken stream, or when you pass a token or disable resumption.

A tool runner that resumes a turn also runs the turn's earlier tool calls, which are not in the message it yields, even after a `break` (unless they were in the `deferredToolCalls` of an earlier runner on the same thread, as they are with `runToolsEagerly`). To choose which calls run, finish the turn with `send()` instead, then answer its calls in `thread.messages` yourself.

If `send()` or `stream()` fails and `thread.messages` is longer than before the call, the thread kept your message. Call `send()` with no messages to try again, because sending the message again would repeat it. Otherwise, make the same call again.
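That rule can be sketched as a single retry. `sendWithOneRetry` is a hypothetical helper, and `ThreadLike` is an assumed stand-in for the two thread members it uses:

```ts
// Assumption: only `messages` and a one-message form of `send()`.
interface ThreadLike<M, R> {
  messages: readonly unknown[];
  send(message?: M): Promise<R>;
}

// Hypothetical helper: retries once without repeating a message the thread kept.
async function sendWithOneRetry<M, R>(thread: ThreadLike<M, R>, message: M): Promise<R> {
  const lengthBefore = thread.messages.length;
  try {
    return await thread.send(message);
  } catch {
    const kept = thread.messages.length > lengthBefore;
    return kept ? thread.send() : thread.send(message);
  }
}
```

The sketch retries on any error. In practice you would likely inspect the error first and only retry transient failures.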

After an automatic resume fails or you leave its stream, trying again starts the call over, so output is billed again and tools can run again. The thread keeps that call's container, and also its `system` and `tools` if the call created the thread. Pass its other params and options again. If the call started that container, then before you try again, use `thread.update()` to set `container` to `null`, or to just `{ skills: [...] }` if it has skills. If you gave the thread a resumption token and the thread didn't keep your message, pass the token again. Otherwise the token stays in `thread.params`, so remove it if you reuse those params with other messages.

See [`examples/message-threads.ts`](examples/message-threads.ts).

## Resuming a turn automatically

`betaAutoResumeMiddleware` finishes turns that stop early, so that one call returns the whole turn. When a response stops at `max_tokens`, the server timeout or `pause_turn`, the middleware resumes the turn, and you get all the output as one response.

```ts
import Anthropic, { betaAutoResumeMiddleware } from '@anthropic-ai/sdk';

const client = new Anthropic({ middleware: [betaAutoResumeMiddleware({ maxResumes: 3 })] });
```

- Pass `maxResumes`, `shouldResume` or both. At a limit, you get the turn as it is.
- `max_tokens` and `timeout` apply to each request, not to the whole turn. `usage` is the total of the turn. If more than one model served the turn, `usage` covers only the last one, and `usage.iterations` covers them all.
- To change the limits for one call, pass another instance in the `middleware` request option. The last one wins.
- If a request that resumes the turn fails, the call throws its error.
- If a turn cannot be resumed, for example because `max_tokens` is too small, a block that was cut off is in `incomplete_content`, not `content`.
- If the answer is still cut off when resuming stops, `parse()` and a stream's `finalMessage()` give a `parsed_output` of `null`, unless a complete text block came before it.
- To turn it off for one call, pass `resumption: { type: 'disabled' }`.
- A [thread](#message-threads) resumes its turns within the same limits. A tool runner stops at a turn that reaches them.
- Add it to `middleware` directly. If you wrap it in another middleware, threads do not resume and tool runners ignore its limits.
- It does not apply to requests that set `thread`, to `countTokens()` or to batches, and they do not get the `resumption-2026-10-08` beta. If they need it, pass it in `betas`.
- It cannot be combined with `betaRefusalFallbackMiddleware`. To handle refusals, use the `fallbacks` request param, where it is available. Fallbacks are not tried once a turn resumes. With auto-resume on, a fallback model starts the text again instead of continuing it, so text before a `fallback` block can be repeated after it. To avoid showing it twice, clear the reply's displayed text since the last tool result when that block arrives, and send the history back unchanged. The `text` event does not include the block, so listen for `contentBlock` too.
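The last point, clearing repeated text when a `fallback` block arrives, might look like the sketch below. `renderWithoutRepeats` and `ReplyStream` are hypothetical, and matching tool results by a block type ending in `tool_result` is an assumption:

```ts
// Assumption: only the two stream events this sketch listens to.
interface ReplyStream {
  on(event: 'text', listener: (textDelta: string) => void): unknown;
  on(event: 'contentBlock', listener: (content: { type: string }) => void): unknown;
}

// Hypothetical helper: `render` receives the full text to display each time it changes.
function renderWithoutRepeats(stream: ReplyStream, render: (text: string) => void): void {
  let kept = ''; // text up to the last tool result
  let pending = ''; // text since the last tool result

  stream.on('text', (textDelta) => {
    pending += textDelta;
    render(kept + pending);
  });

  stream.on('contentBlock', (content) => {
    // Assumption: tool result block types end in `tool_result`.
    if (content.type.endsWith('tool_result')) {
      kept += pending;
      pending = '';
    } else if (content.type === 'fallback') {
      // The fallback model starts this text again, so drop what was shown.
      pending = '';
      render(kept);
    }
  });
}
```

Only the displayed text changes here. The history you send back stays as it was received.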

See [`examples/auto-resume.ts`](examples/auto-resume.ts).

## Tool Helpers

The SDK provides helper functions to create runnable tools that can be automatically invoked by the `.toolRunner()` method. These helpers simplify tool creation with JSON Schema, Zod, or [Standard Schema](https://standardschema.dev) validation.

### Usage

```ts
import Anthropic from '@anthropic-ai/sdk';
import { betaZodTool } from '@anthropic-ai/sdk/helpers/beta/zod';
import { z } from 'zod/v4';

const anthropic = new Anthropic();

const weatherTool = betaZodTool({
  name: 'get_weather',
  inputSchema: z.object({
    location: z.string(),
  }),
  description: 'Get the current weather in a given location',
  run: (input) => {
    return `The weather in ${input.location} is foggy and 60°F`;
  },
});

const finalMessage = await anthropic.beta.messages.toolRunner({
  model: 'claude-sonnet-5-6',
  max_tokens: 1000,
  messages: [{ role: 'user', content: 'What is the weather in San Francisco?' }],
  tools: [weatherTool],
});

console.log(finalMessage.content);
```

#### Advanced usage

When you need to process intermediate messages or control the conversation flow, you can iterate through
`BetaToolRunner`.

```ts
const runner = anthropic.beta.messages.toolRunner({
  model: 'claude-sonnet-5-6',
  max_tokens: 1000,
  messages: [{ role: 'user', content: 'What is the weather in San Francisco?' }],
  tools: [weatherTool],
});

// Process each message as it arrives
for await (const message of runner) {
  console.log(message);
}

// Get the final result
console.log(await runner);
```

See [`examples/tools-helpers-advanced.ts`](examples/tools-helpers-advanced.ts) for a more in-depth
example.

#### Streaming

```ts
const runner = anthropic.beta.messages.toolRunner({
  model: 'claude-sonnet-5-6',
  max_tokens: 1000,
  messages: [{ role: 'user', content: 'What is the weather in San Francisco?' }],
  tools: [calculatorTool],
  stream: true,
});

// When streaming, the runner yields a BetaMessageStream for each message
for await (const messageStream of runner) {
  for await (const event of messageStream) {
    console.log('event:', event);
  }
  console.log('message:', await messageStream.finalMessage());
}

console.log(await runner);
```

See [`examples/tools-helpers-advanced-streaming.ts`](examples/tools-helpers-advanced-streaming.ts) for a more
in-depth example.

##### Running tools while the reply streams

By default, the runner runs a reply's tools after your loop body for that reply ends. With `runToolsEagerly: true` and `stream: true`, each tool starts as soon as the model finishes writing its call. A toolset's call also starts early if the toolset's earlier calls have ended, and otherwise waits for the reply. The toolset's `confirm` is still asked before each call runs.

To hold a call until your loop body ends, pass it to `runner.deferToolCall()` when you see it, at which point it won't have started yet. `runner.deferredToolCalls` lists the held calls without waiting, so read it after the stream ends.

```ts
const runner = anthropic.beta.messages.toolRunner({
  model: 'claude-sonnet-5-6',
  max_tokens: 1000,
  messages: [{ role: 'user', content: 'Clean up the log files in /tmp/demo.' }],
  tools: [listFiles, deleteFile],
  stream: true,
  runToolsEagerly: true,
});

for await (const messageStream of runner) {
  for await (const event of messageStream) {
    if (
      event.type === 'content_block_start' &&
      event.content_block.type === 'tool_use' &&
      event.content_block.name === 'delete_file'
    ) {
      runner.deferToolCall(event.content_block);
    }
  }

  // `confirm` stands for your own function that asks the user to approve the held calls
  const held = runner.deferredToolCalls;
  if (held.length > 0 && !(await confirm(held))) break;
}
```

Here, `break` means the held call never runs. A tool that has started runs to the end, even if the reply is cut short or you replace the history. The model then never gets its result and may ask for the same call again. So defer calls that aren't safe to run twice. See [`examples/tools-helpers-deferred-streaming.ts`](examples/tools-helpers-deferred-streaming.ts).

#### Cancellation

The `BetaToolRunner` supports cancellation via `AbortSignal`. The signal is passed to both API calls and tool `run` methods via the `BetaToolRunContext`.

```ts
const controller = new AbortController();

const runner = anthropic.beta.messages.toolRunner(
  {
    model: 'claude-sonnet-5-6',
    max_tokens: 1000,
    messages: [{ role: 'user', content: 'Do a long task' }],
    tools: [
      betaZodTool({
        name: 'long_task',
        inputSchema: z.object({ query: z.string() }),
        description: 'A long-running task',
        run: async (input, context) => {
          // Throws AbortError if already cancelled before run() was called
          context?.signal?.throwIfAborted();
          // Pass the signal to downstream operations for mid-flight cancellation
          // (`url` is a placeholder for the endpoint your task calls)
          const result = await fetch(url, { signal: context?.signal });
          return result.text();
        },
      }),
    ],
  },
  { signal: controller.signal },
);

// Cancel after 5 seconds
setTimeout(() => controller.abort(), 5000);

const finalMessage = await runner;
```

You can also set or update the signal after creating the runner:

```ts
runner.setRequestOptions({ signal: controller.signal });
```

#### Compaction

With the `compact-2026-09-04` beta you decide when a conversation is compacted: a request with the `compaction` param returns a single `compaction` block, which then replaces the messages it summarizes. In a tool runner, call `runner.compactBeforeNextTurn()` and the runner does this for you.

```ts
const runner = anthropic.beta.messages.toolRunner({
  model: 'claude-sonnet-5-6',
  max_tokens: 1000,
  betas: ['compact-2026-09-04'],
  messages: [{ role: 'user', content: 'Find every page that mentions rate limits.' }],
  tools: [searchDocsTool],
});

for await (const message of runner) {
  if (message.usage.input_tokens > 100_000) {
    runner.compactBeforeNextTurn();
  }
}
```

The call only schedules the compaction. Once the current turn has finished, including any tool calls, the runner requests a summary, replaces its message history with the compaction response the API returns, and carries on. A turn that was paused (`pause_turn`) is resumed and finished first. If the current turn is the last one, the runner compacts and then stops. If you call it before iterating, the compaction is the first request, unless a paused turn has to be finished first.

The compaction response is yielded like any other message and doesn't count towards `max_iterations`. It has `stop_reason: 'compaction'`, the summary is in the `content` of its first content block, and its top-level `usage.input_tokens` and `usage.output_tokens` are 0: what the compaction cost is in `usage.iterations`. Calling `compactBeforeNextTurn()` while handling that message does nothing, so a threshold like the one above doesn't compact twice.
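A minimal sketch of reading the summary and the cost from that message. `readCompaction` is a hypothetical helper, and it assumes each entry in `usage.iterations` has its own `input_tokens` and `output_tokens`:

```ts
// Assumption: a reduced message shape with only the fields read here.
type RunnerMessage = {
  stop_reason: string | null;
  content: { type: string; content?: string | null }[];
  usage: { iterations?: { input_tokens: number; output_tokens: number }[] | null };
};

// Hypothetical helper: returns null for any message that is not a compaction response.
function readCompaction(message: RunnerMessage) {
  if (message.stop_reason !== 'compaction') return null;
  // The top-level token counts are 0, so add up the iterations instead.
  const iterations = message.usage.iterations ?? [];
  return {
    summary: message.content[0]?.content ?? null,
    inputTokens: iterations.reduce((sum, it) => sum + it.input_tokens, 0),
    outputTokens: iterations.reduce((sum, it) => sum + it.output_tokens, 0),
  };
}
```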

`compactBeforeNextTurn()` takes the same config as the `compaction` param of `messages.create()`, for example to give your own summarization instructions:

```ts
runner.compactBeforeNextTurn({ type: 'summarize', instructions: 'Keep the page URLs found so far.' });
```

A few things to know:

- Calling it again before the compaction runs replaces the pending one.
- The runner doesn't add the beta for you, so pass `betas: ['compact-2026-09-04']`.
- A compaction request returns only the compaction block, never a reply, so the API doesn't accept `compaction` together with `context_management` or with the params that only shape a reply: `stop_sequences`, a `tool_choice` that forces a tool (`any` or `tool`), and `output_config.format` (or the deprecated `output_format`), including the `output_config.format` of any entry in `fallbacks`. The runner leaves these out of the compaction request and sends them again afterwards. `compactBeforeNextTurn()` throws if `context_management` has a `compact_*` edit, and so does adding one with `setMessagesParams()` while a compaction is scheduled.
- While you're handling the compaction response, `pushMessages()` and replacing `messages` with `setMessagesParams()` throw, because the compaction response is about to replace the messages. Other params can still be changed.
- If the API returns no summary, the runner logs a warning and keeps the history as it is.
- If the run ends on a turn that was cut short (`stop_reason: 'max_tokens'`, for example), the pending compaction is skipped with a warning if the turn has tool calls that never ran or can still be resumed. With the resumption beta, the same goes for a turn whose last complete block is thinking or a server tool's call or result. It is also skipped if `max_iterations` ends the run after a turn with tool calls, or you `break` out of the loop.
- When the runner compacts on the last turn and a summary comes back, the compaction response is the last message it receives, so that is what `await runner` and `runner.done()` resolve to.
- The `compaction` param itself can't be set on a tool runner, because every request in the loop would compact again.

### `betaZodTool`

Zod schemas can be used to define the input schema for your tools:

```ts
import { betaZodTool } from '@anthropic-ai/sdk/helpers/beta/zod';
import { z } from 'zod/v4';

const weatherTool = betaZodTool({
  name: 'get_weather',
  inputSchema: z.object({
    location: z.string().describe('The city and state, e.g. San Francisco, CA'),
    unit: z.enum(['celsius', 'fahrenheit']).default('fahrenheit'),
  }),
  description: 'Get the current weather in a given location',
  run: async (input) => {
    return `The weather in ${input.location} is ${input.unit === 'celsius' ? '22°C' : '72°F'}`;
  },
});
```

### `betaStandardSchemaTool`

Any schema library implementing [Standard Schema](https://standardschema.dev) (Valibot, ArkType, Zod, Effect Schema, ...) can be used to define the input schema for your tools:

```ts
import { betaStandardSchemaTool } from '@anthropic-ai/sdk/helpers/beta/standard-schema';
import * as v from 'valibot';
import { toStandardJsonSchema } from '@valibot/to-json-schema';

const weatherTool = betaStandardSchemaTool({
  name: 'get_weather',
  inputSchema: toStandardJsonSchema(
    v.object({
      location: v.pipe(v.string(), v.description('The city and state, e.g. San Francisco, CA')),
      unit: v.optional(v.picklist(['celsius', 'fahrenheit']), 'fahrenheit'),
    }),
  ),
  description: 'Get the current weather in a given location',
  run: async (input) => {
    return `The weather in ${input.location} is ${input.unit === 'celsius' ? '22°C' : '72°F'}`;
  },
});
```

As with `betaStandardSchemaOutputFormat`, pass the `jsonSchema` option if the schema doesn't implement `~standard.jsonSchema`.

### `betaTool`

You can use JSON Schema to define the input schema for your tools. `betaTool` will infer the type of `input` for you
based on the supplied JSON Schema.

```ts
import { betaTool } from '@anthropic-ai/sdk/helpers/beta/json-schema';

const calculatorTool = betaTool({
  name: 'calculator',
  inputSchema: {
    type: 'object',
    properties: {
      operation: { type: 'string', enum: ['add', 'subtract', 'multiply', 'divide'] },
      a: { type: 'number' },
      b: { type: 'number' },
    },
    required: ['operation', 'a', 'b'],
  },
  description: 'Perform basic arithmetic operations',
  run: (input) => {
    const { operation, a, b } = input;
    switch (operation) {
      case 'add':
        return String(a + b);
      case 'subtract':
        return String(a - b);
      case 'multiply':
        return String(a * b);
      case 'divide':
        return String(a / b);
      default:
        throw new Error(`Unknown operation: ${operation}`);
    }
  },
});
```

### Other tool definition fields

`betaZodTool`, `betaStandardSchemaTool` and `betaTool` also accept every other field of the tool definition, named as in the API, and send it as given:

```ts
const weatherTool = betaZodTool({
  name: 'get_weather',
  inputSchema: z.object({ location: z.string() }),
  description: 'Get the current weather in a given location',
  strict: true,
  cache_control: { type: 'ephemeral' },
  run: async (input) => `The weather in ${input.location} is 72°F`,
});
```

`mcpTool`, `mcpTools` and `betaMemoryTool` take the other fields of their tool definition as their last argument.

### `client.messages.toolRunner(params): BetaToolRunner`

**Parameters:** All standard message parameters except `compaction` (see [Compaction](#compaction)), plus:

- `tools: Array<BetaToolUnion | BetaRunnableTool>` - Array of tools
- `max_iterations?: number` - Maximum number of tool execution iterations (default: no limit)
- `thread?: false` - The tool runner keeps its conversation in a [message thread](#message-threads) by default; `false` sends the whole history with every request

**Returns:** `BetaToolRunner`

### `BetaToolRunner` API

#### `BetaToolRunner.done()`

Waits for the conversation to complete and returns the final message.

The promise rejects if the run fails, which includes leaving the loop over a stream that has failed. The runner can
then be iterated again, and a later `done()` call returns the promise for that next run.

```ts
// Start consuming the iterator
for await (const message of runner) {
  console.log('Message:', message);
}

// Wait for completion
const finalMessage = await runner.done();
```
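Since a failed runner can be iterated again, a bounded retry might look like this. `runWithRetries` and `RunnerLike`
are hypothetical, and the sketch assumes `onMessage` does not throw:

```ts
// Assumption: only the iterator and `done()` of a non-streaming runner.
interface RunnerLike<M> extends AsyncIterable<M> {
  done(): Promise<M>;
}

// Hypothetical helper: iterates the same runner again after a failure, up to `maxAttempts` runs.
async function runWithRetries<M>(
  runner: RunnerLike<M>,
  maxAttempts: number,
  onMessage: (message: M) => void,
): Promise<M> {
  for (let attempt = 1; ; attempt++) {
    try {
      for await (const message of runner) onMessage(message);
      // Called after the loop, so it refers to the run that just finished.
      return await runner.done();
    } catch (error) {
      if (attempt >= maxAttempts) throw error;
    }
  }
}
```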

#### `BetaToolRunner.runUntilDone()`

Waits for the conversation to complete and returns the final assistant message. Unlike `done()`, it eagerly reads the stream itself, so you don't need to iterate the runner.

```ts
const finalMessage = await runner.runUntilDone();
```

#### Direct await

The `BetaToolRunner` is directly awaitable, which is equivalent to calling `.runUntilDone()`:

```ts
const finalMessage = await runner;
```

#### `BetaToolRunner.setMessagesParams()`

Updates the conversation parameters. Accepts either new parameters or a mutator function. `system` and `tools` cannot change during a run unless the runner was created with `thread: false`.

```ts
// Direct parameter update
runner.setMessagesParams({
  ...runner.params,
  model: 'claude-haiku-5-5',
  max_tokens: 500,
});

// Using mutator function
runner.setMessagesParams((prevParams) => ({
  ...prevParams,
  max_tokens: prevParams.max_tokens * 2,
  messages: [...prevParams.messages, { role: 'user', content: 'Additional context' }],
}));
```

#### `BetaToolRunner.pushMessages()`

Adds messages to the conversation history.

```ts
runner.pushMessages(
  { role: 'user', content: 'Please also consider this information...' },
  { role: 'assistant', content: 'I understand, let me factor that in.' },
);
```

#### `BetaToolRunner.compactBeforeNextTurn()`

Schedules a compaction of the conversation for when the current turn has finished. Takes the same config as the `compaction` param of `messages.create()` and defaults to `{ type: 'summarize' }`. See [Compaction](#compaction).

```ts
runner.compactBeforeNextTurn();
```

#### `BetaToolRunner.addTools()` and `BetaToolRunner.removeTools()`

Changing `tools` in the middle of a conversation misses the prompt cache for everything sent so far. With the `inline-tools-2026-09-15` beta a tool change is sent as a message instead, and these two methods do that for you. `tools` is sent exactly as you first passed it on every request.

```ts
const runner = anthropic.beta.messages.toolRunner({
  model: 'claude-sonnet-5-6',
  max_tokens: 1000,
  betas: ['inline-tools-2026-09-15'],
  messages: [{ role: 'user', content: 'How many orders shipped late last week?' }],
  tools: [readFileTool],
});

for await (const message of runner) {
  if (database.justConnected()) {
    runner.addTools(queryDatabaseTool);
  }
  if (database.justDisconnected()) {
    runner.removeTools(queryDatabaseTool); // or by name: 'query_database'
  }
}
```

`addTools()` takes runnable tools and raw tool definitions, as `tools` does, but not a runnable toolset or a raw definition of a toolset the runner has. The whole definition is sent to the model either way.

- A runnable tool can be called from the request that carries its definition. If a runnable tool of the same name is already there, the new one replaces it straight away: a call the model has already made in the message you're handling runs the new one.
- A raw definition is sent as given and is never run by the tool runner, which also stops running a tool of the same name. That is what you want for server tools, such as `{ type: 'web_search_20250305', name: 'web_search' }`, which the API runs. A call to a raw client tool gets the same "not found" error result as when it is passed in `tools`.
- An `mcp_toolset` definition also needs its server in `mcp_servers`, which `addTools()` doesn't change.

`removeTools()` takes the tools themselves or their names.

- The tool stops being run straight away. If the model has already called it in the message you're handling, that call gets the same "not found" error result as a call to an unknown tool, and the tool isn't run. Calls that have already started still finish.
- The tool stays removed whatever happens to the message history later. To bring it back, pass it to `addTools()` again.
- Removing a server tool only tells the model.

A few things to know:

- Changes made while you're handling a message are sent together as one `role: "system"` message, in the order you made them, right after that turn's tool results. Changes made before iterating follow the initial messages.
- After a paused turn (`pause_turn`) the turn is sent back as it came, and the changes go out with the request after that.
- Changes still waiting when the run ends are never sent.
- In the rare case where a compaction response comes back without `tool_changes` even though the messages it summarized added or removed tools, the model goes back to the tools in `tools`, and the runner doesn't detect it. Call `addTools()` / `removeTools()` again after that compaction if you need the change restored.
- The runner doesn't add the beta for you, so pass `betas: ['inline-tools-2026-09-15']`.
- Changing `tools` with `setMessagesParams()` misses the prompt cache, does not undo what these methods did, and works only with `thread: false`.
- Use either these methods or `tool_addition` / `tool_removal` blocks you append yourself for a given tool, not both.
- Runnable toolsets, such as a browser or computer toolset, can't be added or removed this way: build a new runner, or change them with `setMessagesParams()` on a run with `thread: false`.
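To restore changes after a compaction that came back without `tool_changes`, one option is to record them as you make them. In this sketch, `trackToolChanges`, `ToolEditor` and `replay` are hypothetical, and detecting that case is left to you:

```ts
// Assumption: a one-tool-at-a-time view of the runner's two methods.
type NamedTool = { name: string };
interface ToolEditor<T extends NamedTool> {
  addTools(tool: T): void;
  removeTools(name: string): void;
}

// Hypothetical wrapper: forwards each change and remembers the latest one per tool name.
function trackToolChanges<T extends NamedTool>(runner: ToolEditor<T>) {
  const latest = new Map<string, T | null>(); // null means the tool was removed

  return {
    add(tool: T): void {
      latest.set(tool.name, tool);
      runner.addTools(tool);
    },
    remove(name: string): void {
      latest.set(name, null);
      runner.removeTools(name);
    },
    // Sends the latest change for each tool again.
    replay(): void {
      latest.forEach((tool, name) => {
        if (tool) runner.addTools(tool);
        else runner.removeTools(name);
      });
    },
  };
}
```

Only the latest change per name is kept, because that is the state the model needs to see again.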

#### `BetaToolRunner.setRequestOptions()`

Updates the request options (e.g., headers, abort signal) for future API calls and tool executions.

```ts
// Direct options update
const controller = new AbortController();
runner.setRequestOptions({ signal: controller.signal });

// Using mutator function to preserve existing options
runner.setRequestOptions((prev) => ({
  ...prev,
  signal: controller.signal,
}));
```
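
Both calls above overwrite any signal that was already set. If you want the earlier signal to keep working too, a mutator can combine the two. In this sketch, `eitherSignal`, `addSignal`, and the sample header are hypothetical and not part of the SDK.

```ts
// Hypothetical helper: aborts as soon as either input signal aborts.
function eitherSignal(a: AbortSignal, b: AbortSignal): AbortSignal {
  const combined = new AbortController();
  for (const source of [a, b]) {
    if (source.aborted) combined.abort(source.reason);
    else source.addEventListener('abort', () => combined.abort(source.reason), { once: true });
  }
  return combined.signal;
}

// Hypothetical helper: builds a mutator that keeps the previous signal, if there is one.
function addSignal(extra: AbortSignal) {
  return function mutate<T extends { signal?: AbortSignal | null | undefined }>(prev: T): T {
    return { ...prev, signal: prev.signal ? eitherSignal(prev.signal, extra) : extra };
  };
}

const earlier = new AbortController();
const later = new AbortController();
const merged = addSignal(later.signal)({ signal: earlier.signal, headers: { 'x-example': '1' } });

earlier.abort();
console.log(merged.signal.aborted); // true
```

With a runner, this would be used as `runner.setRequestOptions(addSignal(controller.signal))`.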

#### `BetaToolRunner.generateToolResponse(signal?)`

Returns the tool response for the last assistant message, if that message has tool calls to execute. The optional `AbortSignal` is passed to the tools' `run` methods and defaults to the signal in the request options.

```ts
for await (const message of runner) {
  const toolResponse = await runner.generateToolResponse();
  if (toolResponse) {
    console.log('Tool results:', toolResponse.content);
  }
}
```

#### `BetaToolRunner.params`

Read-only access to the current conversation parameters.

```ts
console.log('Current model:', runner.params.model);
console.log('Message count:', runner.params.messages.length);
```

### `ToolError`

When a tool fails, you can throw a `ToolError` to return structured content blocks as the error result instead of a plain string. The tool runner catches the error and sends its content back to the model with `is_error: true`. From a browser or computer toolset, only a `ToolError`'s text blocks are sent.

```ts
import { ToolError } from '@anthropic-ai/sdk/resources/beta/messages';

const screenshotTool = betaZodTool({
  name: 'take_screenshot',
  inputSchema: z.object({ url: z.string() }),
  description: 'Take a screenshot of a webpage',
  run: async (input) => {
    try {
      const screenshot = await takeScreenshot(input.url);
      return [{ type: 'image', source: { type: 'base64', data: screenshot, media_type: 'image/png' } }];
    } catch (e) {
      // Return structured error content with an image showing what went wrong
      throw new ToolError([
        { type: 'text', text: `Failed to screenshot ${input.url}: ${e.message}` },
        { type: 'image', source: { type: 'base64', data: errorScreenshot, media_type: 'image/png' } },
      ]);
    }
  },
});
```

You can also throw a `ToolError` with a simple string:

```ts
throw new ToolError('Invalid input: URL must start with https://');
```
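
As a rough model of what the model receives in each case, the sketch below turns a thrown tool error into an error result. `StubToolError` and `toErrorResult` are hypothetical stand-ins.

```ts
// Hypothetical stand-ins; not SDK exports.
type Block =
  | { type: 'text'; text: string }
  | { type: 'image'; source: { type: 'base64'; data: string; media_type: string } };
type ErrorResult = { content: string | Block[]; is_error: true };

class StubToolError extends Error {
  content: string | Block[];

  constructor(content: string | Block[]) {
    super(typeof content === 'string' ? content : 'Tool failed');
    this.content = content;
  }
}

function toErrorResult(error: StubToolError, fromToolset: boolean): ErrorResult {
  if (fromToolset && typeof error.content !== 'string') {
    // Browser and computer toolsets keep only the text blocks.
    return { content: error.content.filter((block) => block.type === 'text'), is_error: true };
  }
  return { content: error.content, is_error: true };
}

const failure = new StubToolError([
  { type: 'text', text: 'Page failed to load' },
  { type: 'image', source: { type: 'base64', data: 'AAAA', media_type: 'image/png' } },
]);

console.log(toErrorResult(failure, false).content.length); // 2
console.log(toErrorResult(failure, true).content.length); // 1
```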

### Examples

See the following example files for more usage patterns:

- [`examples/tools-helpers-zod.ts`](examples/tools-helpers-zod.ts) - Zod-based tools
- [`examples/tools-helpers-standard-schema.ts`](examples/tools-helpers-standard-schema.ts) - Standard Schema (Valibot) tools
- [`examples/tools-helpers-json-schema.ts`](examples/tools-helpers-json-schema.ts) - JSON Schema tools
- [`examples/tools.ts`](examples/tools.ts) - Basic tool usage

## Browser toolset

The browser toolset has its own guide, [browser-toolset.md](browser-toolset.md): subclassing `BetaAbstractBrowserToolset20260801` to drive a real browser, its options, policies and result types, and how to run one safely.

## Computer toolset

The computer toolset has its own guide, [computer-toolset.md](computer-toolset.md): subclassing `BetaAbstractComputerToolset20260801` to drive a desktop, its options and result types, the coordinate and image rules, and how to run one safely.

# Self-Hosted Environment Runner

The SDK exposes a few building blocks for serving managed-agents sessions from a self-hosted environment:

- `client.beta.environments.work.worker({ ... })` — the full worker (an `EnvironmentWorker`, also exported from `@anthropic-ai/sdk/helpers/beta/environments`): polls the environment for work and, for each session, sets up the workdir and skills, runs your tools, and keeps the work item alive until the session is done. `worker.handleItem(...)` does the same for one item you've already claimed.
- `client.beta.environments.work.poller(...)` — polling only (a `WorkPoller`): claims work items and yields each one, and stops the item when your loop body returns.
- `client.beta.sessions.events.toolRunner(...)` — the sessions-side counterpart to `client.beta.messages.toolRunner` (a `SessionToolRunner`): runs the matching tool for each call the session is waiting on, posts the result, and yields a `DispatchedToolCall`. Use it directly to observe each call. It sends no heartbeats for the work item; the worker does.

The tool implementations themselves live in a separate Node-only module — `@anthropic-ai/sdk/tools/agent-toolset/node` — alongside `@anthropic-ai/sdk/tools/memory/node`. `betaAgentToolset20260401(ctx)` returns the standard `agent_toolset_20260401` set (`bash`, `read`, `write`, `edit`, `glob`, `grep`) as `BetaRunnableTool` objects, the same shape `client.beta.messages.toolRunner` accepts. The individual factories — `betaBashTool`, `betaReadTool`, `betaWriteTool`, `betaEditTool`, `betaGlobTool`, `betaGrepTool` — are exported too.

```ts
import Anthropic from '@anthropic-ai/sdk';
import { betaAgentToolset20260401 } from '@anthropic-ai/sdk/tools/agent-toolset/node';

const client = new Anthropic();

// `tools` is a factory, called with the context of each session.
// `myCustomTool` is any `BetaRunnableTool` you define; the timeout signal fires after one hour.
await client.beta.environments.work
  .worker({
    environmentId: process.env.ANTHROPIC_ENVIRONMENT_ID!,
    environmentKey: process.env.ANTHROPIC_ENVIRONMENT_KEY!,
    workdir: '/workspace',
    tools: (ctx) => [...betaAgentToolset20260401(ctx), myCustomTool],
  })
  .run(AbortSignal.timeout(60 * 60_000));
```

If you already hold a claimed work item — e.g. an `ant beta:worker poll --on-work` script handed one to a fresh process — call `handleItem`. With no arguments it reads `ANTHROPIC_WORK_ID`, `ANTHROPIC_ENVIRONMENT_ID`, `ANTHROPIC_SESSION_ID` and `ANTHROPIC_ENVIRONMENT_KEY`, so inside that command it is just:

```ts
await client.beta.environments.work.worker({ workdir: '/workspace', tools }).handleItem();
```
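
If you launch that process some other way, a quick preflight check can report which variables are missing. `missingWorkerEnv` and the sample values are hypothetical.

```ts
// The variables `handleItem()` reads when called with no arguments.
const WORKER_ENV_KEYS = [
  'ANTHROPIC_WORK_ID',
  'ANTHROPIC_ENVIRONMENT_ID',
  'ANTHROPIC_SESSION_ID',
  'ANTHROPIC_ENVIRONMENT_KEY',
] as const;

// Hypothetical helper. Lists the keys that are unset or empty.
function missingWorkerEnv(env: Record<string, string | undefined>): string[] {
  return WORKER_ENV_KEYS.filter((key) => !env[key]);
}

// Placeholder values; pass `process.env` in a real worker.
const missing = missingWorkerEnv({
  ANTHROPIC_WORK_ID: 'example-work-id',
  ANTHROPIC_ENVIRONMENT_ID: 'example-environment-id',
});
console.log(missing.join(', ')); // ANTHROPIC_SESSION_ID, ANTHROPIC_ENVIRONMENT_KEY
```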

Pass the values explicitly when you already have the objects in hand, e.g. when you iterate the poller yourself. In that case set `autoStop: false` on the poller, because `handleItem` stops the item:

```ts
await client.beta.environments.work.worker({ workdir: '/workspace', tools }).handleItem({
  workId: work.id,
  environmentId: work.environment_id,
  sessionId: work.data.id,
  environmentKey: process.env.ANTHROPIC_ENVIRONMENT_KEY!,
  workSecret: work.secret ?? undefined,
});
```

`betaAgentToolset20260401(ctx)` returns a plain array, so you can filter or extend it to customize the set:

```ts
const tools = betaAgentToolset20260401(ctx).filter((t) => t.name !== 'grep'); // remove
const tools = [...betaAgentToolset20260401(ctx), myCustomTool]; // extend with any BetaRunnableTool
```
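
The same array operations can keep only an allowlist of tools, or swap one tool for your own version. In this sketch, `allowOnly` and `replaceTool` are hypothetical helpers, and plain objects stand in for the real tools.

```ts
// Hypothetical helper: keeps only the tools whose names are listed.
function allowOnly<T extends { name: string }>(tools: T[], names: string[]): T[] {
  return tools.filter((tool) => names.includes(tool.name));
}

// Hypothetical helper: swaps in `replacement` for the tool with the same name.
function replaceTool<T extends { name: string }>(tools: T[], replacement: T): T[] {
  return tools.map((tool) => (tool.name === replacement.name ? replacement : tool));
}

// Stand-ins for the array that `betaAgentToolset20260401(ctx)` returns.
const standard = ['bash', 'read', 'write', 'edit', 'glob', 'grep'].map((toolName) => ({
  name: toolName,
  custom: false,
}));

const lookupOnly = allowOnly(standard, ['read', 'glob', 'grep']);
const swapped = replaceTool(standard, { name: 'bash', custom: true });

console.log(lookupOnly.map((t) => t.name).join(', ')); // read, glob, grep
console.log(swapped.filter((t) => t.custom).length); // 1
```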

> **Calls run one at a time by default.** Pass a higher `maxConcurrentCalls` (`null` for no limit) to run the calls of different session threads concurrently. Your tools must then be safe to call concurrently.
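
One way to make a tool that shares state safe under concurrency is to chain its calls on a promise so that only one runs at a time. This is a minimal sketch; `createSerializer` and `countAfterThreeCalls` are hypothetical helpers, not SDK features.

```ts
// Hypothetical helper: runs tasks one after another, in the order they arrive.
function createSerializer() {
  let tail: Promise<unknown> = Promise.resolve();
  return function serialize<T>(task: () => Promise<T>): Promise<T> {
    const result = tail.then(task);
    // A failed task must not block the tasks queued behind it.
    tail = result.catch(() => undefined);
    return result;
  };
}

// Hypothetical demo: three concurrent read-modify-write calls on shared state.
async function countAfterThreeCalls(
  schedule: (task: () => Promise<void>) => Promise<void>,
): Promise<number> {
  let counter = 0;
  const increment = async () => {
    const current = counter;
    await new Promise<void>((resolve) => setTimeout(resolve, 1)); // stands in for async I/O
    counter = current + 1;
  };
  await Promise.all([1, 2, 3].map(() => schedule(increment)));
  return counter;
}

countAfterThreeCalls((task) => task()).then((n) => console.log('unguarded:', n)); // unguarded: 1
countAfterThreeCalls(createSerializer()).then((n) => console.log('serialized:', n)); // serialized: 3
```

Wrapping only the tools that share state leaves the others free to run concurrently.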

> **Keep custom tools non-blocking.** A `run` that blocks the event loop (a CPU-bound loop, `fs.readFileSync`, `execSync`) can cost the worker its work item, so await async APIs or move CPU-heavy work to a worker thread or child process. An interrupt or the 325 s limit can cancel a call, so honor `context?.signal`, where `context` is the second argument of `run`.
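
For work that splits into short steps, chunking is a lighter alternative to a worker thread: do a slice, yield to the event loop, and check the signal before the next slice. In this sketch, `sumTo`, `RunContext`, and the chunk size are hypothetical.

```ts
// Hypothetical stand-in for the second argument of `run`.
type RunContext = { signal?: AbortSignal | null | undefined };

const CHUNK_SIZE = 10_000; // assumption: small enough that one slice finishes quickly

// Hypothetical `run` body: adds the integers 1..n without holding the event loop for long.
async function sumTo(input: { n: number }, context?: RunContext): Promise<string> {
  let total = 0;
  for (let start = 1; start <= input.n; start += CHUNK_SIZE) {
    if (context?.signal?.aborted) throw new Error('Call cancelled');

    const end = Math.min(start + CHUNK_SIZE - 1, input.n);
    for (let i = start; i <= end; i++) total += i;

    // Lets timers and I/O callbacks run between slices.
    await new Promise<void>((resolve) => setTimeout(resolve, 0));
  }
  return String(total);
}

sumTo({ n: 100_000 }).then((result) => console.log(result)); // 5000050000
```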

If you want the pieces separately — e.g. to observe each tool call, or to manage the work lifecycle yourself — drive the poller and the session tool runner directly:

```ts
import Anthropic from '@anthropic-ai/sdk';
import {
  betaAgentToolset20260401,
  setupSkills,
  type AgentToolContext,
} from '@anthropic-ai/sdk/tools/agent-toolset/node';

const client = new Anthropic();
const environmentKey = process.env.ANTHROPIC_ENVIRONMENT_KEY!;
// The per-session calls authenticate with the environment key too.
const sessionClient = client.withOptions({ authToken: environmentKey });

for await (const work of client.beta.environments.work.poller({
  environmentId: process.env.ANTHROPIC_ENVIRONMENT_ID!,
  environmentKey,
})) {
  if (work.data.type !== 'session') continue;
  const ctx: AgentToolContext = { workdir: '/workspace', client, sessionId: work.data.id };
  // Downloads the session's skills into `{workdir}/skills/<name>/`.
  const cleanupSkills = await setupSkills(ctx);
  try {
    for await (const call of sessionClient.beta.sessions.events.toolRunner(work.data.id, {
      tools: betaAgentToolset20260401(ctx),
    })) {
      console.log(`${call.name} -> ${call.isError ? 'error' : 'ok'}`);
    }
  } finally {
    await cleanupSkills();
  }
}
```

The toolset executes shell and file operations directly on the host. Run it inside a container or other isolation boundary you control.

See [`examples/managed-agents-self-hosted-sandbox-worker.ts`](examples/managed-agents-self-hosted-sandbox-worker.ts) for a complete example.
